# Bash sandboxing reference
Source: https://code.claude.com/docs/en/sandbox-reference

Reference for Bash sandboxing: default access, what runs outside the sandbox, new hosts by permission mode, and sandbox settings files.

Bash sandboxing is a Claude Code feature that uses your operating system to limit where Claude's shell commands can write files and which network hosts they can reach. This page lists what sandboxed commands can reach, what runs outside the sandbox, and which requests your permission mode still decides. The [Bash sandboxing overview](/docs/en/sandboxing) explains how sandboxing works, and the [settings reference](/docs/en/settings-reference#sandbox-settings) describes each setting.

## What sandboxed commands can reach

These sections list what a sandboxed command can write, read, and connect to by default, and which permission settings change that access.

### Default access for sandboxed commands

The following table shows what a sandboxed command can reach before you change any sandbox settings:

| What the command touches | What it can reach by default |
| :- | :- |
| Writing files | Your [working directories](/docs/en/permissions#working-directories), a temporary folder at `$TMPDIR`, and [some other folders](/docs/en/settings-reference#sandbox-filesystem) |
| Reading files | Most files you can read on the computer running Claude Code, including credential files such as `~/.npmrc` and `~/.kube/config`. Some [common credential locations are hidden](#credentials-hidden-by-default) |
| Environment variables | Claude Code's environment, including secrets such as `GITHUB_TOKEN` if you exported them |
| Network | Hosts on your [allowed list](/docs/en/sandbox-setup#network-isolation), which starts empty |

A host is a website or server, named by its domain, such as `example.com`. For other hosts, [your permission mode decides](#hosts-outside-your-allowed-domains) whether you're asked, the command connects, or it's blocked.

[Set up Bash sandboxing](/docs/en/sandbox-setup#configure-sandboxing) shows how to allow other folders and hosts, or deny credentials.
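
To compare these defaults with your own session, you could ask Claude to run a small probe as a sandboxed command. This is a minimal sketch: the `can_write` and `can_read` helpers are hypothetical, and the paths and variable come from the table above.

```python
import os
import tempfile


def can_write(folder):
    """Hypothetical helper: True if a temporary file can be created in folder."""
    try:
        with tempfile.TemporaryFile(dir=os.path.expanduser(folder)):
            return True
    except OSError:
        return False


def can_read(path):
    """Hypothetical helper: True if at least one byte of the file can be read."""
    try:
        with open(os.path.expanduser(path), "rb") as handle:
            return bool(handle.read(1))
    except OSError:
        return False


print("write working directory:", can_write("."))
print("write home folder:", can_write("~"))
print("read ~/.npmrc:", can_read("~/.npmrc"))
# Report only whether the variable is set, so the secret isn't printed.
print("GITHUB_TOKEN set:", "GITHUB_TOKEN" in os.environ)
```

A `False` result from `can_read` can also mean the file is missing or empty, so check that the file exists outside the sandbox before you read the result as a denial.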

### Credentials hidden by default

On macOS, Linux, and WSL2, the sandbox hides these credential locations from sandboxed commands by default. This includes sandboxed commands on [self-hosted runners](/docs/en/self-hosted-environments). Requires Claude Code v2.1.341 or later. [Some Claude Desktop sessions](#hidden-credentials-in-claude-desktop) leave these locations readable.

| Credentials | Hidden location |
| :- | :- |
| SSH | `~/.ssh` except `known_hosts`, `allowed_signers`, and up to 100 `*.pub` files |
| AWS | `~/.aws` |
| Google Cloud | `~/.config/gcloud` |
| Azure | `~/.azure` |
| Okta | `~/.okta` |
| Vault | `~/.vault-token` |
| Terraform | `~/.terraform.d/credentials.tfrc.json` and `~/.terraformrc` |
| GnuPG | `~/.gnupg` |
| Claude Code | Its sign-in token files |

> [!WARNING]
>
> The list applies only to sandboxed commands. Claude's Read tool, unsandboxed retries, and [other things that run outside the sandbox](#what-runs-outside-the-sandbox) can still read these locations. To block the Read tool, add a [deny rule](/docs/en/permissions) such as `Read(~/.aws/**)`.
>
> [Disabling filesystem isolation](/docs/en/settings-reference#sandbox-filesystem-disabled) can turn the whole list off. On Linux and WSL2, so can setting [`CLAUDE_CODE_SUBPROCESS_ENV_SCRUB`](/docs/en/env-vars#what-the-subprocess-environment-scrub-removes).
>
> Each of these can also let sandboxed commands read a hidden location:
>
> * You start Claude Code inside the location.
> * You grant write access to the location, such as with `--add-dir` or [`filesystem.allowWrite`](/docs/en/settings-reference#sandbox-filesystem-allowwrite) in your user settings.
> * On Linux and WSL2, the location is created or replaced after a command starts.

Credentials for npm, the GitHub CLI, Git over HTTPS, Docker, and Kubernetes stay readable, because everyday commands use them. Environment variables, the macOS Keychain, API keys saved in `~/.claude.json`, and credentials stored in other locations aren't covered. On WSL2, credentials in your Windows profile also aren't covered. To protect another file or an environment variable, [add your own entry](/docs/en/sandbox-setup#protect-credentials).
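
Because Claude's Read tool runs outside the sandbox, hiding a location from it takes a deny rule. This sketch prints a settings fragment with rules in the `Read(~/.aws/**)` form for a few of the hidden locations. It assumes deny rules go in a `permissions.deny` list, so check the [permissions page](/docs/en/permissions) before you copy the output.

```python
import json

# Locations taken from the hidden credentials table.
FOLDERS = ["~/.aws", "~/.config/gcloud", "~/.azure"]
FILES = ["~/.vault-token"]

# Folders get a /** suffix so the rule covers their contents.
rules = [f"Read({folder}/**)" for folder in FOLDERS]
rules += [f"Read({file})" for file in FILES]

# Assumption: deny rules live in the permissions.deny list.
settings = {"permissions": {"deny": rules}}
print(json.dumps(settings, indent=2))
```

The sketch leaves out `~/.ssh`. Claude Code can also apply `Read(path)` deny rules to sandboxed commands, so a rule on the whole folder could hide `known_hosts` from them too.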

To let sandboxed commands read one of the hidden locations, add its exact path to [`filesystem.allowRead`](/docs/en/settings-reference#sandbox-filesystem-allowread) in your user settings. To turn the whole list off, set [`sandbox.credentials.preset`](/docs/en/settings-reference#sandbox-credentials-preset) to `"none"` in the same file. If your organization [restricts `allowRead` to managed settings](/docs/en/settings-reference#sandbox-filesystem-allowmanagedreadpathsonly), ask your administrator to make the change. A repository you trust can still read these locations through hooks, MCP servers, and anything else that [runs outside the sandbox](#what-runs-outside-the-sandbox).
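
The two options might look like the fragments this sketch prints. It assumes that each dotted setting name maps to nested JSON keys and that `allowRead` takes a list of paths. `~/.aws` is only an example location.

```python
import json

# Narrow option: let sandboxed commands read one hidden location.
# Assumption: allowRead is a list of path strings.
allow_one = {"sandbox": {"filesystem": {"allowRead": ["~/.aws"]}}}

# Broad option: turn the whole hidden list off.
allow_all = {"sandbox": {"credentials": {"preset": "none"}}}

for fragment in (allow_one, allow_all):
    print(json.dumps(fragment, indent=2))
```

The narrow option keeps the other locations hidden, so it's usually the safer place to start.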

### Hidden credentials in Claude Desktop

In some sessions in Claude Desktop's **Code** tab, sandboxed commands can read the [credential locations that are hidden by default](#credentials-hidden-by-default), even if you set [`sandbox.credentials.preset`](/docs/en/settings-reference#sandbox-credentials-preset) to `"standard"`.

Which Desktop sessions hide these locations can change, so explicitly configure each location you need hidden or readable, even if your sandboxed commands already work. To choose what sandboxed commands can read in both Desktop and terminal sessions, edit `~/.claude/settings.json` on the machine that runs the session:

* **To hide a location**: add a `deny` entry to [`sandbox.credentials.files`](/docs/en/sandbox-setup#protect-credentials) for its path, such as `~/.aws` or `~/.claude/.credentials.json`.
* **To let commands read a location that your session hides by default**: add its exact path to [`sandbox.filesystem.allowRead`](/docs/en/settings-reference#sandbox-filesystem-allowread). If your organization [restricts `allowRead` to managed settings](/docs/en/settings-reference#sandbox-filesystem-allowmanagedreadpathsonly), ask your administrator to add the entry.
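
Both kinds of entry can sit in the same file. This sketch hides two locations and keeps a third readable. The `path` and `mode` field names in each `deny` entry are assumptions, so confirm them on the [setup page](/docs/en/sandbox-setup#protect-credentials). The choice of `~/.azure` as the readable location is only an example.

```python
import json

HIDE = ["~/.aws", "~/.claude/.credentials.json"]
KEEP_READABLE = ["~/.azure"]  # Example location.

settings = {
    "sandbox": {
        "credentials": {
            # Assumption: each entry has "path" and "mode" fields.
            "files": [{"path": path, "mode": "deny"} for path in HIDE],
        },
        # Assumption: allowRead is a list of path strings.
        "filesystem": {"allowRead": KEEP_READABLE},
    }
}
print(json.dumps(settings, indent=2))
```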

If you're an administrator, check [when Claude Code applies the policy Desktop passes to it](/docs/en/managed-settings#let-an-embedding-host-add-policy) before you add managed settings. Unless your [highest-priority managed source](/docs/en/managed-settings#how-claude-code-combines-managed-sources) sets [`parentSettingsBehavior`](/docs/en/settings-reference#parentsettingsbehavior) to `"merge"`, Claude Code can drop that policy, which turns the sandbox off if only Desktop turned it on. On Windows, if you create a managed settings file, users also lose WSL sessions until you [allow them](/docs/en/admin-setup#wsl-sessions-in-claude-code-desktop).
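
As a rough check before you deploy managed settings, this sketch flags a highest-priority source that could drop the Desktop policy. The `may_drop_desktop_policy` helper is hypothetical, and the sketch assumes `parentSettingsBehavior` is a top-level key.

```python
import json


def may_drop_desktop_policy(managed):
    """Hypothetical helper: True unless the source asks to merge the host policy."""
    # Assumption: parentSettingsBehavior is a top-level key.
    return managed.get("parentSettingsBehavior") != "merge"


managed_settings = {"parentSettingsBehavior": "merge"}
print(json.dumps(managed_settings, indent=2))
print(may_drop_desktop_policy(managed_settings))  # False
print(may_drop_desktop_policy({}))  # True
```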

### Block reads outside your working directories

Sandboxed commands can read files in your home folder by default. To limit those reads, set the [`permissions.blockReadsOutsideWorkingDirectories`](/docs/en/settings-reference#permissions-blockreadsoutsideworkingdirectories) key to `true` in a [settings file](#settings-files-for-sandbox-settings). Requires Claude Code v2.1.257 or later.

The key limits what sandboxed commands can read in your home folder and in common mount points, such as `/mnt`. They can still read your [working directories](/docs/en/permissions#working-directories) and some files that Git and Claude Code need. Claude's file tools, such as Read and Grep, also refuse most reads outside your working directories. The settings reference lists [what stays readable and when the block skips sandboxed commands](/docs/en/settings-reference#sandboxed-commands-under-the-block).
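
In a settings file, the key might look like the fragment this sketch prints. It assumes the dotted name maps to a key inside the `permissions` object.

```python
import json

# Assumption: the dotted name maps to a key nested under "permissions".
settings = {"permissions": {"blockReadsOutsideWorkingDirectories": True}}

# json.dumps writes Python's True as the JSON value true.
fragment = json.dumps(settings, indent=2)
print(fragment)
```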

### Configuration files that sandboxed writes can fail on

A sandboxed command's writes to some configuration files can fail, even inside your working directories. Such files include `.claude` settings files, `.mcp.json`, `.git/hooks`, `.git/config`, `.zshrc`, `.vscode`, `.idea`, and most of `~/.claude`. For example, `git config user.name "Your Name"` writes to `.git/config` and can fail. Edit these configuration files yourself, outside Claude Code.

To see more paths for your session, run `/sandbox` and check the **Writes denied** row on the **Config** tab.
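
When a write fails, it can help to check whether the path falls under one of the files named in this section. This sketch does that for paths relative to a working directory. The helper is hypothetical, the two `.claude` file names are an assumed reading of "`.claude` settings files", and the list is incomplete, so treat `/sandbox` as the source of truth.

```python
from pathlib import PurePosixPath

# Partial list of the examples on this page, not the sandbox's real list.
NAMED_PATHS = [
    PurePosixPath(entry)
    for entry in (
        ".claude/settings.json",  # Assumed file name.
        ".claude/settings.local.json",  # Assumed file name.
        ".mcp.json",
        ".git/hooks",
        ".git/config",
        ".zshrc",
        ".vscode",
        ".idea",
    )
]


def write_may_fail(relative_path):
    """Hypothetical helper: True if the path is, or is inside, a named entry."""
    path = PurePosixPath(relative_path)
    return any(path == named or named in path.parents for named in NAMED_PATHS)


print(write_may_fail(".git/hooks/pre-commit"))  # True
print(write_may_fail("src/main.py"))  # False
```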

### Permission rules that change sandbox access

Claude Code can apply the following [permission rules](/docs/en/permissions) from your [settings files](#settings-files-for-sandbox-settings) to sandboxed commands:

* **Domains**: `WebFetch(domain:host)` allow and deny rules. The **Yes, and don't ask again** option on a network prompt adds one of these allow rules.
* **Write paths**: `Edit(path)` allow and deny rules
* **Read paths**: `Read(path)` deny rules
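
A settings fragment that uses all three rule types might look like the output of this sketch. It assumes rules go in `permissions.allow` and `permissions.deny` lists, and every host and path in it is hypothetical.

```python
import json

# Assumption: rules live in permissions.allow and permissions.deny.
# All hosts and paths below are hypothetical.
settings = {
    "permissions": {
        "allow": [
            "WebFetch(domain:example.com)",  # Domain allow rule.
            "Edit(~/build-cache/**)",  # Write path allow rule.
        ],
        "deny": [
            "WebFetch(domain:blocked.example)",  # Domain deny rule.
            "Edit(~/notes/**)",  # Write path deny rule.
            "Read(~/private/**)",  # Read path deny rule.
        ],
    }
}
print(json.dumps(settings, indent=2))
```

The `allow` list has no `Read(path)` rule, because only `Read` deny rules are listed as reaching sandboxed commands.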

To name a domain in a rule, write an exact host such as `example.com` or a subdomain wildcard such as `*.example.com`. The sandbox can ignore a wildcard later in the name, such as `example.*`.
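
The two supported forms can be modeled with a short matcher. This is a sketch of the rule as described, not the sandbox's own matcher. It assumes matching ignores case and that `*.example.com` doesn't cover the bare `example.com`.

```python
def host_matches(pattern, host):
    """Hypothetical model of domain matching, not the sandbox's code."""
    # Assumption: matching ignores case.
    pattern, host = pattern.lower(), host.lower()
    if pattern.startswith("*.") and "*" not in pattern[2:]:
        # Assumption: a subdomain wildcard doesn't match the bare domain.
        return host.endswith(pattern[1:])
    if "*" in pattern:
        # Treat a wildcard later in the name as ignored.
        return False
    return host == pattern


print(host_matches("*.example.com", "api.example.com"))  # True
print(host_matches("*.example.com", "example.com"))  # False
print(host_matches("example.*", "example.org"))  # False
```

If you need both the bare domain and its subdomains, listing `example.com` and `*.example.com` as separate rules avoids depending on that assumption.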

Before you use a wildcard in an `Edit(path)` or `Read(path)` rule, check [where wildcards work in sandbox paths](/docs/en/settings-reference#where-wildcards-work-in-sandbox-paths).

### Sandbox network proxy

By default, the operating system blocks a sandboxed command's direct network connections, so the command connects through a sandbox network proxy on your computer. The proxy checks each host against your allowed and denied domains.

Most database drivers ignore the proxy's environment variables, such as `HTTPS_PROXY`, so they fail to connect, even to hosts you allow. [Troubleshoot Bash sandboxing](/docs/en/sandbox-troubleshooting#tools-that-ignore-the-proxy) shows how to run such programs.
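
The difference shows up in how a program opens its connection. In this sketch, `urllib` finds the proxy through the environment, while a raw socket connects straight to the host, much like a driver that ignores those variables. Both helper names are hypothetical.

```python
import socket
import urllib.request


def https_proxy():
    """Hypothetical helper: the HTTPS proxy urllib would use, or None."""
    # getproxies() reads variables such as HTTPS_PROXY.
    return urllib.request.getproxies().get("https")


def can_connect_directly(host, port, timeout=3):
    """Hypothetical helper: True if a TCP connection opens with no proxy."""
    try:
        # create_connection never looks at the proxy variables.
        with socket.create_connection((host, port), timeout=timeout):
            return True
    except OSError:
        return False


print("HTTPS proxy:", https_proxy())
```

Inside the sandbox, you'd expect `can_connect_directly("example.com", 443)` to return `False` by default, even when `example.com` is on your allowed list.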

> [!WARNING]
>
> The proxy checks hostnames, which can leave room for [domain fronting](/docs/en/agent-sdk/secure-deployment#sandbox-runtime).

## What runs outside the sandbox

Sandboxing covers the shell commands Claude runs with the Bash, PowerShell, and Monitor tools, and the programs those commands start. Claude's file and web tools, such as Read, Edit, Write, WebFetch, and WebSearch, run outside the sandbox and follow your [permission rules](/docs/en/permissions). Apps that Claude controls through [computer use](/docs/en/computer-use) run unsandboxed too, and so do the git commands Claude Code runs for features such as [worktrees](/docs/en/worktrees).

Programs configured in Claude Code can run with the same access you have on your computer, for example:

* Command [hooks](/docs/en/hooks)
* Local [MCP servers](/docs/en/mcp)
* [Plugin](/docs/en/plugins/security#understand-what-a-plugin-can-do) LSP servers and monitors
* [Mods](/docs/en/plugins/mods/overview#what-a-mod-can-reach)
* Your [status line](/docs/en/statusline) command and [`apiKeyHelper`](/docs/en/settings-reference#apikeyhelper) script

Shell commands can run unsandboxed too, for example:

* Commands you [exclude](/docs/en/sandbox-setup#run-commands-outside-the-sandbox-with-excludedcommands)
* Commands Claude [retries outside the sandbox](/docs/en/sandbox-setup#the-unsandboxed-retry-escape-hatch)
* Commands you type [after `!` at the Claude Code prompt](/docs/en/interactive-mode#shell-mode-with-prefix)
* Commands Claude runs when [sandboxing fails to start](/docs/en/sandbox-setup#require-a-working-sandbox)

To limit tools and commands that run outside the sandbox, run Claude Code (local mode) in a [container or virtual machine](/docs/en/sandbox-environments) with a network allowlist.
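
To see which of these programs a settings file configures, you could scan it for the related keys. This sketch covers only part of the lists above. It assumes the keys are named `hooks`, `statusLine`, `apiKeyHelper`, and `sandbox.excludedCommands`, and the helper and sample values are hypothetical.

```python
def unsandboxed_entries(settings):
    """Hypothetical helper: names of set keys that can run code unsandboxed."""
    # Assumption: these are top-level keys in a settings file.
    found = [
        key for key in ("hooks", "statusLine", "apiKeyHelper") if settings.get(key)
    ]
    # Assumption: excluded commands are listed under sandbox.excludedCommands.
    if settings.get("sandbox", {}).get("excludedCommands"):
        found.append("sandbox.excludedCommands")
    return found


# Hypothetical settings, as loaded with json.load.
sample = {
    "apiKeyHelper": "~/bin/get-key.sh",
    "sandbox": {"excludedCommands": ["docker"]},
}
print(unsandboxed_entries(sample))  # ['apiKeyHelper', 'sandbox.excludedCommands']
```

An empty result doesn't mean nothing runs outside the sandbox, because the sketch doesn't look at MCP servers, plugins, or mods.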

### Git data written inside the sandbox

A sandboxed command can write to parts of your repository's `.git` folder. If the command plants malicious files there, Git may write files or run programs outside the sandbox the next time you, Claude Code, or CI runs it.

To lower this risk, use [auto mode](/docs/en/permission-modes#eliminate-prompts-with-auto-mode) with the [regular permissions](/docs/en/sandbox-setup#sandbox-modes) sandbox mode, or [block writes](/docs/en/settings-reference#sandbox-filesystem-denywrite) to the `.git` folder. In a linked worktree, block the main repository's `.git` folder. If you block writes, git commands that write, such as `git commit`, fail inside the sandbox.
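
To block writes, you need the path of the right `.git` folder. This sketch asks Git for it with `git rev-parse --git-common-dir`, which points at the main repository's folder from a linked worktree. It assumes the setting is `sandbox.filesystem.denyWrite` and that it accepts absolute paths. The helpers and the sample path are hypothetical.

```python
import json
import subprocess
from pathlib import Path


def common_git_dir(repo):
    """Hypothetical helper: absolute path of the shared .git folder for repo."""
    result = subprocess.run(
        ["git", "-C", str(repo), "rev-parse", "--git-common-dir"],
        check=True,
        capture_output=True,
        text=True,
    )
    # Git can print a path relative to repo, so resolve it from there.
    return Path(repo, result.stdout.strip()).resolve()


def deny_writes(folder):
    """Hypothetical helper: a settings fragment that blocks writes to folder."""
    # Assumption: denyWrite is a list that accepts absolute paths.
    return {"sandbox": {"filesystem": {"denyWrite": [str(folder)]}}}


# Hypothetical path.
print(json.dumps(deny_writes("/home/you/project/.git"), indent=2))
```

From inside a repository or linked worktree, `deny_writes(common_git_dir("."))` builds the fragment for the main `.git` folder.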

## Approvals while sandboxing is on

These sections list the requests your [permission mode](/docs/en/permission-modes) still decides and the commands that [auto-allow](/docs/en/sandbox-setup#auto-allow-mode) can still ask about.

### New hosts and unsandboxed commands by permission mode

While sandboxing is on, your permission mode still decides what happens when a command tries to connect to a host you haven't allowed. It also decides what happens when Claude asks to run a command unsandboxed, such as after a failure. A denied domain, the `strictAllowlist` setting, or the managed `allowManagedDomainsOnly` setting can [refuse a host](/docs/en/sandbox-troubleshooting#connection-blocked-by-network-allowlist) before your permission mode sees it.

This table shows what each permission mode does with both requests, in both [sandbox modes](/docs/en/sandbox-setup#sandbox-modes) and even with an empty list of allowed domains:

| Permission mode | Host you haven't allowed | Unsandboxed command needing approval |
| :- | :- | :- |
| Manual, `acceptEdits` | You're asked | You're asked |
| `auto` | Claude can name the host in the command's `allowed_domains` parameter for the [classifier](/docs/en/permission-modes#how-the-classifier-evaluates-actions) to review with the command. Hosts Claude didn't name can be blocked | The classifier decides, apart from [actions no mode auto-approves](/docs/en/permission-modes#actions-no-mode-auto-approves) |
| `plan` | The command can connect if `bypassPermissions` mode is available. Otherwise, you're asked | See [how plan mode handles commands](/docs/en/permission-modes#analyze-before-you-edit-with-plan-mode) |
| `dontAsk` | Blocked | Denied |
| `bypassPermissions` | The command can connect with no network prompt | The command can run with no permission prompt, apart from [actions no mode auto-approves](/docs/en/permission-modes#actions-no-mode-auto-approves) |
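
The host column, together with the settings that can refuse a host first, can be read as an ordered decision. This is a sketch of the table, not Claude Code's logic. The function, its parameters, the `"manual"` label, and the result strings are hypothetical.

```python
def new_host_outcome(mode, refused_first=False, named=False, bypass_available=False):
    """Hypothetical model of what happens for a host you haven't allowed."""
    if refused_first:
        # A denied domain, strictAllowlist, or allowManagedDomainsOnly refused it.
        return "blocked"
    if mode in ("manual", "acceptEdits"):
        return "ask"
    if mode == "auto":
        # named: Claude listed the host in the allowed_domains parameter.
        return "classifier reviews" if named else "can be blocked"
    if mode == "plan":
        return "can connect" if bypass_available else "ask"
    if mode == "dontAsk":
        return "blocked"
    if mode == "bypassPermissions":
        return "can connect"
    raise ValueError(f"unknown mode: {mode}")


print(new_host_outcome("plan"))  # ask
print(new_host_outcome("bypassPermissions", refused_first=True))  # blocked
```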

Some unsandboxed commands can skip approval, for example:

* Unsandboxed retries and [excluded commands](/docs/en/sandbox-setup#run-commands-outside-the-sandbox-with-excludedcommands) that match an allow rule such as `Bash(curl *)`
* Read-only excluded commands
* Excluded filesystem commands, such as `mkdir` and `touch`, in `acceptEdits` mode
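
Because a Bash allow rule can let an unsandboxed retry skip approval, these rules are worth reviewing. This sketch lists them from a loaded settings file. It assumes allow rules go in `permissions.allow`, and the helper and sample settings are hypothetical.

```python
def bash_allow_rules(settings):
    """Hypothetical helper: the allow rules that apply to the Bash tool."""
    # Assumption: allow rules live in the permissions.allow list.
    rules = settings.get("permissions", {}).get("allow", [])
    return [rule for rule in rules if rule == "Bash" or rule.startswith("Bash(")]


# Hypothetical settings, as loaded with json.load.
sample = {"permissions": {"allow": ["Bash(curl *)", "WebFetch(domain:example.com)"]}}
print(bash_allow_rules(sample))  # ['Bash(curl *)']
```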

### Commands auto-allow can still ask about

With [auto-allow](/docs/en/sandbox-setup#auto-allow-mode) on, Claude Code approves most sandboxed Bash commands with no prompt. It can still ask about or block some sandboxed commands, for example:

* Commands that match a [Bash deny rule](/docs/en/permissions#bash-rule-limits), or an [ask rule](/docs/en/permissions#how-permissions-interact-with-sandboxing) such as `Bash(git push *)`
* Some commands that name a path under a [`Read` or `Edit` deny rule](/docs/en/permissions#read-and-edit), even one in the [`allowRead` list](/docs/en/settings-reference#sandbox-filesystem-allowread). Requires Claude Code v2.1.345 or later.
* A top-level `rm` or `rmdir` command on a recognized [critical path](/docs/en/permission-modes#which-paths-are-critical)
* PowerShell commands and some Monitor commands
* Commands in [plan mode](/docs/en/permission-modes#analyze-before-you-edit-with-plan-mode) or [auto mode](/docs/en/permission-modes#eliminate-prompts-with-auto-mode)
* Commands that set a variable first, such as `FOO=bar npm test`
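
To keep a prompt for one command while auto-allow approves most others, you could pair auto-allow with an ask rule. The `sandbox.enabled`, `sandbox.autoAllowBashIfSandboxed`, and `permissions.ask` key names in this sketch are assumptions, so confirm them in the [settings reference](/docs/en/settings-reference#sandbox-settings).

```python
import json

settings = {
    # Assumption: these keys turn on sandboxing and auto-allow.
    "sandbox": {"enabled": True, "autoAllowBashIfSandboxed": True},
    # Assumption: ask rules live in the permissions.ask list.
    "permissions": {"ask": ["Bash(git push *)"]},
}
print(json.dumps(settings, indent=2))
```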

## Settings files for sandbox settings

Add sandbox settings to one of these files. The file you choose decides whether a setting applies to all your projects or to one.

* **`~/.claude/settings.json`**: applies across projects.
* **`.claude/settings.local.json`**: applies to one project. Claude Code [can ignore entries in this file](/docs/en/sandbox-admin-config#repository-settings-under-an-admin-required-sandbox), such as when managed settings set `allowManagedDomainsOnly` to `true` or `allowUnsandboxedCommands` to `false`. [Background sessions](/docs/en/agent-view#settings-and-provider) read settings from the folder they run in.
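
These files often hold other settings, so a new entry should be merged in rather than written over the file. This sketch shows one way to do that, assuming the file is plain JSON. The helpers and the `~/build-cache` path are hypothetical, and the merge isn't how Claude Code combines settings files.

```python
import json
from pathlib import Path


def merge(base, extra):
    """Hypothetical helper: merge extra into base, keeping existing entries."""
    for key, value in extra.items():
        current = base.get(key)
        if isinstance(current, dict) and isinstance(value, dict):
            merge(current, value)
        elif isinstance(current, list) and isinstance(value, list):
            # Append only the items that aren't in the list yet.
            current.extend([item for item in value if item not in current])
        else:
            base[key] = value
    return base


def add_to_settings(path, fragment):
    """Hypothetical helper: merge fragment into a JSON file, creating it if needed."""
    path = Path(path).expanduser()
    settings = json.loads(path.read_text()) if path.exists() else {}
    path.parent.mkdir(parents=True, exist_ok=True)
    path.write_text(json.dumps(merge(settings, fragment), indent=2) + "\n")


# Hypothetical path; assumes allowWrite is a list of path strings.
fragment = {"sandbox": {"filesystem": {"allowWrite": ["~/build-cache"]}}}
```

Run it yourself, outside Claude Code, because sandboxed writes to settings files can fail. For example, `add_to_settings("~/.claude/settings.json", fragment)` applies the entry across projects.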

## Related resources

These pages explain Bash sandboxing, its setup, and its errors.

* [Bash sandboxing overview](/docs/en/sandboxing): what sandboxing is and how it works with permissions
* [Set up Bash sandboxing](/docs/en/sandbox-setup): turn sandboxing on and allow folders, hosts, and programs
* [Troubleshoot Bash sandboxing](/docs/en/sandbox-troubleshooting): fixes for specific error messages