# Set up Bash sandboxing
Source: https://code.claude.com/docs/en/sandbox-setup

Choose a sandbox mode, turn on Bash sandboxing, check that it works, and change which folders, hosts, and credentials sandboxed commands can reach.

[Bash sandboxing](/docs/en/sandboxing) limits where Claude's shell commands can write and which websites and servers they can connect to. Use this page to turn it on and change those limits. Bash sandboxing [isn't a security boundary](/docs/en/sandboxing).

## Prerequisites

The packages you need for Bash sandboxing depend on your operating system.

> [tab] macOS
>
> Bash sandboxing runs on macOS with nothing to install.

> [tab] Linux and WSL2
>
> Install bubblewrap and socat, two programs the Linux sandbox uses. On Debian or Ubuntu, install both with this command, then restart Claude Code.
>
> ```bash
> sudo apt-get install bubblewrap socat
> ```
>
> On Ubuntu, [AppArmor can stop bubblewrap from starting](/docs/en/sandbox-troubleshooting#apparmor-restriction-stops-bubblewrap).

> [tab] Windows
>
> On Windows, run Claude Code in [WSL2](/docs/en/setup#set-up-on-windows) to use Bash sandboxing, and install the packages listed on the Linux and WSL2 tab.
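
On Linux and WSL2, you can check for both programs before you restart Claude Code. This minimal sketch looks only at your `$PATH`, so treat `/sandbox` as the final word on what's missing. The bubblewrap package installs its program as `bwrap`, and `list_missing` is a hypothetical helper name.

```bash
# list_missing is a hypothetical helper, not part of Claude Code.
# It prints each argument that isn't found as a command.
list_missing() {
  for program in "$@"; do
    command -v "$program" >/dev/null 2>&1 || echo "$program"
  done
}

# No output means both programs were found.
list_missing bwrap socat
```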

## Turn on Bash sandboxing

To turn sandboxing on, choose one of two sandbox modes. Then turn sandboxing on for [one project](#turn-on-for-one-project) or across projects, and run two test commands.

If you use [auto mode](/docs/en/permission-modes#eliminate-prompts-with-auto-mode), restart Claude Code after turning sandboxing on. After the restart, Claude can [list the websites and servers a command needs](/docs/en/sandbox-reference#per-command-allowed-domains-in-auto-mode).

### Choose a sandbox mode

A sandbox mode sets how often Claude Code asks you to approve sandboxed commands. Both sandbox modes apply the same limits.

The following table shows what each sandbox mode does and when to pick it:

| Mode (label in `/sandbox`) | What happens | Pick it when |
| - | - | - |
| **Sandbox commands, with regular permissions** | Claude Code asks for approval as your permission rules and permission mode say. | You want to keep reviewing commands. |
| **Sandbox commands, with auto-allow** | Claude Code approves most sandboxed Bash commands for you, so you see fewer prompts. | You want fewer prompts. |

Regular permissions is [the default](/docs/en/settings-reference#sandbox-autoallowbashifsandboxed). With auto-allow, [some commands can still prompt](/docs/en/sandbox-reference#commands-auto-allow-can-still-ask-about), such as ones that match an [ask rule](/docs/en/permissions) like `Bash(git push *)`.
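
As a minimal sketch, assuming you want to review pushes even with auto-allow on, this ask rule in a settings file keeps the prompt for `git push` commands.

```json
{
  "permissions": {
    "ask": ["Bash(git push *)"]
  }
}
```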

Auto-allow and auto mode are different settings. Auto-allow is a sandbox mode, while [auto mode](/docs/en/permission-modes) is a permission mode in which a [classifier](/docs/en/permission-modes#how-the-classifier-evaluates-actions) reviews Claude's actions. In Claude Code v2.1.345 and later, auto-allow doesn't approve commands in auto mode. On earlier versions, commands that auto-allow approves can skip that classifier. If every command prompts you in auto mode, see [How permissions interact with sandboxing](/docs/en/permissions#how-permissions-interact-with-sandboxing).

> [!WARNING]
>
> With auto-allow, Bash commands can change or delete files with no prompt in any folder that sandboxed commands can write to. A script that a command writes there can later run outside the sandbox. For example, Claude can ask to rerun it unsandboxed, or you might run it yourself.

### Turn on sandboxing for one project with `/sandbox`

The `/sandbox` command turns sandboxing on for one project. A project is the folder you started Claude Code in, or the git repository that contains that folder. Claude Code saves the sandbox mode you pick in the project's `.claude/settings.local.json` file.

**1. Open the sandbox panel**

Type `/sandbox` in Claude Code and press Enter.

**2. Pick a sandbox mode**

On the **Mode** tab, press the down arrow to move into the list. Use the arrow keys to reach a sandbox mode, then press Enter.

The check mark shows the sandbox mode in use.

![The Sandbox panel with three tabs: Mode, Overrides, and Config. The Mode tab lists three options: Sandbox commands, with auto-allow; Sandbox commands, with regular permissions, which the cursor points to; and No sandbox, which has a check mark.](https://mintcdn.com/claude-code/sOlfBQ4GetwJV4mg/images/sandbox-mode-tab-light.png?fit=max\&auto=format\&n=sOlfBQ4GetwJV4mg\&q=85\&s=9e66bdb7c00a71ae5b5d04e606b63136)

**3. Read the confirmation**

Claude Code prints a line such as `✓ Sandbox enabled with regular bash permissions`.

![The /sandbox command in the conversation, followed by the line: Sandbox enabled with regular bash permissions.](https://mintcdn.com/claude-code/DEDiQLmRznKLGtmF/images/sandbox-enabled-light.png?fit=max\&auto=format\&n=DEDiQLmRznKLGtmF\&q=85\&s=ffdd9279ad6513890402006703058c42)
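
To find the file that holds the saved mode, you can approximate the project folder from your terminal. This sketch assumes the project is the top of the git repository when there is one and the current folder otherwise. Claude Code may resolve it differently in some setups, and `project_root` is a hypothetical helper name.

```bash
# project_root is a hypothetical helper, not part of Claude Code.
# Assumption: use the git repository root if there is one, else the current folder.
project_root() {
  git rev-parse --show-toplevel 2>/dev/null || pwd
}

# Print the path where the sandbox mode is likely saved.
echo "$(project_root)/.claude/settings.local.json"
```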

#### If `/sandbox` shows only the Dependencies tab

When a program that the sandbox needs is missing, the `/sandbox` panel shows only the **Dependencies** tab. The tab lists each program and marks the missing ones. Install them, then restart Claude Code. If the tab reports Ubuntu's AppArmor restriction, [fix the restriction](/docs/en/sandbox-troubleshooting#apparmor-restriction-stops-bubblewrap).

In this screenshot from Linux, bubblewrap is missing.

![The Sandbox panel with a single tab, Dependencies. It lists ripgrep as found, bubblewrap as not installed with the hint apt install bubblewrap, and socat and the seccomp filter as installed.](https://mintcdn.com/claude-code/DEDiQLmRznKLGtmF/images/sandbox-dependencies-tab-light.png?fit=max\&auto=format\&n=DEDiQLmRznKLGtmF\&q=85\&s=a04c35d2f6a949b04e34afd0d32ed42e)

### Turn on sandboxing across projects

To turn sandboxing on across projects, add this setting to `~/.claude/settings.json`.

```json
{
  "sandbox": {
    "enabled": true
  }
}
```

To use auto-allow, set both `sandbox.enabled` and `sandbox.autoAllowBashIfSandboxed` to `true`. The Bash sandboxing reference explains [which settings file applies](/docs/en/sandbox-reference#settings-files-for-sandbox-settings).
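
A minimal sketch of the auto-allow version, assuming the file has no other `sandbox` settings. If it does, add these keys to the existing `sandbox` object.

```json
{
  "sandbox": {
    "enabled": true,
    "autoAllowBashIfSandboxed": true
  }
}
```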

You can ask Claude to make these edits for you.

### Check that sandboxing works

To check that sandboxing works, have Claude run two commands that the sandbox should block. Run this check in the Manual [permission mode](/docs/en/permission-modes). Other permission modes can approve Claude's request to rerun a command outside the sandbox, and the rerun can then succeed.

**1. Start Claude Code in the Manual permission mode**

Start Claude Code in a project where sandboxing is on, and switch to the Manual permission mode. Pick a project folder other than your home folder, because the first test command tries to write to your home folder.

**2. Ask Claude to run two commands**

Ask Claude to run these two commands, and approve each one if asked.

```bash
touch ~/sandbox-probe
curl --noproxy '*' https://example.com
```

**3. Decline any unsandboxed retry**

If Claude asks to rerun either command unsandboxed, choose the **No** option.

**4. Read the errors**

Claude receives the error text, so ask Claude what each error says. The first command fails with `Read-only file system` on Linux and WSL2, or `Operation not permitted` on macOS. The second fails with `Could not resolve host`.

If the file `~/sandbox-probe` appears, delete it. Then type `/sandbox` to check that sandboxing is on and [the programs it needs](#dependencies-tab) are installed.
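
One way to look for the file and clean it up is to run a short check in your own terminal. This is a minimal sketch, and `remove_probe` is a hypothetical helper name.

```bash
# remove_probe is a hypothetical helper, not part of Claude Code.
# It deletes the given file if it exists and reports what it found.
remove_probe() {
  if [ -e "$1" ]; then
    rm -- "$1"
    echo "probe found and deleted"
  else
    echo "no probe found"
  fi
}

remove_probe ~/sandbox-probe
```

A missing file only shows that nothing was written, so also confirm the error text in case the command never ran.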

### Turn off sandboxing

To turn sandboxing off for the project you're in, run `/sandbox` and select the **No sandbox** option on the **Mode** tab.

The **No sandbox** option can be missing when both of these are true:

* Your administrator turned on the [`allowManagedDomainsOnly`](/docs/en/sandbox-admin-config#repository-settings-under-an-admin-required-sandbox) setting
* You turned sandboxing on in your user settings file, `~/.claude/settings.json`

To bring the option back, remove the `sandbox.enabled` key from your user settings file. Sandboxing then also turns off in other projects that rely on that file.

## Change what sandboxed commands can reach

A sandboxed command can fail when the program it runs needs a folder or host outside the ones the sandbox allows by [default](/docs/en/sandbox-reference#filesystem-isolation). A host is a website or server.

### Allow writes to another folder

A program that keeps a cache or build output outside the folder you started Claude Code in can fail when it first writes there. To let sandboxed commands write to another folder, add the folder to the `sandbox.filesystem.allowWrite` setting in `~/.claude/settings.json`.

> [!WARNING]
>
> Keep any folder you allow off your `$PATH` and away from shell startup files such as `~/.bashrc`. A command could write a program there, and that program could later run outside the sandbox.

On Linux and WSL2, create each folder before you add it, or writes there fail with `Read-only file system`. This `allowWrite` setting allows two folders.

```json
{
  "sandbox": {
    "filesystem": {
      "allowWrite": ["~/.cache/my-tool", "/tmp/build"]
    }
  }
}
```
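
This minimal sketch creates those two folders and warns you if either one, or a folder inside it, is on your `$PATH`. It compares paths as plain text, so it assumes no symlinks or relative entries are involved. `overlaps_path` is a hypothetical helper name.

```bash
# overlaps_path is a hypothetical helper, not part of Claude Code.
# It succeeds if the folder, or a folder inside it, is listed in $PATH.
# Assumption: a plain text comparison is enough (no symlinks or relative entries).
overlaps_path() {
  case ":$PATH:" in
    *":$1:"* | *":$1/"*) return 0 ;;
    *) return 1 ;;
  esac
}

for folder in ~/.cache/my-tool /tmp/build; do
  # Create the folder first, which Linux and WSL2 require.
  mkdir -p "$folder"
  if overlaps_path "$folder"; then
    echo "warning: $folder overlaps your PATH"
  fi
done
```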

### Allow a website or server

To let sandboxed commands connect to a website or server, allow its host name, such as `example.com`. In the Manual permission mode, a command that tries to connect to a host you haven't allowed can bring up the **Network request outside of sandbox** prompt. The **Yes** option allows that host for the session.

> [!WARNING]
>
> A command can send anything it reads to a host you allow, so avoid broad hosts such as `github.com`.

To allow hosts ahead of time, list them in `sandbox.network.allowedDomains` in `~/.claude/settings.json`. In this example, `example.com` matches only that host, and `*.example.com` matches subdomains such as `www.example.com`.

```json
{
  "sandbox": {
    "network": {
      "allowedDomains": ["example.com", "*.example.com"]
    }
  }
}
```
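
To see what those two entries cover, you can mimic them with shell patterns. This sketch is an analogy, not Claude Code's matching logic. The `check_host` helper and the host `notexample.com` are hypothetical.

```bash
# check_host is a hypothetical helper that mimics the two allowedDomains entries.
# Assumption: shell patterns stand in for Claude Code's own matching.
check_host() {
  case "$1" in
    example.com | *.example.com) echo "listed" ;;
    *) echo "not listed" ;;
  esac
}

check_host example.com       # listed, by the first entry
check_host www.example.com   # listed, by the second entry
check_host notexample.com    # not listed (hypothetical host)
```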

### Block hosts you haven't allowed

By default, your [permission mode decides on hosts you haven't allowed](/docs/en/sandbox-reference#hosts-outside-your-allowed-domains), so a command can reach the network even when you've allowed no hosts. To refuse those hosts with no prompt, set [`sandbox.network.strictAllowlist`](/docs/en/settings-reference#sandbox-network-strictallowlist) to `true` in `~/.claude/settings.json`.
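
A minimal sketch, assuming `example.com` is the only host your commands need. Other hosts you haven't allowed are refused with no prompt.

```json
{
  "sandbox": {
    "network": {
      "allowedDomains": ["example.com"],
      "strictAllowlist": true
    }
  }
}
```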

### Deny access to your credentials

Claude Code v2.1.341 and later [hide common credential locations by default](/docs/en/sandbox-reference#credentials-hidden-by-default). Sandboxed commands can still read your other credential files and see secrets you exported as environment variables. To limit that access, deny each file, folder, and variable in the [`sandbox.credentials`](/docs/en/settings-reference#sandbox-credentials) setting in `~/.claude/settings.json`.
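
To find variables worth denying, you can list exported names that look like secrets. This sketch assumes such names contain `TOKEN`, `SECRET`, `PASSWORD`, or `KEY`, so it can miss some secrets and flag harmless variables. `secret_like_names` is a hypothetical helper name.

```bash
# secret_like_names is a hypothetical helper, not part of Claude Code.
# It prints variable names only, never their values.
# Assumption: secret names contain one of these four words.
secret_like_names() {
  awk 'BEGIN {
    for (name in ENVIRON)
      if (toupper(name) ~ /TOKEN|SECRET|PASSWORD|KEY/) print name
  }' | sort
}

secret_like_names
```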

This `sandbox.credentials` setting denies two credential locations and one variable.

```json
{
  "sandbox": {
    "credentials": {
      "files": [
        {"path": "~/.git-credentials", "mode": "deny"},
        {"path": "~/.kube", "mode": "deny"}
      ],
      "envVars": [{"name": "GITHUB_TOKEN", "mode": "deny"}]
    }
  }
}
```

To block Claude's Read tool too, add a [`Read` deny rule](/docs/en/permissions#read-and-edit).
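
A minimal sketch, assuming you want to cover the same two locations. Check the patterns against the permissions page before you rely on them.

```json
{
  "permissions": {
    "deny": ["Read(~/.git-credentials)", "Read(~/.kube/**)"]
  }
}
```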

## Control what runs outside the sandbox

Some commands, such as ones you exclude, can run outside the sandbox with no sandbox limits.

### Run a program outside the sandbox

To run a program that fails inside the sandbox, add a pattern for its command to `sandbox.excludedCommands` in `~/.claude/settings.json`. First, try [allowing the folders](#allow-writes-to-another-folder) and [hosts](#network-isolation) that the program needs, because that keeps the command sandboxed.

> [!WARNING]
>
> An excluded command runs with no sandbox limits. It goes through your permission rules and permission mode, which can approve it with no prompt. Claude can edit a script or Docker Compose file first, then run it unsandboxed. Keep each pattern as narrow as the program allows.

This `excludedCommands` pattern runs `docker compose` commands outside the sandbox. End a pattern with ` *` to match the command with or without arguments.

```json
{
  "sandbox": {
    "excludedCommands": ["docker compose *"]
  }
}
```
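
A narrower sketch, assuming Claude only needs to list containers and read their logs. With these patterns, other subcommands such as `docker compose up` shouldn't match and would stay sandboxed.

```json
{
  "sandbox": {
    "excludedCommands": ["docker compose ps *", "docker compose logs *"]
  }
}
```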

Some forms of a matching command [can stay sandboxed](/docs/en/settings-reference#sandbox-excludedcommands), such as one chained after another command with `&&`. On Linux and WSL2, Claude Code ignores the list while the [`CLAUDE_CODE_SUBPROCESS_ENV_SCRUB`](/docs/en/env-vars#variables) variable is set to `1`.

### Turn off unsandboxed retries

By default, Claude can ask to retry a command outside the sandbox, such as after the command fails. In the Manual permission mode, you see a prompt. In a terminal, its title includes the word **unsandboxed**. A matching [allow rule](/docs/en/permissions), auto mode's classifier, or `bypassPermissions` mode can approve the request with no prompt.

To keep these retries inside the sandbox, turn on strict sandbox mode with the **Strict sandbox mode** option on the **Overrides** tab of `/sandbox`. Commands you [exclude](#run-commands-outside-the-sandbox-with-excludedcommands) and commands you type [after `!`](/docs/en/interactive-mode#shell-mode-with-prefix) can still run outside it. To set strict sandbox mode in a settings file, set [`sandbox.allowUnsandboxedCommands`](/docs/en/settings-reference#sandbox-allowunsandboxedcommands) to `false` in `~/.claude/settings.json`.
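
A minimal sketch of the settings file version, assuming you also turn sandboxing on in the same file.

```json
{
  "sandbox": {
    "enabled": true,
    "allowUnsandboxedCommands": false
  }
}
```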

### Require a working sandbox

By default, Claude's commands run unsandboxed when the sandbox fails its [startup check](/docs/en/settings-reference#sandbox-failifunavailable), such as when bubblewrap isn't installed. When that happens, `/status` shows a **Sandbox not running** line with the reason. That line requires Claude Code v2.1.327 or later.

To make Claude Code refuse to start in that case, set [`sandbox.failIfUnavailable`](/docs/en/settings-reference#sandbox-failifunavailable) to `true` in `~/.claude/settings.json`.
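
A minimal sketch, assuming you want sandboxing on across projects and never silently skipped at startup.

```json
{
  "sandbox": {
    "enabled": true,
    "failIfUnavailable": true
  }
}
```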

## Related resources

These pages cover settings, fixes, and team setup.

* [Bash sandboxing reference](/docs/en/sandbox-reference): default file and network access, what each permission mode does, and where sandbox settings live
* [Troubleshoot Bash sandboxing](/docs/en/sandbox-troubleshooting): fixes for specific error messages
* [Require Bash sandboxing for your organization](/docs/en/sandbox-admin-config): managed settings for teams