# Troubleshoot Bash sandboxing
Source: https://code.claude.com/docs/en/sandbox-troubleshooting

Fix sandboxed commands that fail in Claude Code, including blocked hosts, git errors, and Bash sandboxing startup errors.

With [Bash sandboxing](/docs/en/sandboxing) on, Claude's shell commands run in a sandbox, which limits where they can write and which websites or servers, called hosts, they can reach.

> [!WARNING]
>
> Commands matching a pattern in the [`sandbox.excludedCommands` setting](/docs/en/sandbox-setup#run-commands-outside-the-sandbox-with-excludedcommands) can run unsandboxed, with the same access to files and hosts that you have, so keep patterns narrow.

## Find your error

To read a failed command's error, press `Ctrl+O` to open the [transcript viewer](/docs/en/interactive-mode#transcript-viewer).

The following table links each error or symptom to its fix:

| What you see | Fix |
| :- | :- |
| `CONNECT tunnel failed, response 403`, `Connection blocked by network allowlist`, or a reason from the sandbox network proxy, such as `host is on the deny list` | [Allow the host](#connection-blocked-by-network-allowlist) |
| A sandboxed Git command fails over SSH, or `Permission denied (publickey)` | [Check SSH access](#git-over-ssh-fails) |
| `Network is unreachable`, `Could not resolve host`, or `Operation not permitted` from `ssh`, `dig`, or a database client | [Run the program unsandboxed](#tools-that-ignore-the-proxy) |
| A sandboxed command can't reach a server on localhost | [Fix localhost access](#a-command-fails-to-reach-a-server-on-localhost) |
| `resolved to a loopback address` | [Add the IP address](#hostnames-that-resolve-to-local-addresses) |
| `gh`, `gcloud`, or `terraform` fails TLS verification on macOS | [Run the program unsandboxed](#go-based-clis-fail-tls-verification-on-macos) |
| `aws`, `gcloud`, `az`, or `vault` reports missing credentials, or `No private key found` | [Open the credentials the command needs](#a-command-says-you-arent-logged-in) |
| `gpg: signing failed: No secret key` | [Commit outside the sandbox](#gpg-no-secret-key) |
| `jest` hangs or fails | `watchman` is incompatible with the sandbox. Run `jest --no-watchman` instead. |
| `docker` commands fail | [Run `docker` unsandboxed](#docker-commands-fail) |
| `No usable sandbox!`, `cannot clone: Operation not permitted`, or `unshare: unshare failed: Operation not permitted` | [Fix user namespace errors](#chromium-or-rootless-podman-fails-inside-the-sandbox-on-linux) |
| `Read-only file system`, `Device or resource busy`, or `Operation not permitted` when writing a file | [Fix the write path](#read-only-file-system) |
| `Sandboxed commands can't write through your symlinked home folder` | [Add real paths](#symlinked-home-directory) |
| `unable to unlink old` | [Finish outside Claude Code](#a-git-command-fails-with-unable-to-unlink-old) |
| `could not lock config file .git/config` | [Run the command outside Claude Code](#could-not-lock-config-file) |
| `Unable to create '…/index.lock'` | [Restart at the repository root](#git-index-lock) |
| Empty read-only files appear in your project | [Remove leftover files](#empty-read-only-files) |
| `HEAD`, `objects`, or `refs` renamed or deleted after a sandboxed command ends | [Recreate or rename the entry](#a-folder-named-objects-or-refs-disappears-after-a-command) |
| `/sandbox` shows only the **Dependencies** tab, or `/status` lists `Sandbox not running` | [Fix the reason, then restart](#commands-run-unsandboxed) |
| `Ubuntu's AppArmor restriction on user namespaces stops bubblewrap here`, `setting up uid map: Permission denied`, or `loopback: Failed RTM_NEWADDR: Operation not permitted` | [Fix the AppArmor restriction](#apparmor-restriction-stops-bubblewrap) |
| `apply-seccomp: write /proc/self/setgroups` on Ubuntu | [Replace Ubuntu's AppArmor profile for bubblewrap](#add-an-apparmor-profile-for-bubblewrap) |
| `Can't mount proc on /newroot/proc` | [See the nested sandbox setting](#bubblewrap-fails-to-start-inside-a-container) |
| `sandbox required but unavailable` | [Fix the reason, or use WSL2](#sandbox-required-but-unavailable) |
| `Sandbox is required` | [Fix the reason, then restart](#commands-refused-with-sandbox-is-required) |
| `Sandboxing is disabled for the rest of this session` | [Restart Claude Code](#sandbox-is-enabled-but-failed-to-initialize) |
| `Sandbox settings can't be changed here` or `Sandbox settings are overridden by a higher-priority configuration` | [Find where the keys are set](#sandbox-settings-overridden) |
| `Sandboxing needs WSL2` or `Sandboxing requires WSL2` | [Move to WSL2](#sandboxing-needs-wsl2) |
| `Sandbox settings not changed` | [Fix the JSON or folder](#sandbox-settings-not-changed) |

> [!NOTE]
>
> If your organization [requires Bash sandboxing](/docs/en/sandbox-admin-config#repository-settings-under-an-admin-required-sandbox), save your fixes from this page in `~/.claude/settings.json`. When Bash sandboxing is required, Claude Code can ignore changes saved in a project's `.claude` settings files.
>
> Only an admin who edits managed settings can change a setting that [managed settings lock](/docs/en/sandbox-admin-config#keep-developers-from-widening-the-policy).

## Network errors in sandboxed commands

When a sandboxed command can't connect to a host, check whether you [allowed the host](/docs/en/sandbox-setup#network-isolation) and whether the program that the command runs uses the [sandbox network proxy](/docs/en/sandbox-reference#sandbox-network-proxy).

### `response 403` or `Connection blocked by network allowlist`

A sandboxed command's request fails with `CONNECT tunnel failed, response 403`.

**What to do:**

1. [Add the host](/docs/en/sandbox-setup#network-isolation) to the [`sandbox.network.allowedDomains` list](/docs/en/settings-reference#sandbox-network-alloweddomains).
2. If the request still fails, ask Claude why the [sandbox network proxy](/docs/en/sandbox-reference#sandbox-network-proxy) refused the host.
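
The following is a minimal sketch of step 1, assuming the dotted setting name maps to nested JSON keys. The host names and the scratch file path are hypothetical. Merge the fragment into your existing settings file instead of overwriting that file.

```bash
# Hypothetical scratch file. Merge its contents into your settings file by hand.
fragment="${TMPDIR:-/tmp}/allow-host.json"

# Assumption: sandbox.network.allowedDomains maps to these nested keys.
# Both hosts are hypothetical placeholders.
cat > "$fragment" <<'EOF'
{
  "sandbox": {
    "network": {
      "allowedDomains": ["registry.example.com", "api.example.com"]
    }
  }
}
EOF

cat "$fragment"
```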

This table shows fixes for reasons the proxy can give:

| Reason | Fix |
| :- | :- |
| `host is on the deny list` | Remove the host from the [`sandbox.network.deniedDomains` list](/docs/en/settings-reference#sandbox-network-denieddomains) or remove the `WebFetch(domain:...)` deny rule for the host |
| `not in this command's allowed_domains` | In the auto permission mode, ask Claude to [rerun the command with the host in the command's `allowed_domains` parameter](/docs/en/sandbox-reference#per-command-allowed-domains-in-auto-mode) |
| `only managed settings can add it` | An admin needs to add the host to managed settings |
| `For AWS STS and IAM the sandbox signs only GetCallerIdentity, because other calls can return credentials it cannot mask` | To allow [other STS and IAM calls](/docs/en/settings-reference#sandbox-credentials-awspairs), add the STS or IAM host named in the message to the `injectHosts` list on the access key ID's [`sandbox.credentials.envVars` entry](/docs/en/settings-reference#sandbox-credentials-envvars). The list replaces the default of every allowed host, so include the other hosts the access key needs, such as `*.amazonaws.com`. If managed settings mask the access key ID, an admin needs to add the host |

### Sandboxed Git commands fail over SSH

**What to do:** check each of the following:

* **Git host**: add the host to the [`sandbox.network.allowedDomains` list](/docs/en/settings-reference#sandbox-network-alloweddomains) with no port. An entry such as `github.com:443` excludes port 22. If your Bitbucket Cloud remote uses `ssh.bitbucket.org`, add that host too, because an entry for `bitbucket.org` doesn't cover it.
* **Corporate proxy**: confirm that your corporate proxy permits port 22.
* **SSH key**: Claude Code v2.1.341 and later hide most of the `~/.ssh` folder by default, so add your key file and any `~/.ssh/config` file to the [`sandbox.filesystem.allowRead` list](/docs/en/settings-reference#sandbox-filesystem-allowread) in `~/.claude/settings.json`. Any sandboxed command can then read that key. Also confirm that no [`sandbox.credentials`](/docs/en/sandbox-setup#protect-credentials) or [`sandbox.filesystem.denyRead`](/docs/en/settings-reference#sandbox-filesystem-denyread) entry blocks reads of your SSH key file.
* **SSH agent**: use a key file, because the SSH agent's socket is blocked by default.
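
The Git host and SSH key checks can be sketched as one fragment for `~/.claude/settings.json`. It assumes a GitHub remote, a key named `id_ed25519`, and dotted setting names that map to nested JSON keys. The scratch file path is hypothetical.

```bash
# Hypothetical scratch file. Merge its contents into ~/.claude/settings.json by hand.
fragment="${TMPDIR:-/tmp}/git-over-ssh.json"

# The host has no port, so port 22 isn't excluded.
# Assumption: your key is ~/.ssh/id_ed25519. Any sandboxed command can read it.
cat > "$fragment" <<'EOF'
{
  "sandbox": {
    "network": {
      "allowedDomains": ["github.com"]
    },
    "filesystem": {
      "allowRead": ["~/.ssh/id_ed25519", "~/.ssh/config"]
    }
  }
}
EOF

cat "$fragment"
```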

If Git still fails after these checks, remove those `allowRead` entries and use one of these fixes:

* **HTTPS remote**: switch to an HTTPS remote in a terminal outside Claude Code.
* **Unsandboxed Git commands**: add `git fetch *`, `git pull *`, and `git push *` to the [`sandbox.excludedCommands` list](/docs/en/sandbox-setup#run-commands-outside-the-sandbox-with-excludedcommands). Excluded Git commands can reach any host. Have Claude omit `cd` and `git -C` from these commands, because either one can keep them sandboxed.
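
For the HTTPS fix, this sketch converts an SSH remote URL to its HTTPS form. It assumes the `user@host:path` URL style and a Git host that serves HTTPS on the same host name and path. The `ssh_to_https` helper and the repository name are hypothetical.

```bash
# Hypothetical helper: turn user@host:path into https://host/path.
# Assumption: the host serves HTTPS on the same name and path.
ssh_to_https() {
  rest=${1#*@}       # Drop the user name and the @ sign.
  host=${rest%%:*}   # Keep the text before the first colon.
  path=${rest#*:}    # Keep the text after the first colon.
  printf 'https://%s/%s\n' "$host" "$path"
}

# Hypothetical repository.
ssh_to_https 'git@github.com:example-org/example-repo.git'
```

If the printed URL looks right, apply it outside Claude Code with `git remote set-url origin "$(ssh_to_https "$(git remote get-url origin)")"`.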

### A database client, `ssh`, or `dig` can't reach an allowed host

Programs such as plain `ssh`, `dig`, and most database drivers ignore the [sandbox network proxy](/docs/en/sandbox-reference#sandbox-network-proxy). Connections from these programs to allowed hosts fail with errors such as `Network is unreachable`, `Could not resolve host`, or `Operation not permitted`.

**What to do:** add a pattern that matches the command to the [`sandbox.excludedCommands` list](/docs/en/sandbox-setup#run-commands-outside-the-sandbox-with-excludedcommands).
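
This sketch shows one way to keep such a pattern narrow by naming the database host in it. The `psql` client, the host, and the scratch file path are hypothetical, and it assumes that a pattern can include arguments before the trailing `*`.

```bash
# Hypothetical scratch file. Merge its contents into your settings file by hand.
fragment="${TMPDIR:-/tmp}/exclude-db-client.json"

# Assumption: a pattern can include arguments before the trailing *.
# The client and host are hypothetical placeholders.
cat > "$fragment" <<'EOF'
{
  "sandbox": {
    "excludedCommands": ["psql -h db.example.com *"]
  }
}
EOF

cat "$fragment"
```

A pattern that names the host matches fewer commands than `psql *`, so fewer commands run with your full access.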

### A sandboxed command can't reach a server on localhost

**What to do:** macOS has one fix, and Linux and WSL2 have another:

* **macOS**: set the [`sandbox.network.allowLocalBinding` setting](/docs/en/settings-reference#sandbox-network-allowlocalbinding) to `true`. This setting opens every localhost port to sandboxed commands.
* **Linux and WSL2**: each sandboxed command gets a localhost separate from your computer's, so add a pattern for the command to the [`sandbox.excludedCommands` list](/docs/en/sandbox-setup#run-commands-outside-the-sandbox-with-excludedcommands).
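
The two platform fixes can be sketched as a helper that prints the matching settings fragment. The `localhost_fragment` name and the `curl` command are hypothetical, and the sketch assumes that dotted setting names map to nested JSON keys.

```bash
# Hypothetical helper: print a settings fragment for the given `uname -s` value.
# Assumption: dotted setting names map to nested JSON keys.
localhost_fragment() {
  case "$1" in
    Darwin)
      # Opens every localhost port to sandboxed commands.
      echo '{"sandbox": {"network": {"allowLocalBinding": true}}}'
      ;;
    Linux)
      # WSL2 also reports Linux. The curl command is a hypothetical placeholder.
      echo '{"sandbox": {"excludedCommands": ["curl http://localhost:3000/health"]}}'
      ;;
    *)
      echo "no fragment for $1" >&2
      return 1
      ;;
  esac
}

localhost_fragment "$(uname -s)"
```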

### `resolved to a loopback address`

The [sandbox network proxy](/docs/en/sandbox-reference#sandbox-network-proxy) refused an allowed hostname that points to your own computer.

**What to do:** add the hostname's IP address and port beside the hostname in the [`sandbox.network.allowedDomains` list](/docs/en/settings-reference#sandbox-network-alloweddomains), such as `["myapp.test:3000", "127.0.0.1:3000"]`.
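
As a minimal sketch, this helper builds the paired entries from a hostname, its IP address, and a port. The `loopback_fragment` name is hypothetical, and the nested JSON keys are assumed from the dotted setting name.

```bash
# Hypothetical helper. Arguments: hostname, IP address, port.
# Assumption: sandbox.network.allowedDomains maps to these nested keys.
loopback_fragment() {
  printf '{"sandbox": {"network": {"allowedDomains": ["%s:%s", "%s:%s"]}}}\n' \
    "$1" "$3" "$2" "$3"
}

loopback_fragment myapp.test 127.0.0.1 3000
```

On Linux, `getent hosts myapp.test` prints the address that the hostname resolves to.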

## Programs that fail in sandboxed commands

Some programs, such as `gh`, `docker`, and Chromium, need access that Bash sandboxing blocks by default.

### `gh`, `gcloud`, or `terraform` fails TLS verification on macOS

On macOS, programs such as `gh`, `gcloud`, and `terraform` can fail TLS verification. By default, Bash sandboxing blocks access to the macOS service that verifies TLS certificates.

**What to do:** add a pattern such as `gh *` to the [`sandbox.excludedCommands` list](/docs/en/sandbox-setup#run-commands-outside-the-sandbox-with-excludedcommands), so the program runs unsandboxed. If you use a custom TLS proxy and certificate authority, see the [`sandbox.enableWeakerNetworkIsolation` setting](/docs/en/settings-reference#sandbox-enableweakernetworkisolation). That setting can let data leave the sandbox through the macOS certificate verification service.

### A command says you aren't logged in

Commands such as `aws`, `gcloud`, `az`, and `vault` can report missing credentials inside the sandbox while you're logged in. The sandbox [hides their saved credentials by default](/docs/en/sandbox-reference#credentials-hidden-by-default), so logging in again doesn't help. On macOS, `gcloud` can fail with `gcloud failed to load` for the same reason.

**What to do:** for commands such as `aws` and `vault`, add [the tool's credential location](/docs/en/sandbox-reference#credentials-hidden-by-default) to [`sandbox.filesystem.allowRead`](/docs/en/settings-reference#sandbox-filesystem-allowread) in your user settings. Any sandboxed command can then read that location. If your organization [restricts `allowRead` to managed settings](/docs/en/settings-reference#sandbox-filesystem-allowmanagedreadpathsonly), ask your administrator.

These cases need an extra step or a different one:

* **`gcloud` and `az`**: add the commands you need, such as `gcloud projects list` or `az account show`, to [`sandbox.excludedCommands`](/docs/en/sandbox-setup#run-commands-outside-the-sandbox-with-excludedcommands), which runs them with your full access. Don't allow writes to `~/.config/gcloud` or `~/.azure`, because a sandboxed command could leave code there that the tool later runs outside the sandbox.
* **AWS profiles that assume a role or use SSO**: also create `~/.aws/cli/cache` and add it to [`sandbox.filesystem.allowWrite`](/docs/en/settings-reference#sandbox-filesystem-allowwrite). For SSO, add `~/.aws/sso/cache` too. Any sandboxed command can then replace the cached credentials, or leave a symlink there that later makes `aws` write a file outside the sandbox.
* **Commits signed with an SSH key file**: these fail with the message `No private key found`. Add the private key file to `sandbox.filesystem.allowRead`.

You can also add a command to [`sandbox.excludedCommands`](/docs/en/sandbox-setup#run-commands-outside-the-sandbox-with-excludedcommands) to run it outside the sandbox. An `aws` command with `--profile` or an `AWS_PROFILE=` prefix stays sandboxed under an `aws *` pattern, so use `allowRead` and `allowWrite` for that command instead.
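
For an AWS profile that uses SSO, the setup might look like the following sketch. It assumes that `~/.aws` is the location to open for reads and that dotted setting names map to nested JSON keys. The scratch file path is hypothetical.

```bash
# Run this outside the sandbox so the cache folders exist before you allow writes.
mkdir -p ~/.aws/cli/cache ~/.aws/sso/cache

# Hypothetical scratch file. Merge its contents into ~/.claude/settings.json by hand.
fragment="${TMPDIR:-/tmp}/aws-sso.json"

# Assumption: ~/.aws is the credential location to open for reads.
# Writes are limited to the two cache folders.
cat > "$fragment" <<'EOF'
{
  "sandbox": {
    "filesystem": {
      "allowRead": ["~/.aws"],
      "allowWrite": ["~/.aws/cli/cache", "~/.aws/sso/cache"]
    }
  }
}
EOF

cat "$fragment"
```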

> [!WARNING]
>
> Run login commands outside the sandbox. On Linux and WSL2, a file that a sandboxed command writes into a [hidden folder](/docs/en/sandbox-reference#credentials-hidden-by-default) can be discarded without an error.
>
> On Linux and WSL2, if a Git repository tracks files in a hidden folder, sandboxed `git` shows them as deleted, and `git commit -a` can commit the deletion.

### A GPG-signed commit fails with `No secret key`

GPG-signed commits can fail with `gpg: signing failed: No secret key` because `~/.gnupg` is [hidden by default](/docs/en/sandbox-reference#credentials-hidden-by-default).

**What to do:** make the commit outside the sandbox: run `git commit` in your own terminal, or approve an [unsandboxed retry](/docs/en/sandbox-setup#the-unsandboxed-retry-escape-hatch) if Claude offers one.

### `docker` commands fail

**What to do:** add a pattern that matches only the `docker` commands you need, such as `docker compose *`, to the [`sandbox.excludedCommands` list](/docs/en/sandbox-setup#run-commands-outside-the-sandbox-with-excludedcommands), so they run unsandboxed. Have Claude omit `cd` from these commands, because `cd` [can keep the command sandboxed](/docs/en/settings-reference#sandbox-excludedcommands).

### Chromium or rootless Podman fails on Linux

On Linux and WSL2, programs that create user namespaces, such as Chromium and rootless Podman, can fail in a sandboxed command.

**What to do:** each of these errors has a different fix:

| Error | Fix |
| :- | :- |
| Chromium: `No usable sandbox!` | Pass the `--no-sandbox` flag, which turns off Chromium's sandbox for web content |
| Podman: `cannot clone: Operation not permitted` | Add a pattern that matches only the Podman commands you need, such as `podman build *`, to the [`sandbox.excludedCommands` list](/docs/en/sandbox-setup#run-commands-outside-the-sandbox-with-excludedcommands) |
| `unshare: unshare failed: Operation not permitted` | See the [`sandbox.allowNestedUserNamespaces` setting](/docs/en/settings-reference#sandbox-allownestedusernamespaces). That setting can let code escape the sandbox |

## Git and file errors in sandboxed commands

With Bash sandboxing on, a sandboxed command can fail when it writes outside the [writable folders](/docs/en/sandbox-reference#filesystem-isolation), or to a [protected path](/docs/en/sandbox-reference#protected-paths) such as `.git/config`.

### `Read-only file system`, `Device or resource busy`, or `Operation not permitted` when writing a file

**What to do:** find the path that the command tried to write to, then use the fix for that kind of path:

* **A [hidden credential folder](/docs/en/sandbox-reference#credentials-hidden-by-default), such as `~/.aws`**: run the command outside Claude Code.
* **Another folder outside the writable folders**: add the folder to the [`sandbox.filesystem.allowWrite` list](/docs/en/sandbox-setup#allow-writes-to-another-folder). On Linux and WSL2, make sure the folder exists.
* **A [protected path](/docs/en/sandbox-reference#protected-paths)**: edit that file outside Claude Code.
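
The fix for a folder outside the writable folders can be sketched in two steps: create the folder, then allow it. The `~/build-cache` folder and the scratch file path are hypothetical, and the nested JSON keys are assumed from the dotted setting name.

```bash
# Hypothetical folder. On Linux and WSL2, it needs to exist.
mkdir -p ~/build-cache

# Hypothetical scratch file. Merge its contents into your settings file by hand.
fragment="${TMPDIR:-/tmp}/allow-write.json"

# Assumption: sandbox.filesystem.allowWrite maps to these nested keys.
cat > "$fragment" <<'EOF'
{
  "sandbox": {
    "filesystem": {
      "allowWrite": ["~/build-cache"]
    }
  }
}
EOF

cat "$fragment"
```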

### Writes to an allowed path fail when your home directory is behind a symlink

If the path to your home directory goes through a symlink, sandboxed commands can't write to `~/` paths that you allow with [`allowWrite`](/docs/en/settings-reference#sandbox-filesystem-allowwrite), [`permissions.additionalDirectories`](/docs/en/settings-reference#permissions-additionaldirectories), or an [`Edit` rule](/docs/en/permissions#read-and-edit). On Claude Code v2.1.341 or later, the CLI warns `Sandboxed commands can't write through your symlinked home folder`. To list the affected paths, run `/status` in a CLI session.

To allow the writes, keep your `~/` allow and deny entries and add their real paths. If an administrator manages your sandbox settings, ask them to follow these steps. Update the deny entries before the allowed paths:

1. In your shell, run `cd ~ && /bin/pwd -P` to find your home directory's real path, such as `/data/you`.
2. For each deny entry that matches, contains, or is inside an allowed path, add that entry's real path beside it. Otherwise the sandbox may not enforce the entry. Check [`denyRead`](/docs/en/settings-reference#sandbox-filesystem-denyread), [`denyWrite`](/docs/en/settings-reference#sandbox-filesystem-denywrite), [`credentials.files`](/docs/en/settings-reference#sandbox-credentials-files), and the `Read` and `Edit` deny rules in each [settings file](/docs/en/settings). In a permission rule, start the real path with `//`, as in `Read(//data/you/work/secrets/**)`.
3. Add the real path of each allowed `~/` path. For example, add `/data/you/work` beside `~/work` in `allowWrite`, or `Edit(//data/you/work/**)` beside `Edit(~/work/**)`. Do the same for [`allowRead`](/docs/en/settings-reference#sandbox-filesystem-allowread) entries inside those paths.
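
The path translation in these steps can be sketched as a small helper. The `real_entry` name is hypothetical, and the sketch assumes that every symlink is in the path to your home directory, not in folders below it.

```bash
# Hypothetical helper: print the real path for a ~/ entry.
# Assumption: no folder below the home directory is itself a symlink.
real_entry() {
  real_home=$(cd ~ && /bin/pwd -P) || return 1
  printf '%s/%s\n' "$real_home" "${1#"~/"}"
}

# Deny entry first. The extra leading slash gives the // form for permission rules.
printf 'Read(/%s/**)\n' "$(real_entry '~/work/secrets')"

# Then the allowed path, as an allowWrite entry and as an Edit rule.
real_entry '~/work'
printf 'Edit(/%s/**)\n' "$(real_entry '~/work')"
```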

### `unable to unlink old`

During a merge or checkout, Bash sandboxing blocked Git from replacing a file, such as a file at a [protected path](/docs/en/sandbox-reference#protected-paths). Git can print `unable to unlink old`, switch branches, and leave the blocked file unchanged.

**What to do:** open a terminal outside Claude Code and follow these steps:

1. Check `git status` for partially updated files.
2. Check `git stash list` for stashed changes.
3. Finish the merge or checkout in the same terminal.
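
Steps 1 and 2 can be sketched as one read-only report. The `report_git_state` helper is hypothetical, and the check for an unfinished merge is an addition to the steps above.

```bash
# Hypothetical helper: show what Git left unfinished. It changes no tracked files.
report_git_state() {
  echo '== Changed files =='
  git status --short
  echo '== Stashes =='
  git stash list
  # MERGE_HEAD exists only while a merge is in progress.
  if git rev-parse -q --verify MERGE_HEAD > /dev/null; then
    echo 'A merge is in progress'
  fi
}
```

Run `report_git_state` inside the repository, in a terminal outside Claude Code.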

### `could not lock config file .git/config`

Git commands such as `git config` and `git remote add` write to `.git/config`, which is a [protected path](/docs/en/sandbox-reference#protected-paths).

**What to do:** run these Git commands in a terminal outside Claude Code.

### `Unable to create '…/index.lock'`

If you started Claude Code in a subfolder of a Git repository, the repository's `.git` folder can be outside the writable folders.

**What to do:** restart Claude Code at the root of the repository or worktree.
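
As a minimal sketch, this helper asks Git for the root folder and starts Claude Code there. The `claude_at_root` name is hypothetical, and it assumes that `claude` is on your `PATH`.

```bash
# Hypothetical helper: start Claude Code at the repository or worktree root.
# Assumption: the claude command is on PATH.
claude_at_root() {
  root=$(git rev-parse --show-toplevel) || return 1
  # The subshell leaves your terminal's current folder unchanged.
  (cd "$root" && claude)
}
```

Run `claude_at_root` from any subfolder of the repository.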

### Empty read-only files appear in your project

On Linux and WSL2, while a sandboxed command runs, you can see 0-byte read-only placeholder files at denied paths where no file existed yet, such as a [protected path](/docs/en/sandbox-reference#protected-paths).

A placeholder can stay behind, such as when you [move the session to the background](/docs/en/agent-view#send-the-session-to-the-background) while a sandboxed background command is still running. Until you delete a leftover placeholder, creating a file or folder with the same name can fail, even in a later session.

**What to do:** if placeholder files remain after the command ends, follow these steps:

1. Run `claude doctor` in the folder where the session started.
2. Follow the [steps to remove these sandbox mask files](/docs/en/errors#stale-sandbox-mask-files-left-by-a-killed-session).
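
To look for candidates yourself, this sketch lists empty files that their owner can't write to. It assumes that placeholders have no owner write permission. The `list_placeholders` helper is hypothetical and can also list files that aren't placeholders, so it deletes nothing.

```bash
# Hypothetical helper: list 0-byte regular files without owner write permission.
# Assumption: placeholders match this description. Other files can match too.
list_placeholders() {
  find "${1:-.}" -type f -size 0c ! -perm -200
}
```

Run `list_placeholders` in the folder where the session started, and compare the list with the `claude doctor` output before you delete anything.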

### `HEAD`, `objects`, or `refs` renamed or deleted after a sandboxed command ends

After a sandboxed command ends, Claude Code can rename or delete a new `HEAD`, `objects`, or `refs` entry, including one you created, because these entries can make a folder look like a bare Git repository.

**What to do:** use the fix for the kind of entry that changed:

* **File, link, or empty folder**: close Claude Code sessions in the folder that held the entry, then recreate the deleted entry. Use the same fix for a new `.git` file or empty `.git` folder, which Claude Code can also delete.
* **`objects` or `refs` folder with contents**: the folder can be renamed to `<name>.claude-sandbox-quarantine-<hex>`, contents intact. Close Claude Code sessions in the parent folder, move the `HEAD` file or symlink out of the parent folder, and rename the quarantined folder to `<name>`.
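
The fix for a quarantined folder can be sketched as follows, assuming you already closed the Claude Code sessions in the parent folder. The `restore_quarantined` helper and its arguments are hypothetical.

```bash
# Hypothetical helper. Arguments: parent folder, quarantined folder name,
# and an existing folder outside the parent that receives HEAD.
# Assumption: no Claude Code session is open in the parent folder.
restore_quarantined() {
  parent=$1
  quarantined=$2
  backup=$3
  # Strip the quarantine suffix to recover the original name.
  name=${quarantined%%.claude-sandbox-quarantine-*}

  if [ -e "$parent/$name" ]; then
    echo "$parent/$name already exists" >&2
    return 1
  fi
  # -L also catches a HEAD symlink whose target is missing.
  if [ -e "$parent/HEAD" ] || [ -L "$parent/HEAD" ]; then
    mv "$parent/HEAD" "$backup/" || return 1
  fi
  mv "$parent/$quarantined" "$parent/$name"
}
```

Pass the quarantined folder's full name, including its hex suffix, as the second argument.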

To keep a new `objects` or `refs` folder, start Claude Code sessions with no `HEAD` file or symlink beside the folder, and don't leave the folder empty.

## Bash sandboxing startup and mid-session errors

Bash sandboxing can fail when Claude Code starts, or stop working later in a session. On Linux and WSL2, [install the `bubblewrap` and `socat` packages](/docs/en/sandbox-setup#set-up-linux-and-wsl2) before you try the fixes in this section.
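
This sketch checks for both programs. The `bubblewrap` package installs a binary named `bwrap`. The `missing_tools` helper is hypothetical and assumes that both programs belong on your `PATH`.

```bash
# Hypothetical helper: print each argument that isn't found as a command.
# Assumption: the programs are expected on PATH.
missing_tools() {
  for tool in "$@"; do
    command -v "$tool" > /dev/null 2>&1 || echo "$tool"
  done
}

# No output means both programs were found.
missing_tools bwrap socat
```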

### Commands run unsandboxed with Bash sandboxing on

`/sandbox` shows only the **Dependencies** tab, or `/status` lists `Sandbox not running`. Either means Bash sandboxing failed to start, and Claude's shell commands can run unsandboxed.

**What to do:** fix the reason for the failure that `/sandbox` or `/status` shows, then restart Claude Code.

### `Ubuntu's AppArmor restriction on user namespaces stops bubblewrap here`

Ubuntu's AppArmor restriction on user namespaces is on if `sysctl kernel.apparmor_restrict_unprivileged_userns` returns `1`. With that restriction on, bubblewrap can also print `setting up uid map: Permission denied` or `loopback: Failed RTM_NEWADDR: Operation not permitted`. While the restriction stops bubblewrap, Claude's shell commands run unsandboxed unless the [`sandbox.failIfUnavailable` setting](/docs/en/settings-reference#sandbox-failifunavailable) is on.

**What to do:**

1. [Add an AppArmor profile](#add-an-apparmor-profile-for-bubblewrap). Skip this step if your managed settings set [`sandbox.bwrapPath`](/docs/en/settings-reference#sandbox-bwrappath) to a path other than `/usr/bin/bwrap`.
2. If the restriction still stops bubblewrap, run `sudo sysctl -w kernel.apparmor_restrict_unprivileged_userns=0` and restart Claude Code. That command disables the restriction for every program until you restart your computer.

#### Add an AppArmor profile for bubblewrap

On Ubuntu, add an AppArmor profile if AppArmor stops [bubblewrap](/docs/en/sandbox-setup#set-up-linux-and-wsl2) or if sandboxed commands fail with `apply-seccomp: write /proc/self/setgroups`. Until you remove the profile that you add, programs other than Claude Code can also use bubblewrap to bypass Ubuntu's security restriction on user namespaces.

Run this command in a terminal to create an AppArmor profile that allows user namespaces for `/usr/bin/bwrap`:

```bash
sudo tee /etc/apparmor.d/bwrap > /dev/null <<'EOF'
abi <abi/4.0>,
include <tunables/global>

profile bwrap /usr/bin/bwrap flags=(unconfined) {
  userns,
  include if exists <local/bwrap>
}
EOF
```

If Ubuntu's `/etc/apparmor.d/bwrap-userns-restrict` profile exists, as it does on Ubuntu 26.04, also disable it so that it can't override yours:

```bash
sudo ln -s /etc/apparmor.d/bwrap-userns-restrict /etc/apparmor.d/disable/
```

To load your profile, run `sudo systemctl reload apparmor` and restart Claude Code. If the restriction still stops bubblewrap, [lift it with `sysctl`](#apparmor-restriction-stops-bubblewrap).
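
To test the profile apart from Claude Code, this sketch asks bubblewrap to create user and network namespaces and run `true`. The `check_bwrap` helper is hypothetical, so a pass suggests, but doesn't prove, that Bash sandboxing can start.

```bash
# Hypothetical helper: check whether bubblewrap can create namespaces.
check_bwrap() {
  bwrap_bin=${1:-/usr/bin/bwrap}
  # --unshare-user sets up the uid map, and --unshare-net sets up loopback.
  if "$bwrap_bin" --ro-bind / / --unshare-user --unshare-net true; then
    echo 'bubblewrap created the namespaces'
  else
    echo 'bubblewrap failed'
  fi
}

check_bwrap
```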

To undo these changes later, run `sudo rm -f /etc/apparmor.d/bwrap /etc/apparmor.d/disable/bwrap-userns-restrict` and restart your computer. This removes your profile and re-enables Ubuntu's profile if you disabled it.

### `Can't mount proc on /newroot/proc`

When Claude Code runs in an unprivileged container, bubblewrap can print `Can't mount proc on /newroot/proc`.

**What to do:** see the [`sandbox.enableWeakerNestedSandbox` setting](/docs/en/settings-reference#sandbox-enableweakernestedsandbox). That setting exposes process information that the sandbox would otherwise hide.

### `sandbox required but unavailable`

Claude Code exits at startup because Bash sandboxing can't start in a session that requires it, such as a session with the [`sandbox.failIfUnavailable` setting](/docs/en/settings-reference#sandbox-failifunavailable) on.

**What to do:** fix the reason that the error message gives, such as a missing `bubblewrap` or `socat` package. On native Windows or [WSL1](#sandboxing-needs-wsl2), [run Claude Code in WSL2](/docs/en/setup#install-in-wsl).

### Commands refused with `Sandbox is required`

Bash sandboxing failed in a session that requires it, such as a session with the [`sandbox.failIfUnavailable` setting](/docs/en/settings-reference#sandbox-failifunavailable) on.

**What to do:** fix the reason that follows `but failed to initialize:` or `stopped being available in this session:` in the error message. Then restart Claude Code.

### `Sandboxing is disabled for the rest of this session`

Bash sandboxing failed to initialize, so Claude Code refused the command Claude tried to run and turned sandboxing off. Claude's later commands in this session run unsandboxed.

**What to do:** restart Claude Code to retry Bash sandboxing. To have Claude Code refuse sandboxed commands instead of running them unsandboxed the next time Bash sandboxing fails, turn on the [`sandbox.failIfUnavailable` setting](/docs/en/settings-reference#sandbox-failifunavailable).
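
A minimal sketch of that setting follows, assuming it takes a boolean and sits beside `sandbox.enabled` as a nested JSON key. The scratch file path is hypothetical.

```bash
# Hypothetical scratch file. Merge its contents into your settings file by hand.
fragment="${TMPDIR:-/tmp}/fail-if-unavailable.json"

# Assumption: both settings are booleans nested under the sandbox key.
cat > "$fragment" <<'EOF'
{
  "sandbox": {
    "enabled": true,
    "failIfUnavailable": true
  }
}
EOF

cat "$fragment"
```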

## `/sandbox` command errors

The `/sandbox` command can fail to save a change to your Bash sandboxing settings.

### `Sandbox settings can't be changed here`

The `/sandbox` command stops with `Sandbox settings can't be changed here` or `Sandbox settings are overridden by a higher-priority configuration` because one of these keys is set in managed settings or with the `--settings` flag:

* `sandbox.enabled`
* `sandbox.autoAllowBashIfSandboxed`
* `sandbox.allowUnsandboxedCommands`

**What to do:**

1. Run `/status` and read the **Setting sources** line.
2. Fix the source that the line lists:
   * **`Command line arguments`**: remove those keys from the `--settings` flag, then restart Claude Code.
   * **`Enterprise managed settings`**: an admin needs to change those keys.

### `Sandboxing needs WSL2`

Bash sandboxing doesn't run on WSL1.

**What to do:** move your Linux distribution from WSL1 to WSL2:

1. In PowerShell, run `wsl -l -v` to find your distribution's name.
2. Run `wsl --set-version <distribution> 2`.

### `Sandbox settings not changed`

Claude Code failed to save the change you made in `/sandbox` to `.claude/settings.local.json`.

**What to do:** use the fix for the reason that the error message gives:

* **Starts with `Invalid JSON syntax in settings file`**: fix the JSON in that file.
* **Another reason**: restart Claude Code in a folder you can write to, or set the [`sandbox` keys](/docs/en/settings-reference#sandbox-settings) in `~/.claude/settings.json`.
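
To find a JSON syntax error, this sketch runs the file through Python's `json.tool` module, which reports the line and column of the first error. It assumes that `python3` is installed. The `check_settings_json` helper is hypothetical, and Python's parser stands in for Claude Code's.

```bash
# Hypothetical helper: report whether a file parses as JSON.
# Assumption: python3 is installed. On a syntax error, json.tool prints
# the line and column to stderr and exits with a nonzero status.
check_settings_json() {
  python3 -m json.tool "$1" > /dev/null && echo "valid JSON: $1"
}
```

Run `check_settings_json .claude/settings.local.json` in your project folder.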

## Next steps

To change your sandbox settings, see these pages:

* [Set up Bash sandboxing](/docs/en/sandbox-setup)
* [Look up sandbox settings](/docs/en/settings-reference#sandbox-settings)