# Bash sandboxing overview
Source: https://code.claude.com/docs/en/sandboxing

Understand what Bash sandboxing is, which commands it limits, how it works with permissions, and whether it fits your work.

Claude runs shell commands on your computer for tasks such as installing packages and running tests. By default, these commands can change any file you can edit and connect to any website or server you can reach.

Bash sandboxing runs Claude's shell commands in a sandbox. A sandbox is a set of limits that your operating system puts on a running program. Sandboxing is off until you [turn it on](/docs/en/sandbox-setup).

> [!WARNING]
>
> Bash sandboxing isn't a security boundary. Anyone who can influence which commands Claude runs, for example through a malicious repository, can get around it. One way is to have Claude rerun a command outside the sandbox. To limit what Claude Code itself can reach, run it in a [container or virtual machine](/docs/en/sandbox-environments).

With sandboxing on, Claude's shell commands have the following access by default:

* **Writing files**: commands can write to the folder you started Claude Code in and to a temporary folder that Claude Code creates. Writes anywhere else, such as directly in your home folder, can fail.
* **Connecting to the network**: Claude Code can ask you before a command connects to a website or server you haven't allowed, such as a package registry.
* **Reading files**: commands can read most of your files, including many credentials. You can [deny access](/docs/en/sandbox-setup#protect-credentials) to specific files.
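
To see these defaults on your own machine, you could ask Claude to run a small probe like the following sketch, once with sandboxing off and once with it on. The function names, the credentials path, and the `example.com` URL are hypothetical choices for illustration, and the network check assumes `curl` is installed.

```shell
# Hypothetical probe. The function names, path, and URL are illustrative.

# Try to create a scratch file in the given folder, then remove it.
check_write() {
  if probe=$(mktemp "$1/.sandbox-probe.XXXXXX" 2>/dev/null); then
    rm -f "$probe"
    echo "writable"
  else
    echo "not writable"
  fi
}

# Try to read one byte of the given file and discard it.
check_read() {
  if head -c 1 "$1" >/dev/null 2>&1; then
    echo "readable"
  else
    echo "not readable"
  fi
}

# Send a HEAD request and give up after five seconds (assumes curl).
check_connect() {
  if curl --silent --head --max-time 5 --output /dev/null "$1" 2>/dev/null; then
    echo "reachable"
  else
    echo "not reachable"
  fi
}

echo "current folder: $(check_write "$PWD")"
echo "home folder:    $(check_write "$HOME")"
echo "credentials:    $(check_read "$HOME/.aws/credentials")"
echo "network:        $(check_connect https://example.com)"
```

A negative result doesn't prove that the sandbox blocked the action. A missing file or an offline network gives the same result, so compare the two runs.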

Bash sandboxing runs on macOS, Linux, and WSL2. To use it on Windows, run Claude Code in [WSL2](/docs/en/setup#install-in-wsl). To require sandboxing for a team, see [Require Bash sandboxing for your organization](/docs/en/sandbox-admin-config).
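
If you aren't sure which of these platforms your shell runs on, the following sketch makes a guess from `uname`. The `sandbox_platform` name is hypothetical, and telling WSL2 from WSL1 by the kernel release string is an assumed heuristic, not how Claude Code necessarily detects it.

```shell
# Hypothetical helper: map a kernel name and release to a supported platform.
sandbox_platform() {
  case "$1" in
    Darwin) echo "macOS" ;;
    Linux)
      # Assumption: WSL2 releases contain "microsoft-standard" or "WSL2",
      # and WSL1 releases contain "Microsoft" with a capital M.
      case "$2" in
        *microsoft-standard*|*WSL2*) echo "WSL2" ;;
        *Microsoft*) echo "not listed" ;;
        *) echo "Linux" ;;
      esac
      ;;
    # Anything else, such as a shell running natively on Windows.
    *) echo "not listed" ;;
  esac
}

sandbox_platform "$(uname -s)" "$(uname -r)"
```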

## When to use Bash sandboxing

A command that Claude runs can do something you didn't intend, such as deleting files in the wrong folder or downloading a script from an unfamiliar website.

Bash sandboxing can catch these mistakes. With sandboxing on, such a command can fail instead of changing files outside the folder you started Claude Code in or connecting to a website you haven't allowed. The limits apply to sandboxed commands whether you approve them yourself or use [auto mode](/docs/en/permission-modes#eliminate-prompts-with-auto-mode).
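
The following sketch shows one way a command can end up in the wrong folder: an empty variable turns a path inside your project into a path at the root of the file system. The `print_cleanup` name and the folder names are hypothetical, and the function only prints the command instead of running it.

```shell
# Hypothetical dry run: print a cleanup command without deleting anything.
print_cleanup() {
  build_dir=$1
  echo "rm -rf ${build_dir}/cache"
}

# Intended case: the target is inside the project folder.
print_cleanup "./build"   # prints: rm -rf ./build/cache

# Mistake: the variable is empty, so the target is outside the project folder.
print_cleanup ""          # prints: rm -rf /cache
```

Both commands look alike in a script. The second target is outside the folders that sandboxed commands can write to by default, so it's the kind of mistake the sandbox can catch.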

## Commands that Bash sandboxing covers

Claude acts through [tools](/docs/en/tools-reference), and three of them run shell commands. Sandboxing covers commands from these three tools:

* **Bash**: runs shell commands, such as builds and tests
* **[PowerShell](/docs/en/tools-reference#powershell-tool)**: runs PowerShell commands if you turn on the PowerShell tool
* **[Monitor](/docs/en/tools-reference#monitor-tool)**: runs a command in the background and streams its output to Claude

Programs started by Bash, PowerShell, or Monitor commands also run in the sandbox. [Subagents](/docs/en/sub-agents) use the same sandbox.
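
As a minimal sketch of this behavior, the following script hands a write to a separate `sh` process. The `write_from_child` name is hypothetical. If Claude runs the script in the sandbox with default settings, the child process should face the same write limits as the command that started it.

```shell
# Hypothetical helper: attempt a write from a child shell, not this shell.
write_from_child() {
  # The child shell receives the folder as $1, creates a scratch file there,
  # and removes it again.
  if sh -c 'f=$(mktemp "$1/.child-probe.XXXXXX") && rm -f "$f"' child "$1" 2>/dev/null; then
    echo "child wrote"
  else
    echo "child could not write"
  fi
}

echo "current folder: $(write_from_child "$PWD")"
echo "home folder:    $(write_from_child "$HOME")"
```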

### Tools and programs that run outside the sandbox

Claude can also read and change files without a shell command, through built-in tools such as [Read](/docs/en/tools-reference#read-tool-behavior), [Edit](/docs/en/tools-reference#edit-tool-behavior), and [Write](/docs/en/tools-reference#write-tool-behavior). Claude Code runs these tools itself, so the sandbox doesn't limit them. Your [permission rules](/docs/en/permissions#read-and-edit) and [permission mode](/docs/en/permission-modes) decide which files they can read or change. If Claude changes a file with a shell command such as `sed`, that command runs in the sandbox by default.
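
The following sketch shows an edit made with `sed` instead of the Edit tool. The `enable_debug` name, the `app.conf` file, and its contents are hypothetical, and the example runs in the folder you started Claude Code in, which sandboxed commands can write to.

```shell
# Hypothetical edit made through a shell command.
enable_debug() {
  # -i.bak edits the file in place and keeps a backup next to it.
  # This form works with both the GNU and the macOS versions of sed.
  sed -i.bak 's/^debug=false$/debug=true/' "$1"
}

# Work inside the folder you started Claude Code in.
demo_dir=$(mktemp -d "./sed-demo.XXXXXX")
printf 'debug=false\n' > "$demo_dir/app.conf"

enable_debug "$demo_dir/app.conf"
cat "$demo_dir/app.conf"   # prints: debug=true

rm -rf "$demo_dir"
```

Pointed at a file outside the writable folders, the `sed` command can fail in the sandbox. The same change made with the Edit tool depends on your permission rules and mode instead.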

Command [hooks](/docs/en/hooks) and local [MCP servers](/docs/en/mcp) run outside the sandbox, with the same access you have. The [Bash sandboxing reference](/docs/en/sandbox-reference#what-runs-outside-the-sandbox) lists more programs and commands that run outside the sandbox, such as commands you exclude.
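
The split between sandboxed and unsandboxed actions can be summarized as a lookup. This sketch is a simplified model of this page, not Claude Code's own logic. The `runs_where` name and the `hook`, `local-mcp`, and `excluded` labels are hypothetical.

```shell
# Hypothetical model: where does an action run when sandboxing is on?
# $1 is a tool name or label. $2 is "excluded" for a command you exclude.
runs_where() {
  case "$1" in
    Bash|PowerShell|Monitor)
      if [ "${2:-}" = "excluded" ]; then
        echo "outside the sandbox"
      else
        echo "in the sandbox"
      fi
      ;;
    Read|Edit|Write|hook|local-mcp) echo "outside the sandbox" ;;
    # This page doesn't list every case.
    *) echo "check the reference" ;;
  esac
}

runs_where Bash            # prints: in the sandbox
runs_where Bash excluded   # prints: outside the sandbox
runs_where Edit            # prints: outside the sandbox
```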

## How permissions and sandboxing work together

A shell command that Claude wants to run goes through permissions first, then sandboxing:

1. **Permissions decide whether the command runs.** Claude Code checks your [permission rules](/docs/en/permissions) and your [permission mode](/docs/en/permission-modes). In the Manual permission mode, Claude Code can ask you to approve the command. In [auto mode](/docs/en/permission-modes#eliminate-prompts-with-auto-mode), Claude Code can approve commands without asking you.
2. **Sandboxing limits the command while it runs.** By default, the operating system allows or blocks the command's file writes. A blocked write fails with an error. Claude Code also checks the websites and servers the command connects to.
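
These two steps can be sketched as a small model for file writes. It only illustrates the order of the checks and isn't how Claude Code or the operating system implements them. The `write_outcome` name and both folder paths are hypothetical.

```shell
# Hypothetical folders that sandboxed commands can write to.
project_dir="/home/user/my-app"
temp_dir="/tmp/example-sandbox-tmp"

# $1 is the permission decision. $2 is the absolute path the command writes.
write_outcome() {
  # Step 1: permissions decide whether the command runs at all.
  if [ "$1" != "approved" ]; then
    echo "not run"
    return
  fi
  # Step 2: the sandbox limits the write while the command runs.
  # Simplification: a text prefix match that ignores ".." and symlinks.
  case "$2" in
    "$project_dir"/*|"$temp_dir"/*) echo "write succeeds" ;;
    *) echo "write fails" ;;
  esac
}

write_outcome denied   "$project_dir/out.log"   # prints: not run
write_outcome approved "$project_dir/out.log"   # prints: write succeeds
write_outcome approved "/home/user/out.log"     # prints: write fails
```

Approval in the first step doesn't widen the limits in the second step, so an approved command can still fail.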

For example, suppose you start Claude Code in the folder `~/my-app` and use the Manual permission mode. Claude asks to run two `touch` commands, which create empty files, and you approve both.

The following table shows what happens with sandboxing off and on:

| Command Claude runs | Sandboxing off | Sandboxing on |
| :- | :- | :- |
| `touch notes.txt` | Creates the file in `~/my-app` | Creates the file in `~/my-app` |
| `touch ~/notes.txt` | Creates the file in your home folder | Fails with `Read-only file system` on Linux and WSL2, or `Operation not permitted` on macOS |

Both commands passed the permission check. The sandbox blocked `touch ~/notes.txt` because your home folder is outside the folders that sandboxed commands can write to. In auto mode, the sandbox blocks the same write, but Claude can then rerun the command outside the sandbox without asking you.
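
The error messages in the table can help you tell a likely sandbox block from an unrelated failure. The following sketch wraps `touch` and sorts its error text. The `classify_error` and `try_touch` names are hypothetical, and matching on message text is an assumed heuristic.

```shell
# Hypothetical helper: sort an error message by the strings in the table.
classify_error() {
  case "$1" in
    *"Read-only file system"*|*"Operation not permitted"*)
      echo "possibly blocked by the sandbox" ;;
    *) echo "failed for another reason" ;;
  esac
}

# Run touch, and classify its error message if it fails.
# LC_ALL=C keeps the message in English so the patterns can match.
try_touch() {
  if message=$(LC_ALL=C touch "$1" 2>&1); then
    echo "created"
  else
    classify_error "$message"
  fi
}

# The folder doesn't exist, so this failure isn't a sandbox block.
try_touch "./no-such-folder/notes.txt"
```

Both messages can also have causes outside the sandbox, such as a read-only disk, so treat a match as a hint.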

With sandboxing on, your permissions also decide whether a command can leave the sandbox or connect to a website or server you haven't allowed:

* **Running a command outside the sandbox**: Claude can ask to do this, for example after a command fails. In the Manual permission mode, you see a prompt. In a terminal, the prompt's title includes the word **unsandboxed**. Auto mode, `bypassPermissions` mode, or a matching [allow rule](/docs/en/permissions) can approve the request with no prompt.
* **Connecting to a website or server you haven't allowed**: in the Manual permission mode, Claude Code asks you by default. In `bypassPermissions` mode, the command can connect with no prompt. The Bash sandboxing reference shows [what each permission mode does](/docs/en/sandbox-reference#hosts-outside-your-allowed-domains).
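
The two cases above can be sketched as lookups by permission mode. This is a simplified model that covers only the modes named on this page. The function names and the `manual` and `rule-matches` labels are hypothetical.

```shell
# Hypothetical model: a request to run a command outside the sandbox.
# $1 is the permission mode. $2 is "rule-matches" if an allow rule applies.
unsandboxed_request() {
  if [ "${2:-}" = "rule-matches" ]; then
    echo "can run with no prompt"
    return
  fi
  case "$1" in
    manual) echo "prompt" ;;
    auto|bypassPermissions) echo "can run with no prompt" ;;
    *) echo "check the reference" ;;
  esac
}

# Hypothetical model: a connection to a host you haven't allowed.
new_host_request() {
  case "$1" in
    manual) echo "prompt" ;;
    bypassPermissions) echo "can connect with no prompt" ;;
    *) echo "check the reference" ;;
  esac
}

unsandboxed_request manual                # prints: prompt
unsandboxed_request manual rule-matches   # prints: can run with no prompt
new_host_request bypassPermissions        # prints: can connect with no prompt
```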

You can also turn on [auto-allow](/docs/en/sandbox-setup#sandbox-modes), a sandbox mode that approves most sandboxed Bash commands for you, so you see fewer permission prompts.

## Start using Bash sandboxing

To turn on Bash sandboxing, run `/sandbox` in Claude Code and choose a sandbox mode. On Linux and WSL2, install two packages first. [Set up Bash sandboxing](/docs/en/sandbox-setup) walks through both steps, then shows how to allow the folders, websites, and programs your work needs.
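
On Linux and WSL2, a quick check like the following sketch can show whether the programs are already installed. It assumes the two packages provide the `bwrap` (bubblewrap) and `socat` commands, so confirm the names on the setup page. The `missing_commands` name is hypothetical.

```shell
# Hypothetical helper: print each command that isn't on your PATH.
missing_commands() {
  for cmd in "$@"; do
    command -v "$cmd" >/dev/null 2>&1 || echo "$cmd"
  done
}

# Assumption: these are the commands the two packages provide.
missing=$(missing_commands bwrap socat)

if [ -n "$missing" ]; then
  printf 'Install these first:\n%s\n' "$missing"
else
  echo "Both commands found. Run /sandbox in Claude Code."
fi
```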

If a command fails after you turn on sandboxing, look up its error message in [Troubleshoot Bash sandboxing](/docs/en/sandbox-troubleshooting). That page also has the [AppArmor profile for Ubuntu](/docs/en/sandbox-troubleshooting#add-an-apparmor-profile-for-bubblewrap). For details on default access and what each permission mode does, see the [Bash sandboxing reference](/docs/en/sandbox-reference).