# Security
Source: https://code.claude.com/docs/en/security

Learn about Claude Code's security safeguards and best practices for safe usage.

## How we approach security

### Security foundation

Your code's security is paramount. Claude Code is developed according to Anthropic's comprehensive security program. For details and resources such as the SOC 2 Type 2 report and ISO 27001 certificate, visit the [Anthropic Trust Center](https://trust.anthropic.com).

### Permission-based architecture

A session's permission mode sets which actions Claude can take without asking you first. Auto mode is the built-in starting permission mode for interactive terminal and VS Code sessions. [Which mode a session starts in](/docs/en/permission-modes#which-mode-a-session-starts-in) covers earlier versions, other surfaces, and the settings that change the starting permission mode.

* **Auto mode**: A separate classifier model reviews actions in your place and blocks the ones it judges unsafe. [How the classifier evaluates actions](/docs/en/permission-modes#how-the-classifier-evaluates-actions) lists which actions Claude Code approves outright, which it sends to the classifier, and which it still asks you about. Your explicit ask and deny rules still apply, and your organization can [turn auto mode off](/docs/en/permission-modes#eliminate-prompts-with-auto-mode)
* **Manual mode**: Claude Code starts with read-only permissions. When it needs to edit files, run tests, or execute commands, it asks you first, and you choose whether to approve the action once or allow it from then on. It runs a built-in set of [read-only commands](/docs/en/permissions#read-only-commands) such as `ls`, `cat`, and `git status` without asking

You and your organization configure these permissions directly. For detailed permission configuration, see [Permissions](/docs/en/permissions).
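
The following toy model sketches how the two modes differ, assuming that deny rules take precedence over ask rules and ask rules over allow rules. The `decide` function, the command splitting, the glob matching, the shortened read-only list, and the classifier callback are hypothetical simplifications, not Claude Code's implementation.

```python
import re
from fnmatch import fnmatchcase

# Assumption: a shortened stand-in for the built-in read-only command set.
READ_ONLY = ["ls", "ls *", "cat *", "git status"]


def decide(command, mode, rules, classifier_says_safe):
    """Hypothetical model: return "run", "ask", or "block" for one command."""

    # Compound commands are split on &&, ||, ;, |, |&, &, and newlines.
    parts = [part.strip() for part in re.split(r"&&|\|\||\|&|[;|&\n]", command)]

    def matches(part, patterns):
        return any(fnmatchcase(part, pattern) for pattern in patterns)

    # Assumption: explicit deny rules win, then ask rules, in either mode.
    # Deny and ask rules apply when any subcommand matches them.
    if any(matches(part, rules.get("deny", [])) for part in parts):
        return "block"
    if any(matches(part, rules.get("ask", [])) for part in parts):
        return "ask"
    # Every subcommand must be allowed or read-only to run without a prompt.
    if all(matches(part, rules.get("allow", []) + READ_ONLY) for part in parts):
        return "run"
    # In this model, auto mode sends the remaining commands to the classifier
    # and Manual mode asks you.
    if mode == "auto":
        return "run" if classifier_says_safe(command) else "block"
    return "ask"


rules = {"deny": ["curl *"], "ask": ["git push *"]}
print(decide("npm test", "manual", rules, lambda c: True))            # ask
print(decide("npm test", "auto", rules, lambda c: True))              # run
print(decide("git push origin main", "auto", rules, lambda c: True))  # ask
```

In this model the classifier only sees commands that no explicit rule has settled, which is why an ask or deny rule still holds in auto mode.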

### Built-in protections

Claude Code includes these protections to mitigate risks in agentic systems:

* **Sandboxed Bash tool**: [Sandbox](/docs/en/sandboxing) Bash commands with filesystem and network isolation. Configure with `/sandbox`
* **Working directory boundary**: In Manual mode, Claude Code asks you before its file tools read or write outside the folder where it was started and its subfolders. It reads and writes some of its own files, such as auto memory files, without asking. The boundary is a permission prompt, so a Bash command you approve can still write anywhere your user account can
  * To read a folder without the prompt, add it as an [additional directory](/docs/en/permissions#working-directories)
  * To restrict Bash commands at the operating system level, turn on [sandboxing](/docs/en/sandboxing#filesystem-isolation)
* **Prompt fatigue mitigation**: Allowlist frequently used safe commands per user, per codebase, or per organization
* **Accept Edits mode**: Auto-approves file edits and a fixed set of filesystem Bash commands, such as `mkdir`, `touch`, `rm`, `mv`, `cp`, and `sed`, for paths in the working directory. On your computer, Claude Code still prompts for out-of-scope paths and for other Bash commands that aren't read-only. For a cloud session, see [permission modes](/docs/en/permission-modes#switch-permission-modes)
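
The working directory boundary can be pictured as a path containment check. This is a minimal sketch, assuming paths are resolved before comparison; `needs_prompt` and the example paths are hypothetical, and the exemption for Claude Code's own files is left out. It requires Python 3.9 or later.

```python
from pathlib import Path


def needs_prompt(target, workdir, additional_dirs=()):
    """Hypothetical check: True if target is outside every permitted folder."""
    roots = [Path(workdir).resolve()]
    roots += [Path(d).resolve() for d in additional_dirs]
    # Relative targets are interpreted from the working directory.
    # resolve() collapses ".." segments and follows symlinks.
    resolved = (roots[0] / target).resolve()
    # Compare whole path components, so /work/app-old is not inside /work/app.
    return not any(resolved.is_relative_to(root) for root in roots)


print(needs_prompt("src/main.py", "/work/app"))                          # False
print(needs_prompt("../shared/notes.md", "/work/app"))                   # True
print(needs_prompt("../shared/notes.md", "/work/app", ["/work/shared"]))  # False
```

A check like this covers only paths passed to a file tool. It says nothing about where an approved Bash command writes, which is the gap sandboxing addresses.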

### User responsibility

You're responsible for reviewing proposed code and commands for safety before approval.

## Protect against prompt injection

Prompt injection is an attack in which someone inserts malicious text to override or manipulate an AI assistant's instructions. Claude Code includes several safeguards against these attacks.

### Core protections

* **Permission system**: In Manual mode, sensitive operations require explicit approval
* **Network command approval**: In Manual mode, commands such as `curl` and `wget` prompt you by default, so you can approve once or add an allow rule like `Bash(curl *)`. To stop Claude from running them, add them to [`permissions.deny`](/docs/en/permissions#tool-specific-permission-rules). A deny rule matches the command [as written](/docs/en/permissions#bash-rule-limits); for network enforcement that doesn't depend on the command text, see [sandbox network isolation](/docs/en/sandboxing#network-isolation)
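
This sketch shows why a rule that matches command text is not network enforcement. It assumes each `Bash(...)` rule behaves like a simple glob over the command string; the `denied` helper is hypothetical, and Claude Code's real matcher may treat some variants differently.

```python
from fnmatch import fnmatchcase

settings = {"permissions": {"deny": ["Bash(curl *)", "Bash(wget *)"]}}


def denied(command):
    """Hypothetical matcher: compare the command text against each Bash deny rule."""
    for rule in settings["permissions"]["deny"]:
        if rule.startswith("Bash(") and rule.endswith(")"):
            pattern = rule[len("Bash("):-1]
            # Assumption: the rule body is a glob over the command as written.
            if fnmatchcase(command, pattern):
                return True
    return False


direct = "curl https://example.com"
# Reaches the same host without the text "curl" or "wget".
indirect = "python3 -c \"import urllib.request as r; r.urlopen('https://example.com')\""

print(denied(direct))    # True
print(denied(indirect))  # False
```

Both commands would open a connection to the same host, but only the first matches a rule.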

### Privacy safeguards

We have implemented several safeguards to protect your data, including:

* Limited retention periods for sensitive information (see the [Privacy Center](https://privacy.anthropic.com/en/articles/10023548-how-long-do-you-store-my-data) to learn more)
* Restricted access to user session data
* User control over data training preferences (consumer users can change their [privacy settings](https://claude.ai/settings/privacy) at any time)

For full details, review our [Commercial Terms of Service](https://www.anthropic.com/legal/commercial-terms) (for Team, Enterprise, and API users) or [Consumer Terms](https://www.anthropic.com/legal/consumer-terms) (for Free, Pro, Max, and Ultra users), along with our [Privacy Policy](https://www.anthropic.com/legal/privacy).

### Additional safeguards

* **Network request approval**: In Manual mode, most tools that make network requests require user approval by default
* **Web page summaries**: For most WebFetch requests, a separate model call reads the page, and Claude receives that call's answer instead of the raw page. See [WebFetch tool behavior](/docs/en/tools-reference#webfetch-tool-behavior)
* **Trust verification**: In an interactive session, Claude Code shows the workspace trust dialog when you start it in a folder you haven't trusted. Servers in a project's `.mcp.json` have their own approval prompt, and [Project scope](/docs/en/mcp#project-scope) lists the sessions that skip it
  * Note: A `-p` session shows neither prompt. [What runs before you trust a folder](/docs/en/permissions#what-runs-before-you-trust-a-folder) lists what a repository's files can run there
  * Note: When you start Claude Code directly in your home directory, trust acceptance lasts for the current session only and isn't written to disk, so the prompt reappears on each launch. No setting persists it. Start Claude Code from a project subdirectory instead, where trust acceptance is saved per directory
* **Prompts for commands Claude Code can't analyze**: In Manual mode, Claude Code asks before running a Bash command it can't fully analyze. An allow rule for part of a command, such as `Bash(git *)`, doesn't skip that prompt. [Sandboxed commands](/docs/en/permissions#how-permissions-interact-with-sandboxing) in [auto-allow mode](/docs/en/sandbox-setup#auto-allow-mode) can run without it
* **Fail-closed matching**: In Manual mode, unmatched commands require approval by default
* **Secure credential storage**: API keys and tokens are stored in the macOS Keychain when available. On Linux they're stored in a file with mode `0600`, and on Windows in a file that inherits the access controls of your user profile directory. See [Credential Management](/docs/en/authentication#credential-management)
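
On Linux, mode `0600` means only the file's owner can read or write it. A minimal sketch for confirming that a credentials file hasn't been opened up to other users follows; `is_owner_only` is a hypothetical helper, and the demo uses a temporary file rather than assuming where your credentials are stored.

```python
import os
import stat
import tempfile


def is_owner_only(path):
    """Hypothetical helper: True if the file has no group or other permission bits."""
    mode = stat.S_IMODE(os.stat(path).st_mode)
    return (mode & (stat.S_IRWXG | stat.S_IRWXO)) == 0


# Demo on a throwaway file (assumes a POSIX filesystem).
with tempfile.NamedTemporaryFile() as demo:
    os.chmod(demo.name, 0o600)
    print(is_owner_only(demo.name))  # True
    os.chmod(demo.name, 0o644)
    print(is_owner_only(demo.name))  # False
```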

> [!WARNING]
>
> **Windows WebDAV security risk**: When running Claude Code on Windows, we recommend against enabling WebDAV or allowing Claude Code to access paths such as `\\*` that may contain WebDAV subdirectories. [WebDAV has been deprecated by Microsoft](https://learn.microsoft.com/en-us/windows/whats-new/deprecated-features#:~:text=The%20Webclient%20\(WebDAV\)%20service%20is%20deprecated) due to security risks. Enabling WebDAV may allow Claude Code to trigger network requests to remote hosts, bypassing the permission system.

**Best practices for working with untrusted content**:

1. Review suggested commands before approval
2. Avoid piping untrusted content directly to Claude
3. Verify proposed changes to critical files
4. Use virtual machines (VMs) to run scripts and make tool calls, especially when interacting with external web services
5. Report suspicious behavior with `/feedback`
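
When you review commands or paths that come from untrusted content on Windows, watch for the `\\*` network paths described in the WebDAV warning. This minimal sketch flags them by prefix; `looks_like_unc_path` and the example hosts are hypothetical, and it is a review aid rather than a Claude Code feature.

```python
def looks_like_unc_path(path):
    """Hypothetical helper: True if the path starts with two separators."""
    # Windows generally accepts "/" as a separator, so normalize it first.
    return path.replace("/", "\\").startswith("\\\\")


print(looks_like_unc_path(r"\\example.com\share\notes.txt"))  # True
print(looks_like_unc_path("//example.com/share/notes.txt"))   # True
print(looks_like_unc_path(r"C:\projects\app\notes.txt"))      # False
```

A prefix check can't detect a network location mapped to a drive letter, so it doesn't replace leaving WebDAV disabled.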

> [!WARNING]
>
> While these protections significantly reduce risk, no system is completely
> immune to all attacks. Always maintain good security practices when working
> with any AI tool.

## MCP security

You can connect Claude Code to Model Context Protocol (MCP) servers. Project-scoped servers are defined in `.mcp.json`, which you can check into source control. Servers at [other scopes](/docs/en/mcp#mcp-installation-scopes) and [claude.ai connectors](/docs/en/mcp#how-connectors-reach-claude-code) are configured outside the repository, and plugins can add servers too, so reviewing `.mcp.json` doesn't show every server a session can load. To restrict which servers run in your organization, see [Managed MCP configuration](/docs/en/managed-mcp).
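
To review a repository's project-scoped servers before you approve them, you could list what each one launches or connects to. This is a minimal sketch, assuming `.mcp.json` has a top-level `mcpServers` object whose entries use `url` or `command` and `args`; `list_project_servers` is a hypothetical helper.

```python
import json
import shlex
from pathlib import Path


def list_project_servers(repo_root):
    """Hypothetical helper: map each server name to its URL or command line."""
    config = Path(repo_root) / ".mcp.json"
    if not config.exists():
        return {}
    # Assumption: servers live under "mcpServers" with url or command/args keys.
    servers = json.loads(config.read_text(encoding="utf-8")).get("mcpServers", {})
    summary = {}
    for name, spec in servers.items():
        if "url" in spec:
            summary[name] = spec["url"]
        else:
            summary[name] = shlex.join([spec.get("command", ""), *spec.get("args", [])])
    return summary


for name, target in list_project_servers(".").items():
    print(f"{name}: {target}")
```

An empty result means only that the repository defines no project-scoped servers; other scopes, connectors, and plugins can still add some.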

We recommend writing your own MCP servers or using servers from providers you trust. You can configure Claude Code permissions for MCP servers. Anthropic reviews connectors against its [listing criteria](https://claude.com/docs/connectors/building/review-criteria) before adding them to the [Anthropic Directory](https://claude.ai/directory), but does not security-audit or manage any MCP server.

## IDE security

See [The built-in IDE MCP server](/docs/en/vs-code-settings#the-built-in-ide-mcp-server) for more information on running Claude Code in an IDE.

## Cloud execution security

When you use [cloud sessions](/docs/en/claude-code-on-the-web), additional security controls are in place. By default, a session runs its shell commands and file edits in an isolated, Anthropic-managed VM. Sessions your organization routes to a [self-hosted environment](/docs/en/self-hosted-environments) run on your own infrastructure, where isolation, network egress, and git credentials are your deployment's responsibility. In Anthropic-hosted environments:

* **Network access controls**: The session VM's network access is limited by default and can be configured to be disabled or allow only specific domains. See [Access levels](/docs/en/cloud-environments#access-levels) for what sessions can reach at every level
* **Credential protection**: GitHub credentials are stored encrypted on Anthropic's servers and never enter the session VM. The VM holds a short-lived credential scoped to that session, and GitHub traffic goes through an [Anthropic proxy](/docs/en/cloud-environments#github-proxy) that attaches the GitHub credential on the server side. See [GitHub authentication options](/docs/en/claude-code-on-the-web#github-authentication-options) for how you grant access
* **Push restrictions**: The [GitHub proxy](/docs/en/cloud-environments#github-proxy) rejects branch deletions and pushes of anything other than a branch, such as a tag. GitHub decides which branches a session can update by applying your repository's branch protection rules and rulesets to the GitHub access you connected. If that access can bypass a rule, the rule doesn't block a session's push
* **Audit logging**: All operations in cloud sessions are logged for compliance and audit purposes
* **Automatic cleanup**: Session VMs are reclaimed after a period of inactivity
* **Deletion**: You can [delete a session](/docs/en/claude-code-on-the-web#delete-sessions) at any time. See [Cloud execution data flow](/docs/en/data-usage#cloud-execution-data-flow-and-dependencies) for what Anthropic stores for a cloud session
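
The push restrictions above can be expressed in terms of Git ref updates, where branches live under `refs/heads/` and a deletion sets the new object ID to all zeros. This is a sketch of the stated policy, not the proxy's code; `proxy_allows` and the example values are hypothetical.

```python
def proxy_allows(ref, new_object_id):
    """Hypothetical model of the push filter for a single ref update."""
    # Anything outside refs/heads/, such as a tag, is not a branch.
    if not ref.startswith("refs/heads/"):
        return False
    # Git represents a deletion as an update to the all-zero object ID.
    is_deletion = set(new_object_id) == {"0"}
    return not is_deletion


commit = "a1" * 20  # placeholder 40-character object ID
print(proxy_allows("refs/heads/fix-login", commit))    # True
print(proxy_allows("refs/tags/v1.0", commit))          # False
print(proxy_allows("refs/heads/fix-login", "0" * 40))  # False
```

A `True` result here only means the update would be forwarded. GitHub's branch protection rules and rulesets still decide whether it lands.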

For more details on cloud execution, see [Use Claude Code in the cloud](/docs/en/claude-code-on-the-web).

[Remote Control](/docs/en/remote-control) sessions work differently: the web interface connects to a Claude Code process running on your local machine. All code execution and file access stay local, and no cloud VMs or sandboxing are involved. Session traffic travels through the Anthropic API over TLS. While connected, the session transcript is stored on Anthropic servers to sync the conversation across devices, as described in [Connection and security](/docs/en/remote-control#connection-and-security).

The connection uses multiple short-lived, narrowly scoped credentials. Each one serves a specific purpose and expires independently, which limits the blast radius of any single compromised credential.
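
The following toy model illustrates why scoped, independently expiring credentials limit exposure. The `Credential` type, the purpose names, and the lifetimes are all hypothetical and don't describe Remote Control's actual credentials.

```python
from dataclasses import dataclass


@dataclass(frozen=True)
class Credential:
    purpose: str       # hypothetical scope label
    expires_at: float  # seconds on a shared clock


def accepts(credential, purpose, now):
    """Accept a credential only for its own purpose and before its own expiry."""
    return credential.purpose == purpose and now < credential.expires_at


# Hypothetical purposes and lifetimes.
leaked = Credential(purpose="read-messages", expires_at=300)

print(accepts(leaked, "read-messages", now=100))  # True
print(accepts(leaked, "send-messages", now=100))  # False: wrong purpose
print(accepts(leaked, "read-messages", now=400))  # False: expired
```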

## Security best practices

### Working with sensitive code

* Review all suggested changes before approval
* Use project-specific permission settings for sensitive repositories
* For additional isolation, run the whole Claude Code (local mode) process inside the [sandbox runtime](/docs/en/sandbox-environments#sandbox-runtime) or a [dev container](/docs/en/devcontainer)
* Regularly audit your permission settings with `/permissions`
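
One way to apply project-specific settings is to add deny rules to the repository's settings file. This is a minimal sketch, assuming project settings live in `.claude/settings.json` and accept `Read(...)` rules; `add_deny_rules` and the example paths are hypothetical, so check the rule syntax in [Permissions](/docs/en/permissions).

```python
import json
from pathlib import Path

# Hypothetical rules: adjust the paths to your repository.
SENSITIVE_RULES = ["Read(./.env)", "Read(./secrets/**)", "Bash(curl *)"]


def add_deny_rules(repo_root, new_rules):
    """Merge deny rules into the project settings, keeping existing entries."""
    # Assumption: project settings are stored at .claude/settings.json.
    path = Path(repo_root) / ".claude" / "settings.json"
    settings = json.loads(path.read_text(encoding="utf-8")) if path.exists() else {}
    deny = settings.setdefault("permissions", {}).setdefault("deny", [])
    for rule in new_rules:
        if rule not in deny:  # skip duplicates so reruns change nothing
            deny.append(rule)
    path.parent.mkdir(parents=True, exist_ok=True)
    path.write_text(json.dumps(settings, indent=2) + "\n", encoding="utf-8")
    return settings
```

Call `add_deny_rules(".", SENSITIVE_RULES)` from the repository root, then confirm the result with `/permissions`.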

### Team security

* Use [managed settings](/docs/en/settings#where-settings-live) to enforce organizational standards
* Share approved permission configurations through version control
* Train team members on security best practices
* Monitor Claude Code usage through [OpenTelemetry metrics](/docs/en/monitoring-usage)
* Audit or block settings changes during sessions with [`ConfigChange` hooks](/docs/en/hooks#configchange)
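
A `ConfigChange` hook script might log every change and block some of them. This is a minimal sketch, assuming the hook receives JSON on stdin with `source` and `file_path` fields and that exit code 2 blocks the change; verify these details, and the `project_settings` value, against the [hooks reference](/docs/en/hooks#configchange). The `handle` function and log format are hypothetical.

```python
import json
import sys
from datetime import datetime, timezone

# Assumption: "project_settings" is a value the event's source field can take.
BLOCKED_SOURCES = {"project_settings"}


def handle(stream, log_path):
    """Append the event to a JSON Lines log and return an exit code."""
    event = json.load(stream)
    blocked = event.get("source") in BLOCKED_SOURCES
    record = {
        "time": datetime.now(timezone.utc).isoformat(),
        "source": event.get("source"),        # assumed field name
        "file_path": event.get("file_path"),  # assumed field name
        "blocked": blocked,
    }
    with open(log_path, "a", encoding="utf-8") as log:
        log.write(json.dumps(record) + "\n")
    if blocked:
        print("Settings change blocked by team policy", file=sys.stderr)
        return 2  # assumption: exit code 2 blocks the change
    return 0


# Runs only when a log path is passed as the single argument.
if __name__ == "__main__" and len(sys.argv) == 2:
    sys.exit(handle(sys.stdin, sys.argv[1]))
```

The script writes the log entry before it returns, so blocked attempts are recorded alongside accepted ones.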

### Reporting security issues

If you discover a security vulnerability in Claude Code:

1. Do not disclose it publicly
2. Report it through our [HackerOne program](https://hackerone.com/4f1f16ba-10d3-4d09-9ecc-c721aad90f24/embedded_submissions/new)
3. Include detailed reproduction steps
4. Allow time for us to address the issue before public disclosure

## Related resources

* [Security guidance plugin](/docs/en/security-guidance): have Claude review and fix vulnerabilities in its own code changes during the session
* [`/security-review`](/docs/en/commands#all-commands): run an on-demand security pass over the changes on your current branch
* [Sandbox environments](/docs/en/sandbox-environments): compare isolation approaches and choose one for your threat model
* [Sandboxing](/docs/en/sandboxing): filesystem and network isolation for Bash commands
* [Permissions](/docs/en/permissions): configure permissions and access controls
* [Monitoring usage](/docs/en/monitoring-usage): track and audit Claude Code activity
* [Development containers](/docs/en/devcontainer): secure, isolated environments
* [Anthropic Trust Center](https://trust.anthropic.com): security certifications and compliance
* [CISO's guide to agentic AI](https://claude.com/blog/ciso-guide-to-agentic-ai): a security leader's framework for assessing agentic AI deployments