# Self-hosted environments
Source: https://code.claude.com/docs/en/self-hosted-environments

Run Claude Code cloud sessions on infrastructure you control: set up a self-hosted environment, deploy runners, and route sessions to your own compute.

> [!NOTE]
>
> Self-hosted environments are in public beta on Team and Enterprise plans and are off by default. See [Availability and limitations](#availability-and-limitations) for the enablement path and what's excluded.

A self-hosted environment executes Claude Code cloud sessions on infrastructure your organization operates. A [cloud session](/docs/en/claude-code-on-the-web) is any session that runs somewhere other than the developer's machine. Developers start them from claude.ai, the mobile and desktop apps, the terminal with [`claude --cloud`](/docs/en/claude-code-on-the-web#from-terminal-to-cloud), and [cloud scheduled tasks](/docs/en/routines). By default, cloud sessions execute on Anthropic's infrastructure.

In a self-hosted environment, those same sessions execute inside your network. The developer experience is the same, apart from the differences in [Availability and limitations](#availability-and-limitations) and the deploy page's [known issues](/docs/en/self-hosted-environments-deploy#known-issues-and-limitations).

* If your team runs Claude Code only on developers' own machines, there's nothing here to configure
* To run Claude Code on your own always-on machine and drive it from other devices, use [Remote Control](/docs/en/remote-control), which is also available on Pro, Max, and Ultra plans
* When you're ready to set up, go straight to the [quickstart](/docs/en/self-hosted-environments-quickstart); to review the security posture first, start with [Deploy to production](/docs/en/self-hosted-environments-deploy)

To learn how self-hosting works and when to choose it, read [How self-hosted environments work](#how-self-hosted-environments-work) and [Why self-host](#why-self-host).

## How self-hosted environments work

Self-hosting has three required parts and a recommended [self-hosted Agent Proxy](/docs/en/self-hosted-agent-proxy):

* **Environment**: a named destination that cloud sessions can be sent to. Your organization creates environments in claude.ai admin settings, and each one groups a set of runners.
* **Runner**: a program running on hosts inside your network. Runners execute the sessions; the idea is the same as a self-hosted CI runner.
* **Session**: one Claude Code task a developer started.
* **Self-hosted Agent Proxy**: a proxy you run in your network that adds saved credentials to sessions' requests. Use one by default, unless [its limits](/docs/en/self-hosted-agent-proxy#limits-of-the-self-hosted-agent-proxy) rule it out. It's in public beta, needs [Claude Tag](/docs/en/self-hosted-agent-proxy-setup#what-setup-needs), and [sends request details to Anthropic](/docs/en/self-hosted-agent-proxy-data).

When a developer starts a cloud session, the session-start UI shows an environment picker that lists Anthropic-hosted environments alongside any your organization has created. If the developer chooses yours, Anthropic's control plane places the session on your environment's queue. A runner claims it, clones the repository the developer chose, and starts a Claude Code process on your host to run it. The runner authenticates to your git host with credentials you configure; [Configure git](/docs/en/self-hosted-environments-deploy#configure-git) covers the options.

Sessions reach your internal services from inside your network, and they reach your git host the same way when it's internal. Traffic to Anthropic (queue polling, the session's event stream, and, by default, model inference) is outbound HTTPS to `api.anthropic.com`. [Network requirements](/docs/en/self-hosted-environments-deploy#network-requirements) has the short list of further hosts sessions can reach. Anthropic never connects into your network.

This diagram shows network paths without a self-hosted Agent Proxy:

![Architecture diagram of a self-hosted environment: your network boundary contains a runner, two Claude Code session processes inside it, and your git host, with api.anthropic.com outside holding queue, session stream, and inference. The runner polls the queue and reaches the git host, each session process opens its own stream, inference, and git connections, and every connection is outbound from your network, with none inbound.](https://mintcdn.com/claude-code/YB7cfQ3GGHWloF2k/images/self-hosted-network-paths.svg?fit=max\&auto=format\&n=YB7cfQ3GGHWloF2k\&q=85\&s=bb83788f86eaf972040adde36f8b4474)

The two Claude Code boxes in the diagram are session processes: one runner executing two sessions at once, up to its configured capacity. A runner serves one [owner](#key-concepts) at a time and locks to that owner when it claims its first session, so checked-out code never mixes between owners; [Runner lifecycle](#runner-lifecycle) covers the rule.

You can start runners yourself and keep them running, or run the [autoscaling orchestrator](/docs/en/self-hosted-environments-configuration#on-demand-runners), a second process you host, which starts runners as sessions queue. Either way, you set the environment up once, and it appears in the picker on every supported surface.
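The routing described above is a pull model: the control plane only queues sessions, and runners ask for them. This minimal sketch models that in memory. The class and function names, the environment names, and the repository names are placeholders for illustration, not Anthropic's implementation or API.

```python
from collections import deque
from dataclasses import dataclass
from typing import Optional


@dataclass(frozen=True)
class Session:
    session_id: str
    repo: str


class ControlPlane:
    """Hypothetical stand-in for the hosted side: one queue per environment."""

    def __init__(self) -> None:
        self._queues = {}

    def enqueue(self, environment: str, session: Session) -> None:
        # Sessions are addressed to an environment, never to a specific runner.
        self._queues.setdefault(environment, deque()).append(session)

    def claim(self, environment: str) -> Optional[Session]:
        queue = self._queues.get(environment)
        return queue.popleft() if queue else None


def poll_once(control_plane: ControlPlane, environment: str) -> list[str]:
    """One runner poll. The runner initiates the call, so nothing connects inbound."""
    session = control_plane.claim(environment)
    if session is None:
        return []
    return [
        f"claim {session.session_id}",
        f"clone {session.repo}",
        f"start process for {session.session_id}",
    ]


plane = ControlPlane()
plane.enqueue("corp-east", Session("s1", "example/api"))  # hypothetical names
steps = poll_once(plane, "corp-east")
print(steps)
```

A runner that polls a different environment name gets nothing back, which mirrors how each environment groups its own set of runners.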

## Availability and limitations

Check these before planning a rollout:

* **Plans**: public beta for Team and Enterprise organizations. Self-hosted environments are off by default; an [Owner](/docs/en/cloud-environments#organization-shared-environments) turns on **Allow self-hosted environments** on the [**Cloud environments** admin page](https://claude.ai/admin-settings/cloud-environments), which requires [cloud sessions](/docs/en/claude-code-on-the-web) to be enabled for the organization.
* **Zero Data Retention and HIPAA**: unavailable for organizations with [Zero Data Retention](/docs/en/zero-data-retention) enabled or with the [HIPAA configuration](/docs/en/hipaa-setup) applied.
* **Model inference**: sessions use the Anthropic API by default. You can configure a runner to [send model requests to Amazon Bedrock or Google Cloud's Agent Platform](/docs/en/self-hosted-environments-configuration#send-model-requests-to-bedrock-or-agent-platform) instead. Session content goes to Anthropic in both cases. On a runner that sends model requests to Bedrock or Agent Platform, [server-managed settings](/docs/en/server-managed-settings) and organization policies from claude.ai don't reach sessions.
* **Surfaces**: self-hosted environments can run sessions started from [claude.ai/code](https://claude.ai/code), the mobile and desktop apps, [cloud scheduled tasks](/docs/en/routines), and the terminal (with [`claude --cloud`](/docs/en/claude-code-on-the-web#from-terminal-to-cloud) or an [`--environment` dispatch](/docs/en/self-hosted-environments-testing#run-the-test-loop)). [Claude Tag](https://claude.com/docs/claude-tag/overview) sessions can run in them too, but Claude can use [Claude Tag bundles](https://claude.com/docs/claude-tag/concepts/glossary#bundle) in those sessions only through a [self-hosted Agent Proxy](/docs/en/self-hosted-agent-proxy). [Claude Security](/docs/en/claude-security) and [Code Review](/docs/en/code-review) sessions don't route to self-hosted environments yet. Support for those two surfaces follows separately.
* **Repositories**: sessions check out repositories from GitHub or GitHub Enterprise Server. Sessions started with an `--environment` dispatch can also use another git host:
  * **GitHub**: see [GitHub authentication options](/docs/en/claude-code-on-the-web#github-authentication-options).
  * **GitHub Enterprise Server**: see its [network requirements](/docs/en/github-enterprise-server#network-requirements).
  * **Another git host**: see the [requirements for starting a session with `--environment`](/docs/en/self-hosted-environments-deploy#start-a-session-on-a-repository-outside-github).
* **Billing**: sessions in a self-hosted environment consume your organization's Claude Code usage the same way sessions in Anthropic-hosted environments do.
* **Ultrareview**: Claude Code refuses to start [ultrareview](/docs/en/ultrareview#requirements) while the **Allow self-hosted environments** setting is on.
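The hard constraints in this list can be written as a planning checklist. The sketch below is one way to do that; the dictionary keys and the labels for plans, surfaces, and git hosts are hypothetical names, not fields from an Anthropic API, and it covers only the conditions that block a session outright.

```python
# All labels below are hypothetical, chosen to mirror the list of limitations.
SUPPORTED_PLANS = {"team", "enterprise"}
UNROUTED_SURFACES = {"claude-security", "code-review"}
GITHUB_HOSTS = {"github", "github-enterprise-server"}


def rollout_blockers(org: dict, surface: str, git_host: str) -> list[str]:
    """Return the reasons a session couldn't run in a self-hosted environment."""
    blockers = []
    if org["plan"] not in SUPPORTED_PLANS:
        blockers.append("plan must be Team or Enterprise")
    if not org["cloud_sessions_enabled"]:
        blockers.append("cloud sessions must be enabled")
    if not org["allow_self_hosted"]:
        blockers.append("an Owner must allow self-hosted environments")
    if org["zero_data_retention"] or org["hipaa"]:
        blockers.append("unavailable with Zero Data Retention or HIPAA")
    if surface in UNROUTED_SURFACES:
        blockers.append("surface doesn't route to self-hosted environments yet")
    # Git hosts outside GitHub work only for an --environment dispatch.
    if git_host not in GITHUB_HOSTS and surface != "environment-dispatch":
        blockers.append("other git hosts need an --environment dispatch")
    return blockers


org = {
    "plan": "team",
    "cloud_sessions_enabled": True,
    "allow_self_hosted": True,
    "zero_data_retention": False,
    "hipaa": False,
}
print(rollout_blockers(org, "web", "github"))  # []
print(rollout_blockers(org, "web", "other"))
```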

## Why self-host

Most teams are better served by Anthropic-hosted environments, which need no infrastructure to run or maintain. Self-hosting is for teams whose network, tooling, or compliance requirements call for keeping session execution on infrastructure they control. If that describes your team, plan for the operational ownership self-hosting carries: you build and maintain the runner image, operate the fleet, and control its network.

In exchange, self-hosting gives you network access, custom tooling, and compliance control:

* **Network access**: sessions run inside your network and can reach internal services, databases, and registries without exposing them to the public internet
* **Custom tooling**: pre-install compilers, SDKs, and internal CLIs in your runner image so every session starts ready to build
* **Compliance**: repository checkouts and build artifacts stay on infrastructure you control. Session content still goes to `api.anthropic.com`.

## Environments, runners, and sessions

Environments are managed on the **Cloud environments** page in claude.ai admin settings; runners are processes you start and manage on your own infrastructure.

### Key concepts

These terms appear throughout the self-hosted pages:

| Term | What it is |
| :- | :- |
| Environment | A named group of your runners, created in claude.ai settings. Sessions are routed to an environment, not to an individual runner. |
| Environment secret | The single shared credential runners use to authenticate and register with the environment. Shown once at environment creation, labeled **environment key** in the admin UI. |
| Runner | The long-lived process you deploy. A runner registers with the environment, receives a runner token, and polls for sessions. |
| Session | One Claude Code task, started from claude.ai, the mobile app, or another Anthropic surface such as a scheduled task or an agent. Each session runs as a child Claude Code process the runner spawns. |

In API fields, token claims, and metric names, the environment appears as `pool` and the environment ID as `pool_id`. The [reference](/docs/en/self-hosted-environments-reference) maps the two sets of names, including the deprecated `pool` flag names.

A runner serves one owner at a time. The first session a runner picks up locks the runner to that session's owner, and the runner then runs sessions only for that owner, up to a configured capacity. Who the owner is depends on how the session started:

* **Sessions a user starts**: the owner is that user's account.
* **Claude Tag channel sessions**: Claude runs them with no user account attached, so the owner is the [Claude Tag agent](https://claude.com/docs/claude-tag/concepts/glossary#agent-identity) that started the session. Every channel session that agent starts has the same owner, regardless of who sent the Slack message. If you run a runner at a `--capacity` above one or with a positive `--drain-grace-sec`, then once it locks to that agent it serves sessions that different people started.

The minimum fleet size is therefore the number of owners you expect to be active at once, counting users and Claude Tag agents.
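The sizing rule can be sketched as a small calculation over the sessions you expect at peak. The session records, names, and helper functions are hypothetical. The sketch also assumes that an owner with more concurrent sessions than `--capacity` needs additional runners locked to that same owner.

```python
from collections import Counter
from math import ceil


def owner_of(session: dict) -> tuple[str, str]:
    """Channel sessions belong to the agent, all others to the user."""
    if session.get("agent"):
        return ("agent", session["agent"])
    return ("user", session["user"])


def min_runners(sessions: list[dict], capacity: int) -> int:
    """Runners needed to run every session at once without mixing owners."""
    per_owner = Counter(owner_of(s) for s in sessions)
    # Assumption: overflow past capacity goes to another runner for that owner.
    return sum(ceil(count / capacity) for count in per_owner.values())


# Hypothetical peak load: two users and one Claude Tag agent.
peak = [
    {"user": "alice"},
    {"user": "alice"},
    {"user": "alice"},
    {"user": "bob"},
    {"user": "alice", "agent": "triage"},  # "user" is the Slack sender here
    {"user": "carol", "agent": "triage"},
]
print(min_runners(peak, capacity=4))  # 3
print(min_runners(peak, capacity=2))  # 4
```

Raising capacity never brings the result below the number of distinct owners, because spare slots on a locked runner can't serve anyone else.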

### Session lifecycle

When a developer starts a session and selects your environment, Anthropic's control plane places the session on the environment's queue. From there:

1. A runner with free capacity claims the session and holds a lease on it.
2. The runner clones the repository into its working directory and spawns a child Claude Code process.
3. The child streams events back over HTTPS while the runner keeps polling; each poll refreshes the lease and doubles as the heartbeat.
4. If the runner stops polling, its lease lapses after about 60 seconds. The server can then take a few minutes, and sometimes longer, to requeue the session for another runner.
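The lease in these steps behaves like a deadline that each poll pushes forward. A minimal sketch, using the documented lease of about 60 seconds and sample poll times; the `Lease` class is illustrative only.

```python
LEASE_SECONDS = 60  # the lease lapses after about 60 seconds


class Lease:
    """Hypothetical model of the lease a runner holds on a session."""

    def __init__(self, claimed_at: float) -> None:
        self.last_poll = claimed_at

    def record_poll(self, now: float) -> None:
        # A poll refreshes the lease and doubles as the heartbeat.
        self.last_poll = now

    def lapsed(self, now: float) -> bool:
        return now - self.last_poll > LEASE_SECONDS


lease = Lease(claimed_at=0)
for t in (15, 30, 45):  # sample poll times, then silence
    lease.record_poll(t)

print(lease.lapsed(100))  # False
print(lease.lapsed(110))  # True
```

A lapsed lease makes the session eligible for requeueing; the requeue itself happens later and isn't modeled here.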

The runner gives each poll request 10 seconds. When a request times out, is lost, or gets a response the runner can't parse (for example, a page from an intercepting proxy that answers the poll itself), the runner keeps serving its live sessions and retries after a second or two instead of waiting for the next scheduled poll. Each time another request fails in one of those ways, the runner doubles the gap before the next retry, up to 20 seconds. It shortens the gap whenever the lease is close to expiring.
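This retry behavior is capped exponential backoff. In the sketch below, the 20-second cap comes from this page, and the first gap uses 1 second from the page's "a second or two". The runner also shortens the gap whenever the lease is close to expiring, which isn't modeled here.

```python
MAX_GAP = 20          # cap on the gap between retries, in seconds
FIRST_GAP = 1         # the first retry comes after a second or two


def retry_gap(failures: int) -> int:
    """Seconds to wait after `failures` consecutive failed polls (1 or more)."""
    return min(FIRST_GAP * 2 ** (failures - 1), MAX_GAP)


print([retry_gap(n) for n in range(1, 8)])  # [1, 2, 4, 8, 16, 20, 20]
```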

### Runner lifecycle

The first session a runner picks up locks the runner to that session's owner, and the runner runs up to `--capacity` concurrent sessions for that owner. While the runner has active sessions and hasn't received a shutdown signal or reached its retire time, the runner keeps claiming the locked owner's queued work. What happens once they finish depends on [`--drain-grace-sec`](/docs/en/self-hosted-environments-reference#runner-cli-flags):

* **At the default of `0`**: the runner exits as soon as its active sessions finish, without polling for more. The orchestrator you deploy it under, such as Kubernetes, can then restart it with a fresh disk, ready to serve any owner.
* **At a positive value**: the runner keeps polling the locked owner's queue for that many seconds before exiting.

This lifecycle isolates each owner's checked-out code without requiring the runner to delete disk state between owners.
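The owner lock, capacity limit, and drain grace period can be sketched as a small state machine. The `Runner` class and its methods are hypothetical; `capacity` and `drain_grace_sec` stand in for `--capacity` and `--drain-grace-sec`, and shutdown signals and retire time are left out.

```python
from typing import Optional


class Runner:
    """Hypothetical model of the owner lock and the exit rule."""

    def __init__(self, capacity: int, drain_grace_sec: int = 0) -> None:
        self.capacity = capacity
        self.drain_grace_sec = drain_grace_sec
        self.owner: Optional[str] = None
        self.active: set[str] = set()
        self.idle_since: Optional[float] = None

    def try_claim(self, session_id: str, owner: str) -> bool:
        if self.owner is not None and owner != self.owner:
            return False  # locked to a different owner
        if len(self.active) >= self.capacity:
            return False  # no free slot
        self.owner = owner  # the first claim sets the lock for good
        self.active.add(session_id)
        self.idle_since = None
        return True

    def finish(self, session_id: str, now: float) -> None:
        self.active.discard(session_id)
        if not self.active:
            self.idle_since = now  # the grace period starts here

    def should_exit(self, now: float) -> bool:
        if self.idle_since is None:
            return False
        return now - self.idle_since >= self.drain_grace_sec


runner = Runner(capacity=2, drain_grace_sec=30)
print(runner.try_claim("s1", "alice"))  # True
print(runner.try_claim("s2", "bob"))    # False
runner.finish("s1", now=100)
print(runner.should_exit(now=110))      # False
print(runner.should_exit(now=130))      # True
```

The lock is never cleared in place. Only a new runner process starts without an owner.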

Whether you need `--retire-at` depends on how your infrastructure stops a runner. A kill that delivers `SIGTERM` needs no flag: the runner drains as [Shutdown timing](/docs/en/self-hosted-environments-deploy#shutdown-timing) describes, or keeps serving the sessions it already holds when you set [`--defer-shutdown-max-min`](/docs/en/self-hosted-environments-deploy#defer-the-drain-past-the-first-signal).

Other mechanisms, such as a sandbox lifetime cap or spot-instance reclamation, destroy hosts at a known wall-clock time without a signal, or with a grace period too short to drain. In that case, pass `--retire-at <epoch-seconds>` set to a few minutes before that time. At the retire time:

1. The runner stops taking new work.
2. The runner releases each active session through the same release path the [`--release-idle-session-min`](/docs/en/self-hosted-environments-reference#runner-cli-flags) flag uses, so the session resumes on a fresh runner when the user sends their next message. The timing of each release depends on the session's state:
   * The runner releases a session that's mid-turn after that turn finishes. It first waits for the session's process to report the turn's end to Anthropic, for no longer than [`SELF_HOSTED_RUNNER_POST_TURN_SETTLE_MS`](/docs/en/self-hosted-environments-reference#environment-variable-only-settings). Before v2.1.280, the runner released the session as soon as the turn finished.
   * When a turn finishes and leaves background tasks running, the runner waits up to 60 seconds for them, then releases the session even if they're still running. If the tasks have finished but the follow-up turn that reads their results hasn't run yet, the runner keeps the session until that turn finishes, and waits no longer than [`SELF_HOSTED_RUNNER_BG_RESULT_GRACE_MS`](/docs/en/self-hosted-environments-reference#environment-variable-only-settings) for that turn to start.
3. The runner exits 0 once all its sessions are released.
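The release timing in step 2 can be sketched as a decision per session state. The state names and the function are hypothetical, and the millisecond limits in the example are placeholders for `SELF_HOSTED_RUNNER_POST_TURN_SETTLE_MS` and `SELF_HOSTED_RUNNER_BG_RESULT_GRACE_MS`, not their defaults.

```python
from enum import Enum, auto

BACKGROUND_WAIT_MS = 60_000  # up to 60 seconds for background tasks


class State(Enum):
    """Hypothetical session states after the retire time has passed."""

    MID_TURN = auto()              # also covers a follow-up turn once it starts
    AWAITING_TURN_REPORT = auto()  # turn finished, end not yet reported
    BACKGROUND_RUNNING = auto()
    FOLLOW_UP_PENDING = auto()     # tasks finished, follow-up turn not started


def ready_to_release(state: State, waited_ms: int,
                     settle_ms: int, bg_result_grace_ms: int) -> bool:
    """`waited_ms` is the time the session has spent in its current state."""
    if state is State.MID_TURN:
        return False  # wait for the turn to finish
    limits = {
        State.AWAITING_TURN_REPORT: settle_ms,
        State.BACKGROUND_RUNNING: BACKGROUND_WAIT_MS,
        State.FOLLOW_UP_PENDING: bg_result_grace_ms,
    }
    return waited_ms >= limits[state]


# Placeholder limits, not the documented defaults.
print(ready_to_release(State.MID_TURN, 300_000, 5_000, 20_000))           # False
print(ready_to_release(State.BACKGROUND_RUNNING, 60_000, 5_000, 20_000))  # True
```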

A turn that is still running when the host is killed is lost; [Shutdown timing](/docs/en/self-hosted-environments-deploy#shutdown-timing) covers sizing the margin. Without `--retire-at`, a host kill that sends no signal is indistinguishable from a crash: the control plane records a lost worker rather than a clean release, and the session requeues to another runner.
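Because `--retire-at` takes epoch seconds, a launch script has to subtract the margin from the known kill time and convert the result. A minimal sketch; the helper name, the kill time, and the five-minute margin are assumptions, so size the margin for your own turn lengths.

```python
from datetime import datetime, timedelta, timezone


def retire_at_args(kill_time: datetime, margin: timedelta) -> list[str]:
    """Hypothetical helper: build the flag from the host's known kill time."""
    if kill_time.tzinfo is None:
        # A naive datetime would be interpreted in the host's local time zone.
        raise ValueError("kill_time must be timezone-aware")
    epoch_seconds = int((kill_time - margin).timestamp())
    return ["--retire-at", str(epoch_seconds)]


# Assumption: the host is destroyed at this time, with a five-minute margin.
kill_time = datetime(2030, 1, 1, tzinfo=timezone.utc)
args = retire_at_args(kill_time, timedelta(minutes=5))
print(args)  # ['--retire-at', '1893455700']
```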

### Network paths

The runner and its sessions make several kinds of outbound connection, and no inbound connectivity from Anthropic is required:

* **Control plane**: the runner polls `api.anthropic.com` for work and posts setup-progress and failure events, all outbound HTTPS. Polling doubles as the runner's heartbeat.
* **Git**: the runner clones from and pushes to your git host over HTTPS or SSH, authenticated with credentials your deployment provides. See [Configure git](/docs/en/self-hosted-environments-deploy#configure-git) for the options, including per-session minted credentials. With the [Anthropic git proxy](/docs/en/self-hosted-environments-deploy#use-the-anthropic-git-proxy), git traffic for repositories on github.com goes through `api.anthropic.com` instead.
* **Session child**: the child Claude Code process holds the session's event stream to `api.anthropic.com`, and makes its own outbound calls for model inference and for git commands run during the session. In a session that uses [Anthropic-managed git](/docs/en/self-hosted-environments-deploy#use-the-anthropic-git-proxy), the child opens a WebSocket connection to `api.anthropic.com` that carries github.com traffic from `git` and `gh`.
* **SCM connector**: the orchestrator's optional [SCM connector](/docs/en/self-hosted-environments-reference#scm-connector-flags) uses a tunnel, a WebSocket connection to `api.anthropic.com`. The connector isn't available, so the tunnel doesn't open.

See [Network requirements](/docs/en/self-hosted-environments-deploy#network-requirements) for the full egress list. The [diagram above](#how-self-hosted-environments-work) shows these paths, apart from the optional SCM connector and the Anthropic-managed git connection.

By default, model inference uses the Anthropic API. The control plane delivers the API endpoint to each session, and the session authenticates with an Anthropic-issued, session-scoped OAuth token. To send model requests to your own cloud account instead, see [Send model requests to Bedrock or Agent Platform](/docs/en/self-hosted-environments-configuration#send-model-requests-to-bedrock-or-agent-platform).
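To see how the git and inference options change where traffic goes, the sketch below maps each kind of connection to its destination for a runner with no self-hosted Agent Proxy. The function, its parameters, and the `example.com` host are hypothetical, and the result isn't a complete egress allowlist.

```python
from typing import Optional

ANTHROPIC_API = "api.anthropic.com"


def outbound_paths(git_host: str, anthropic_git_proxy: bool = False,
                   inference_host: Optional[str] = None) -> dict[str, str]:
    """Hypothetical summary of destinations; not the full egress list."""
    # The Anthropic git proxy reroutes git traffic only for github.com.
    proxied = anthropic_git_proxy and git_host == "github.com"
    return {
        "control plane": ANTHROPIC_API,
        "session event stream": ANTHROPIC_API,
        "model inference": inference_host or ANTHROPIC_API,
        "git": ANTHROPIC_API if proxied else git_host,
    }


# Assumption: inference.example.com stands in for a cloud provider endpoint.
paths = outbound_paths("github.com", inference_host="inference.example.com")
for kind, host in paths.items():
    print(f"{kind}: {host}")
```

The control plane and event stream entries don't depend on either option, so `api.anthropic.com` stays on the egress list in every combination.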

Corporate egress proxies are supported. The runner and the optional [autoscaling orchestrator](/docs/en/self-hosted-environments-configuration#on-demand-runners) honor the proxy and mTLS environment variables described in [Network configuration](/docs/en/network-config), such as `HTTPS_PROXY` and `NO_PROXY`; set them in each process's environment. The variables cover control-plane calls, the orchestrator's [SCM connector](/docs/en/self-hosted-environments-reference#scm-connector-flags) WebSocket, and the built-in clone for HTTPS remotes. Sessions inherit the variables from the runner. Session streaming uses server-sent events over HTTPS, so a proxy in the path must not buffer responses.

* **Proxy authentication**: if your proxy also requires a `Proxy-Authorization` header, the runner can add it to each connection it opens to the proxy; see [Authenticate to an egress proxy](/docs/en/self-hosted-environments-deploy#authenticate-to-an-egress-proxy).
* **Long-lived responses**: if a runner picks up a session but Claude never answers its first message, your proxy may be the cause. See [A session is picked up, but Claude never answers its first message](/docs/en/self-hosted-environments-deploy#when-a-sessions-first-message-is-never-answered).
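Setting the proxy variables on the runner process is enough for sessions because child processes inherit their parent's environment. This sketch shows that inheritance with two Python one-liners standing in for the runner and a session; the stand-in scripts and the `example.com` addresses are assumptions, not the real runner command.

```python
import os
import subprocess
import sys

# Assumption: placeholder proxy address and internal git host.
runner_env = {
    **os.environ,
    "HTTPS_PROXY": "http://proxy.example.com:3128",
    "NO_PROXY": "git.example.com,localhost",
}

# Stand-in session: prints the proxy setting it sees.
SESSION = "import os; print(os.environ['HTTPS_PROXY'])"
# Stand-in runner: spawns the session without passing an environment.
RUNNER = (
    "import subprocess, sys; "
    f"subprocess.run([sys.executable, '-c', {SESSION!r}], check=True)"
)

result = subprocess.run(
    [sys.executable, "-c", RUNNER],
    env=runner_env,
    capture_output=True,
    text=True,
    check=True,
)
print(result.stdout.strip())  # http://proxy.example.com:3128
```

The orchestrator is a separate process, so it needs the same variables in its own environment.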

#### Network paths with a self-hosted Agent Proxy

When you point a runner at a [self-hosted Agent Proxy](/docs/en/self-hosted-agent-proxy), the runner [registers](/docs/en/self-hosted-agent-proxy-deploy#how-runners-register-through-the-agent-proxy) and polls through it by default. Claude Code on that runner sends each session's requests to the Agent Proxy, including requests to `api.anthropic.com`. Apply the [runner egress rule](/docs/en/self-hosted-agent-proxy-setup#apply-the-runner-egress-rule) to each runner, because only that rule stops a session from reaching other hosts directly.

This diagram shows network paths with a self-hosted Agent Proxy:

![Diagram of a self-hosted environment with an Agent Proxy: runners and their sessions send their requests to the proxy, which checks them with Anthropic, forwards API calls to Anthropic, and forwards allowed requests to the hosts that sessions call. An optional orchestrator starts runners and polls Anthropic directly.](https://mintcdn.com/claude-code/YB7cfQ3GGHWloF2k/images/self-hosted-agent-proxy-pieces.svg?fit=max\&auto=format\&n=YB7cfQ3GGHWloF2k\&q=85\&s=9fdd7f88abf431cc9e306eb6ea9058b5)

Check how the self-hosted Agent Proxy interacts with [Anthropic-managed git](/docs/en/self-hosted-environments-deploy#use-the-anthropic-git-proxy) and with a corporate egress proxy:

* **Anthropic-managed git**: the self-hosted Agent Proxy [relays GitHub traffic](/docs/en/self-hosted-agent-proxy-data#github-traffic-the-proxy-relays) to Anthropic in place of the [session child's WebSocket connection](#network-paths).
* **Corporate egress proxy**: the self-hosted Agent Proxy is separate from your corporate egress proxy. The runner and its sessions connect to the Agent Proxy directly and ignore `HTTPS_PROXY` for it. You can't combine the runner's [`--agent-proxy-url`](/docs/en/self-hosted-environments-reference#runner-cli-flags) flag with `--proxy-authorization-command` or `--proxy-authorization-file`. See [Runner requirements behind the Agent Proxy](/docs/en/self-hosted-agent-proxy-setup#runner-requirements-behind-the-agent-proxy).
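If you generate runner arguments from templates, you could catch that flag conflict before deploying. A minimal sketch: the three flag names come from this page, while the helper, the example values, and the handling of both `--flag value` and `--flag=value` forms are assumptions.

```python
AGENT_PROXY_FLAG = "--agent-proxy-url"
INCOMPATIBLE_FLAGS = {"--proxy-authorization-command", "--proxy-authorization-file"}


def agent_proxy_conflicts(argv: list[str]) -> list[str]:
    """Hypothetical check: list flags that can't accompany --agent-proxy-url."""
    # Assumption: flags appear as "--flag value" or "--flag=value".
    names = {arg.split("=", 1)[0] for arg in argv if arg.startswith("--")}
    if AGENT_PROXY_FLAG not in names:
        return []
    return sorted(names & INCOMPATIBLE_FLAGS)


# Placeholder URL and path.
argv = [
    "--agent-proxy-url", "https://agent-proxy.example.com",
    "--proxy-authorization-file=/etc/example/proxy-auth",
]
print(agent_proxy_conflicts(argv))  # ['--proxy-authorization-file']
```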

## What stays on your infrastructure

Repository checkouts, build artifacts, secrets, and any files a session creates or modifies stay on the machines you provision. The conversation itself, including prompts, responses, and tool results, goes to `api.anthropic.com`, and Anthropic stores the session transcript so you can resume the session from another [supported surface](#availability-and-limitations). When a runner [sends model requests to Amazon Bedrock or Google Cloud's Agent Platform](/docs/en/self-hosted-environments-configuration#send-model-requests-to-bedrock-or-agent-platform), the conversation still goes to `api.anthropic.com` in the session's event stream.

A self-hosted environment moves session execution into your network. The control plane remains Anthropic-hosted: session orchestration, queueing, and the claude.ai interface continue to run on Anthropic's infrastructure.

> [!NOTE]
>
> When sessions go through a [self-hosted Agent Proxy](/docs/en/self-hosted-agent-proxy), Anthropic also receives the proxy's [checks](/docs/en/self-hosted-agent-proxy-data#request-details-in-each-check) and the [GitHub traffic the proxy relays](/docs/en/self-hosted-agent-proxy-data#github-traffic-the-proxy-relays). What it receives can include secrets your sessions send, such as cookies, API keys in headers, and query-string tokens. See [What the self-hosted Agent Proxy sends to Anthropic](/docs/en/self-hosted-agent-proxy-data).

## Get started

The self-hosted environments pages are organized by what you're doing:

* [Quickstart](/docs/en/self-hosted-environments-quickstart): install Claude Code, create an environment, start a runner, and route your first session
* [Deploy to production](/docs/en/self-hosted-environments-deploy): security hardening, network egress, git credentials, Kubernetes and Compose recipes, known issues, and troubleshooting
* [Self-hosted Agent Proxy](/docs/en/self-hosted-agent-proxy): run a proxy in your network that adds credentials from your [Claude Tag bundles](https://claude.com/docs/claude-tag/concepts/glossary#bundle) to sessions' requests
* [Customize sessions](/docs/en/self-hosted-environments-configuration): wrapper scripts for per-session credentials, lifecycle hooks, on-demand runners, MCP servers, and permissions
* [Test end to end](/docs/en/self-hosted-environments-testing): a CI smoke test that verifies a runner image before you promote it
* [Reference](/docs/en/self-hosted-environments-reference): every CLI flag, environment variable, metric, and the health endpoint
* [Verify session identity](/docs/en/self-hosted-environments-identity): validate the session token from your own services before granting access