# Customize sessions in self-hosted environments
Source: https://code.claude.com/docs/en/self-hosted-environments-configuration

Customize self-hosted environment sessions with wrapper scripts for per-session credentials, lifecycle hooks, and on-demand runner spawning.

> [!NOTE]
>
> Self-hosted environments are in public beta on Team and Enterprise plans; an [Owner](/docs/en/cloud-environments#organization-shared-environments) enables them by turning on **Allow self-hosted environments** on the [**Cloud environments** admin page](https://claude.ai/admin-settings/cloud-environments). This page assumes a working runner; see the [quickstart](/docs/en/self-hosted-environments-quickstart) for setup and [Deploy to production](/docs/en/self-hosted-environments-deploy) for the fleet recipes.

A [self-hosted environment](/docs/en/self-hosted-environments) runs Claude Code [cloud sessions](/docs/en/claude-code-on-the-web) on your own infrastructure, executed by a runner process you deploy. With no configuration, that runner clones the session's repository, spawns Claude Code, and cleans up. This page is for the platform engineer operating the runners: it covers the extension points for when those defaults don't fit, from per-session credential provisioning to replacing checkout entirely. Wrappers and hooks run as executable files on the runner host, which is Linux or macOS, and the examples on this page assume a POSIX shell.

A few hook environment variables on this page still use `pool`, such as `CLAUDE_RUNNER_POOL_ID`; the CLI flag and env var names use `environment`, such as `--environment-secret-file`.

## Wrapper scripts

Use a wrapper script when each session needs setup the runner can't do on its own:

* Provisioning short-lived credentials scoped to the session creator
* Exporting environment-specific secrets
* Preparing language toolchains
* Applying resource limits around the child process

The runner starts your wrapper in place of the Claude Code binary each time it starts a session, including when a session resumes or is requeued. End the wrapper by `exec`-ing into `$CLAUDE_RUNNER_CLAUDE_BIN`, the runner's own binary, so signals and exit codes propagate correctly.

Point `--exec-path`, or `SELF_HOSTED_RUNNER_EXEC_PATH`, at the wrapper when you start the runner, replacing `<writable-dir>` as the [quickstart](/docs/en/self-hosted-environments-quickstart#set-up-manually) describes:

```bash theme={null}
claude self-hosted-runner --environment-secret-file /etc/claude/environment-secret --base-dir '<writable-dir>' --exec-path /etc/claude/session-wrapper.sh
```
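
A wrapper can be only a few lines long. This minimal sketch writes one that exports a variable, adds a toolchain directory, applies a resource limit, and hands off with `exec`. The `WRAPPER` variable, `TEAM_ENV`, and `/opt/toolchain/bin` are hypothetical names used for illustration.

```bash theme={null}
# Hypothetical install path; defaults to a temp file so you can try it locally.
WRAPPER="${WRAPPER:-$(mktemp)}"

cat > "$WRAPPER" <<'EOF'
#!/bin/sh
set -eu
export TEAM_ENV=staging                 # hypothetical environment setting
export PATH="/opt/toolchain/bin:$PATH"  # hypothetical toolchain directory
ulimit -c 0                             # the child inherits this: no core dumps
# Replace this shell with the child so signals and exit codes reach the runner.
exec "$CLAUDE_RUNNER_CLAUDE_BIN" "$@"
EOF

chmod +x "$WRAPPER"
```

To try the wrapper without a runner, set `CLAUDE_RUNNER_CLAUDE_BIN` to a stand-in such as `/bin/echo` and run the file directly.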

The runner sets the following in the wrapper's environment:

| Variable | Description |
| :- | :- |
| `CLAUDE_CODE_SESSION_ACCESS_TOKEN` | The session JWT, prefixed `sk-ant-cc-`. Its `act` claim identifies the session creator, with the creator's email when the creating surface recorded it. The value is the token at spawn time; refreshes arrive over the child's stdin, so a wrapper sees only the initial value. See [Verify session identity](/docs/en/self-hosted-environments-identity). Behind a [self-hosted Agent Proxy](/docs/en/self-hosted-agent-proxy), it's a [token that works only through the proxy](/docs/en/self-hosted-agent-proxy-deploy#how-runners-register-through-the-agent-proxy) instead, unless the runner [registers directly](/docs/en/self-hosted-agent-proxy-deploy#register-a-runner-directly-with-anthropic). |
| `CCR_SESSION_ACCOUNT_EMAIL` | The session creator's email, pre-extracted by the runner from the token's `act.email` claim without signature verification. Suitable for labeling, such as commit trailers. When the email gates credential issuance, verify the token and read the claim from it instead. See [Provision credentials scoped to the session creator](#provision-credentials-scoped-to-the-session-creator). Unset when the token carries no creator email, for example in sessions your organization's service identity creates. Treat it as personally identifiable information. |
| `CLAUDE_RUNNER_CLIENT_PLATFORM` | The client surface that created the session, such as `web_claude_ai`, `desktop_app`, `ios`, `claude_code_cli`, or `scheduled_trigger`. Anthropic records the value once at session creation, so the wrapper and every lifecycle hook see the same value. Use it for adoption analytics and labeling only, not as an authorization signal. Unset when the session has no recorded or recognized surface. Requires Claude Code v2.1.229 or later. |
| `CLAUDE_RUNNER_CLAUDE_BIN` | Absolute path to the runner's own Claude Code binary. End your wrapper with `exec "$CLAUDE_RUNNER_CLAUDE_BIN" "$@"` to pass control to the pinned binary without hardcoding an install path. |
| `CLAUDE_CODE_REMOTE_SESSION_ID` | Session ID in the tagged `cse_...` form. The [lifecycle hooks](#lifecycle-hooks) see the same session as `CLAUDE_RUNNER_SESSION_ID` in `session_...` form. The UUID variables match across both, and replacing the `cse_` prefix with `session_` yields the ID shown in the session URL. |
| `CLAUDE_CODE_REMOTE_SESSION_UUID` | The same session ID in canonical UUID form, for systems that key on UUIDs. |
| `CLAUDE_CODE_REMOTE_SLACK_THREAD_URL` | For a [Claude Tag](https://claude.com/docs/claude-tag/overview) session that belongs to one Slack thread, the link to that thread. Unset for other sessions, and can be unset for a thread session too. |
| `CLAUDE_CODE_REMOTE_SLACK_THREAD_TS` | For a Claude Tag session that belongs to one Slack thread, that thread's Slack timestamp, such as `1700000000.000100`. Can be unset, and can be set when `CLAUDE_CODE_REMOTE_SLACK_THREAD_URL` isn't, so check each variable on its own. |
| `CLAUDE_CODE_REMOTE_SLACK_CHANNEL_ID` | For a Claude Tag session, the ID of the Slack channel or direct message that the session serves or that its thread is in, such as `C0123ABCDE`. A Slack timestamp identifies a message within one channel, so record this ID together with `CLAUDE_CODE_REMOTE_SLACK_THREAD_TS`. Unset for other sessions, and can be unset for a Claude Tag session too. |
| `CLAUDE_SESSION_INGRESS_TOKEN_FILE` | Absolute path to a per-session file holding the current session JWT, kept fresh across token refreshes. Shell subprocesses read it for their `Authorization` header when downloading attachments the user added to the session. `exec` preserves the variable automatically; a wrapper that rebuilds the child's environment must carry the variable over, or attachment downloads silently stop working. |
| `CLAUDE_CONFIG_DIR` | Per-session Claude config directory, written at session start from the snapshot of the runner host's config that the runner captures at startup; see [Permissions and tool approval](#permissions-and-tool-approval). Writes here are isolated to this session. The directory stays under `<base-dir>/_sessions/` after the session ends unless you start the runner with [`--remove-session-state`](/docs/en/self-hosted-environments-reference#runner-cli-flags); see [Reuse a pre-warmed checkout](/docs/en/self-hosted-environments-deploy#reuse-a-pre-warmed-checkout). |
| `CLAUDE_CODE_REMOTE_MCP_CONFIG` | Path to a file in `CLAUDE_CONFIG_DIR` holding the MCP servers the control plane delivered. If your wrapper rebuilds the child's environment, carry this variable, [`CLAUDE_CODE_REMOTE`](/docs/en/env-vars#variables), and `CLAUDE_CODE_ENVIRONMENT_KIND` over unchanged; the runner sets all three. If `CLAUDE_CODE_REMOTE` arrives but this variable or `CLAUDE_CODE_ENVIRONMENT_KIND` doesn't, the child stops any stdio, HTTP, or SSE server that your wrapper added with [`--mcp-config`](/docs/en/cli-reference#cli-flags) when an update of the delivered servers omits it. Requires Claude Code v2.1.299 or later. |
| `ANTHROPIC_BASE_URL` | The API base URL the child will use, delivered by the control plane per session and normally `https://api.anthropic.com`. Don't override it: the session's inference credential is an Anthropic-issued OAuth token that other providers don't accept. |
| `CLAUDE_CODE_OAUTH_TOKEN` | The short-lived OAuth access token the child uses for model inference, with a lifetime of about 30 minutes. The runner re-mints it before expiry and delivers the rotation over the child's stdin, so a wrapper that doesn't [keep stdin attached](#keep-stdin-and-file-descriptor-3-attached) sees only the initial value. Don't rely on your organization's IP allowlist to bound this token's use: treat it as a bearer credential that stays usable for roughly 30 minutes if it leaks, and don't log it, write it to disk, or forward it outside the session container. Behind a self-hosted Agent Proxy, it's the session's [token that works only through the proxy](/docs/en/self-hosted-agent-proxy-deploy#how-runners-register-through-the-agent-proxy) instead, unless the runner [registers directly](/docs/en/self-hosted-agent-proxy-deploy#register-a-runner-directly-with-anthropic). |
| `CLAUDE_RUNNER_ALIVE_EVERY_MS` | The runner sets how often, in milliseconds, the child reports that it's alive when a [turn starts before the child initializes](/docs/en/self-hosted-environments-reference#session-startup-timeout). If your wrapper rebuilds the child's environment, carry this variable over, or the runner can release the session during that turn and log `no child output for <n> — releasing`. Requires v2.1.309 or later on the runner and child. |
| `CLAUDE_RUNNER_REPORT_READY_IDLE` | The runner sets this variable to `1` so the child reports when the session has loaded with nothing to run. If your wrapper rebuilds the child's environment, carry this variable over, or the `ready_idle_sessions` [metric](/docs/en/self-hosted-environments-reference#prometheus-metrics) stays at `0`. Requires v2.1.337 or later on the runner and child. |
| `SESSION_INGRESS_URL`, `CLAUDE_RUNNER_API_BASE_URL` | The Anthropic API address for session-scoped calls. If your wrapper rebuilds the child's environment, carry both variables over. Wrappers receive `CLAUDE_RUNNER_API_BASE_URL` from runners on v2.1.339 or later. |
| `CLAUDE_CODE_RUNNER_FORWARDER_ORIGIN` | When set, the address of the runner's [proxy-authorization listener](/docs/en/self-hosted-environments-deploy#what-the-runner-changes-while-a-proxy-authorization-flag-is-set). If your wrapper rebuilds the child's environment, carry this variable over. Requires v2.1.339 or later on the runner and child. |

The wrapper also inherits the rest of the child's managed environment, including any server-provided environment variables. `exec` propagates all of it automatically; if your wrapper spawns the child another way, forward the full environment.
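
If the goal is to hide a few host secrets from the session, removing those names is usually safer than rebuilding the environment from a list, because every variable the runner manages still carries over. This is a minimal sketch; `run_child`, `DEPLOY_ADMIN_TOKEN`, and `BUILD_CACHE_KEY` are hypothetical names.

```bash theme={null}
# Hypothetical helper: drop named host secrets, keep everything else.
run_child() {
  unset DEPLOY_ADMIN_TOKEN BUILD_CACHE_KEY  # hypothetical host-only secrets
  exec "$CLAUDE_RUNNER_CLAUDE_BIN" "$@"     # all remaining variables propagate
}
```

End the wrapper with `run_child "$@"`. Variables that later runner versions add then reach the child without a wrapper change.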

You can read the `CLAUDE_CODE_REMOTE_SLACK_*` variables in your wrapper or [`command` hook](#command), and in what the session runs, such as shell commands, git hooks, and Claude Code hooks. The [`spawn-runner` hook](#the-spawn-runner-hook) doesn't receive them.
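
To correlate wrapper logs with lifecycle hook logs, you can convert the wrapper's `cse_...` session ID to the `session_...` form the hooks receive. This sketch applies the prefix swap from the variable table; `to_hook_session_id` and the sample ID are hypothetical.

```bash theme={null}
# Hypothetical helper: swap the cse_ prefix for session_.
to_hook_session_id() {
  case "$1" in
    cse_?*) printf 'session_%s\n' "${1#cse_}" ;;
    *) echo "expected a cse_ session ID" >&2; return 1 ;;
  esac
}

to_hook_session_id "cse_abc123"   # prints session_abc123
```

If your logging system keys on UUIDs, skip the conversion and use `CLAUDE_CODE_REMOTE_SESSION_UUID`, which already matches `CLAUDE_RUNNER_SESSION_UUID`.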

### Give a default to variables that can be unset

If your script uses `set -u`, expand `CCR_SESSION_ACCOUNT_EMAIL`, `CLAUDE_RUNNER_CLIENT_PLATFORM`, `CLAUDE_CODE_RUNNER_FORWARDER_ORIGIN`, `CLAUDE_CODE_REMOTE_SLACK_THREAD_URL`, `CLAUDE_CODE_REMOTE_SLACK_THREAD_TS`, and `CLAUDE_CODE_REMOTE_SLACK_CHANNEL_ID` with a default, such as `"${CCR_SESSION_ACCOUNT_EMAIL:-}"`. Each can be unset, and under `set -u` Bash stops with `unbound variable` when it expands an unset one.
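
This minimal sketch builds a log label under `set -u` without failing on unset values. It records the Slack thread only when both the channel ID and the timestamp are present. The `session_label` function and its output format are assumptions for illustration.

```bash theme={null}
set -u

# Hypothetical helper: print a one-line label for this session.
session_label() {
  label="platform=${CLAUDE_RUNNER_CLIENT_PLATFORM:-unknown}"
  channel="${CLAUDE_CODE_REMOTE_SLACK_CHANNEL_ID:-}"
  ts="${CLAUDE_CODE_REMOTE_SLACK_THREAD_TS:-}"
  # A timestamp identifies a message only within one channel, so require both.
  if [ -n "$channel" ] && [ -n "$ts" ]; then
    label="$label slack=$channel/$ts"
  fi
  printf '%s\n' "$label"
}
```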

### Quote the arguments and variables your script expands

Quote every argument and variable that the runner passes to your wrapper or [`command` hook](#command). Some values contain characters a shell acts on, because they hold JSON, whole sentences, or a [permission rule](/docs/en/permissions#permission-rule-syntax) such as `Bash(npm run test *)`.

* **Arguments**: pass them on as `"$@"`
* **Variables**: quote each one, as in `"${CLAUDE_CODE_REMOTE_SLACK_THREAD_URL:-}"`. The Slack thread link, for example, can contain `?` and `&`.
* **`eval` and `sh -c` strings**: don't substitute a value into a string that `eval` or `sh -c` runs, even inside quotes. Have that string reference the variable instead.
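
The `sh -c` rule can be sketched as follows: the script text stays in single quotes, and the value travels separately as a positional parameter, so the inner shell never parses it as code. The `print_thread_link` name is hypothetical.

```bash theme={null}
# Hypothetical helper: hand a value to sh -c without splicing it into the script.
print_thread_link() {
  # The word after the script sets $0; the value becomes $1 in the inner shell.
  sh -c 'printf "%s\n" "$1"' sh "${CLAUDE_CODE_REMOTE_SLACK_THREAD_URL:-}"
}
```

A value that contains `&`, `?`, or `$(...)` comes out unchanged instead of being run.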

### Keep stdin and file descriptor 3 attached

The child's stdin is the runner's control channel. Token rotations and session-end signals arrive on it. The runner also opens a pipe on file descriptor 3 and reads the child's activity signals from it to drive idle and startup timeouts. A plain `exec "$CLAUDE_RUNNER_CLAUDE_BIN" "$@"` preserves both automatically.

If your wrapper backgrounds the child with a bare `&`, it severs the child's stdin, because a shell running without job control points a background job's stdin at `/dev/null`. The session looks healthy until the initial OAuth token's roughly 30-minute lifetime expires, and then every API call that uses the token fails with `401 authentication_error`. If your wrapper must background the child, for example to keep a teardown trap alive, save stdin on file descriptor 9 and re-attach it explicitly:

```bash theme={null}
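teardown() { :; }   # placeholder: replace with your own cleanup
trap 'teardown' EXIT
exec 9<&0   # the runner uses 3, and from v2.1.309 reserves 4 and 5
"$CLAUDE_RUNNER_CLAUDE_BIN" "$@" <&9 9<&- &   # re-attach stdin, close the spare copy
CHILD=$!
wait "$CHILD"   # last command, so the wrapper exits with the child's status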
```

You can redirect the child's stdout. Leave file descriptors 3, 4, and 5 untouched, and keep stderr attached to the runner:

* **File descriptor 3**: carries the child's activity signals to the runner. Don't close it or reuse it in the wrapper.
* **File descriptors 4 and 5**: runners on Claude Code v2.1.309 or later reserve them for the child. Don't close or reuse them in the wrapper. If your wrapper uses either, for example to save stdin, move that use to a descriptor from 6 to 9, which earlier versions leave free too.
* **stderr**: when the wrapper or the child exits non-zero, the runner posts the last lines of stderr to the session and prints them in its own log. The session's user sees those lines, so don't print secrets to stderr, and remove `set -x` before you deploy the wrapper. If you redirect stderr, sessions still run, but the runner reports a failure with the exit code alone.
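
Under those rules, capturing stdout needs only one redirection on the `exec` line. This is a minimal sketch; `CHILD_LOG`, its default path, and `run_child_logged` are hypothetical.

```bash theme={null}
# Hypothetical log location.
CHILD_LOG="${CHILD_LOG:-/var/log/claude/child-stdout.log}"

# Hypothetical helper: redirect stdout only. stdin, stderr, and descriptors
# 3 to 5 pass through exec unchanged.
run_child_logged() {
  exec "$CLAUDE_RUNNER_CLAUDE_BIN" "$@" >>"$CHILD_LOG"
}
```

End the wrapper with `run_child_logged "$@"`. Avoid adding `2>&1`, which would take stderr away from the runner.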

### Pass the system prompt flags through

The system prompt and appended system prompt that Anthropic's control plane sends for a session reach your wrapper as file paths, not as inline text. The runner writes each prompt to a file in the session's config directory, `CLAUDE_CONFIG_DIR`, and passes its path in the arguments your wrapper receives, as [`--system-prompt-file <path>` or `--append-system-prompt-file <path>`](/docs/en/cli-reference#system-prompt-flags).

Runners on Claude Code v2.1.281 or later deliver the prompts as files. Before v2.1.281, the runner passed them as `--system-prompt <text>` and `--append-system-prompt <text>`.

In your wrapper script or [`command` hook](#command), handle these flags as follows:

* **Pass them through**: end the wrapper with `exec "$CLAUDE_RUNNER_CLAUDE_BIN" "$@"`, which forwards the file flags along with every other argument. Don't drop or rewrite them. If a session loses a prompt file flag, it runs without the instructions the control plane sent for it.
* **On a runner at v2.1.281 or later, a file flag you append replaces the server's, never adds to it**: each prompt file flag takes a single value and Claude Code keeps the last occurrence, so if you append `--append-system-prompt-file <path>` after `"$@"`, your file's contents replace the server's appended instructions. To add instructions on top of the server's, put them in the runner image's `CLAUDE.md`, which the runner [seeds into every session's user-level config](#how-each-session’s-config-is-assembled).

#### Fix `Argument list too long` at session start

On Linux, if you join the control plane's prompt and your own text into one `--append-system-prompt` argument, the runner logs a line like this once the argument reaches 128 KB:

```text theme={null}
Session <id> finished: failed — reason: child exited 126: /opt/wrapper.sh: line 9: /usr/local/bin/claude: Argument list too long
```

Linux limits each single argument to 32 memory pages, or 128 KB with the usual 4 KB pages. The figure from `getconf ARG_MAX`, often 2 MB, is a separate limit on all arguments and the environment together.

On Claude Code v2.1.283 or later, leave the file flags in `"$@"` and pass only your own text as `--append-system-prompt`. Claude Code [uses both](/docs/en/cli-reference#system-prompt-flags), the control plane's prompt first and then your own text:

```bash theme={null}
exec "$CLAUDE_RUNNER_CLAUDE_BIN" "$@" --append-system-prompt "$(cat /opt/team-instructions.md)"
```

On Linux, if your own text reaches 128 KB, move it to the runner image's `CLAUDE.md`, because it's still one argument.

On v2.1.281 or v2.1.282, that command exits with `Cannot use both --append-system-prompt and --append-system-prompt-file`. On earlier versions, your text replaces the control plane's prompt with no error. On any version before v2.1.283, update first, or move your own text to `CLAUDE.md`.
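
To catch an oversized instructions file before the session fails, you can compare its size against the Linux per-argument limit of 32 pages. This is a minimal sketch; `fits_in_one_arg` is a hypothetical helper, and it assumes 4 KB pages if `getconf` is unavailable.

```bash theme={null}
# Hypothetical helper: succeed if the file fits in a single Linux argument.
fits_in_one_arg() {
  page=$(getconf PAGESIZE 2>/dev/null) || page=4096  # assumed fallback
  limit=$((32 * page))          # 131072 bytes with 4 KB pages
  size=$(wc -c < "$1") || return 1
  [ $((size)) -lt "$limit" ]    # strict: the terminating NUL also counts
}
```

For example, `fits_in_one_arg /opt/team-instructions.md || { echo "instructions too large" >&2; exit 1; }` gives the user a clearer reason than `Argument list too long`.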

### Provision credentials scoped to the session creator

Use the `decode-token` subcommand to read claims from the session JWT. It reads the token from an argument, from `CLAUDE_CODE_SESSION_ACCESS_TOKEN`, or from stdin, in that order; see [Verify the token inside the session](/docs/en/self-hosted-environments-identity#verify-the-token-inside-the-session) for what it checks. Behind a self-hosted Agent Proxy, `decode-token` needs a runner that [registers directly](/docs/en/self-hosted-agent-proxy-deploy#register-a-runner-directly-with-anthropic).

The example below decodes the creator identity, exchanges it for short-lived AWS credentials, and execs into Claude Code:

```bash theme={null}
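#!/bin/bash
set -o pipefail   # a decode-token failure fails the pipeline, whatever jq returns
# Key on the stable Anthropic user ID and require a human creator.
CREATOR_SUB=$("$CLAUDE_RUNNER_CLAUDE_BIN" self-hosted-runner decode-token \
  | jq -re '.act.sub // "" | select(startswith("user:"))') \
  || { echo "decode-token: verification failed or no human creator" >&2; exit 1; }

# your-sts-helper is a placeholder for your own tool. This assumes it prints
# safely quoted "export NAME=value" lines, because eval runs whatever it prints.
creds=$(your-sts-helper assume-role --subject "$CREATOR_SUB") \
  || { echo "credential exchange failed" >&2; exit 1; }
eval "$creds"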

exec "$CLAUDE_RUNNER_CLAUDE_BIN" "$@"
```

Use `jq -re` rather than `jq -r` when the extracted claim gates an auth decision, so an absent claim exits non-zero instead of passing the literal string `null` downstream.

Sessions created by an organization service identity, such as bot and agent sessions, carry an `agent:` subject rather than `user:`, so this example refuses them; if your environment serves those sessions, decide explicitly whether the wrapper falls back to a default credential for them instead of exiting.

When your credential exchange needs the email instead, read `.act.email` and handle its absence: the token carries it only when the creating surface recorded it, and a [CLI-dispatched session](/docs/en/self-hosted-environments-testing#run-the-test-loop) can lack it. For the full claim reference and verification from services outside the runner, see [Verify session identity](/docs/en/self-hosted-environments-identity).
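
One way to make the `agent:` decision explicit is to map each subject prefix to an outcome and refuse everything else. This sketch assumes you have a low-privilege fallback identity; `credential_subject`, `AGENT_FALLBACK_SUBJECT`, and its value are hypothetical.

```bash theme={null}
# Hypothetical low-privilege identity for service-created sessions.
AGENT_FALLBACK_SUBJECT="${AGENT_FALLBACK_SUBJECT:-readonly-bot}"

# Hypothetical helper: map a verified act.sub value to the subject to exchange.
credential_subject() {
  case "$1" in
    user:?*)  printf '%s\n' "$1" ;;                       # human creator
    agent:?*) printf '%s\n' "$AGENT_FALLBACK_SUBJECT" ;;  # service identity
    *) echo "unrecognized session subject" >&2; return 1 ;;
  esac
}
```

Pass it the output of `decode-token` filtered through `jq -re '.act.sub'`. The default branch also rejects an empty string or a literal `null`.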

## Lifecycle hooks

Lifecycle hooks replace stages of the runner's per-session pipeline with your own scripts. Point the runner at a directory of hooks with `--hooks-dir <path>`, or `SELF_HOSTED_RUNNER_HOOKS_DIR`. The runner looks for executable files with well-known names; any hook that isn't present falls through to the built-in behavior, so you only write the ones you need. Hooks run with the runner's own privileges, and session children share that UID, so mount the hooks directory read-only, or bake it into the image, so session code can't modify it; see the [hardening section](/docs/en/self-hosted-environments-deploy#harden-your-deployment).

These hooks are distinct from [Claude Code hooks](/docs/en/hooks), which run inside the session; lifecycle hooks run on the runner, around the session.
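
An image build step that bakes in the hooks might look like this minimal sketch. It assumes each file is named after its hook heading on this page, and `install_hooks` is a hypothetical helper.

```bash theme={null}
# Hypothetical helper: copy the hooks you wrote into the hooks directory.
install_hooks() {
  src=$1 dest=$2
  mkdir -p "$dest" || return 1
  for name in checkout post-session; do    # assumed file names
    [ -f "$src/$name" ] || continue        # absent hooks use the built-in behavior
    cp "$src/$name" "$dest/$name" || return 1
    chmod 555 "$dest/$name" || return 1    # executable, not writable
  done
  chmod 555 "$dest"
}
```

Run it as root during the build, then pass the destination to `--hooks-dir`. The mode bits protect the hooks only if the runner's UID doesn't own them, because an owner can change the mode back.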

### checkout

Runs for each repository each time the runner starts a session, including when the session resumes or is requeued, in place of the runner's built-in clone and fetch. Use the hook to clone from a read-through mirror that you reach over HTTPS or SSH, seed a working tree from an archive, or apply per-session git auth.

The runner sets these variables, and may set other `CLAUDE_RUNNER_` variables that the table doesn't list:

| Variable | Description |
| :- | :- |
| `CLAUDE_RUNNER_REPO_URL` | Repository URL to clone, after any `--git-host-rewrite` and `--git-ssh-rewrite` have been applied |
| `CLAUDE_RUNNER_REPO_REF` | Revision to check out, as the session requested it: a branch, tag, commit SHA, or full reference name such as `refs/heads/<branch>` or `refs/pull/<number>/head`. Empty means the repository's default branch. |
| `CLAUDE_RUNNER_CHECKOUT_PATH` | Absolute path where the working tree must be left. See [Checkout folder names](#checkout-folder-names). |
| `CLAUDE_RUNNER_SESSION_ID` | Session ID in the tagged `session_...` form, for logging and correlation |
| `CLAUDE_RUNNER_SESSION_UUID` | The same session ID in canonical UUID form |
| `CLAUDE_RUNNER_API_BASE_URL` | Anthropic API base URL for session-scoped calls |
| `CLAUDE_RUNNER_CLIENT_PLATFORM` | The client surface that created the session, such as `web_claude_ai`, `desktop_app`, or `ios`. Unset when the session has no recorded or recognized surface, so reference it as `"${CLAUDE_RUNNER_CLIENT_PLATFORM:-}"` under `set -u`. Requires Claude Code v2.1.229 or later. |
| `CLAUDE_CODE_SESSION_ACCESS_TOKEN` | The session access token, for session-scoped API calls. Behind a self-hosted Agent Proxy, [register the runner directly](/docs/en/self-hosted-agent-proxy-deploy#register-a-runner-directly-with-anthropic) to verify it, or to send it anywhere except a git fetch from Anthropic-managed git. |
| `GIT_CONFIG_COUNT`, `GIT_CONFIG_KEY_n`, `GIT_CONFIG_VALUE_n` | Git settings the runner fixes for the git your hook runs. [Git configuration inside lifecycle hooks](#git-configuration-inside-lifecycle-hooks) describes them. Requires Claude Code v2.1.280 or later. |

The script must leave a working tree at `CLAUDE_RUNNER_CHECKOUT_PATH` checked out at the requested revision. A detached HEAD works, because the runner creates the session's working branch on top.

After your hook returns, the runner verifies that `CLAUDE_RUNNER_CHECKOUT_PATH` contains a `.git`. If your hook materializes a non-git source such as Perforce or an unpacked tarball, set `CLAUDE_RUNNER_SKIP_GIT_VERIFY=1` in the runner's environment to skip that check. Git-based flows such as working-branch creation and pushing results require a git checkout, so export outcomes from non-git trees with a [`post-session` hook](#post-session).
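
A `checkout` hook that fetches through a read-through mirror could be sketched as follows. The mirror host, its `<mirror>/<host>/<path>` URL layout, and both function names are assumptions. The sketch also assumes the mirror allows fetching a full commit SHA.

```bash theme={null}
MIRROR="${MIRROR:-https://git-mirror.example.com}"   # hypothetical mirror

# Hypothetical helper: map HTTPS URLs to the mirror, leave others unchanged.
mirror_url() {
  case "$1" in
    https://*) printf '%s/%s\n' "$MIRROR" "${1#https://}" ;;
    *) printf '%s\n' "$1" ;;
  esac
}

# Hypothetical helper: leave a detached checkout of $2 from $1 at path $3.
checkout_repo() {
  url=$1 ref=$2 path=$3
  git init -q "$path" || return 1
  # Keep origin on the real URL; only this fetch uses the mirror.
  git -C "$path" remote add origin "$url" 2>/dev/null ||
    git -C "$path" remote set-url origin "$url" || return 1
  # An empty ref means the default branch, which the remote HEAD points at.
  git -C "$path" fetch -q -- "$(mirror_url "$url")" "${ref:-HEAD}" || return 1
  git -C "$path" checkout -q --detach FETCH_HEAD
}
```

In the hook, call `checkout_repo "$CLAUDE_RUNNER_REPO_URL" "$CLAUDE_RUNNER_REPO_REF" "$CLAUDE_RUNNER_CHECKOUT_PATH"`. Fetching the ref and detaching at `FETCH_HEAD` handles branches, tags, and full reference names the same way.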

#### Checkout folder names

`CLAUDE_RUNNER_CHECKOUT_PATH` ends in a folder named `<repo-owner>-<repo>`, such as `acme-api`. Two repositories in a session can't share a folder, even when their names differ only in case. For example, if a session lists `acme/api` and then `Acme/API`, the first gets `acme-api` and the second gets `Acme-API-2`.

#### Get git credentials in the hook

To authenticate git in the `checkout` hook, get a per-session clone credential from the session's identity or fall back to the host's git authentication:

* **Per-session clone credential**: verify `CLAUDE_CODE_SESSION_ACCESS_TOKEN` with a standard JWT library against the JWKS endpoint under `CLAUDE_RUNNER_API_BASE_URL`, as described in [Verify the token from your service](/docs/en/self-hosted-environments-identity#verify-the-token-from-your-service). Then have your credential service issue a short-lived clone credential for the identity in the token's `act` claim. Key that credential on `act.sub`, and don't require `act.email`. Behind a self-hosted Agent Proxy, verifying the token needs a runner that [registers directly](/docs/en/self-hosted-agent-proxy-deploy#register-a-runner-directly-with-anthropic).
* **Host git authentication**: use whatever git authentication the host already has, such as an SSH agent, credential helper, or `.netrc`.

The [`decode-token` example](/docs/en/self-hosted-environments-identity#verify-the-token-inside-the-session) doesn't work in this hook, because `CLAUDE_RUNNER_CLAUDE_BIN` isn't set.
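
Once your service has issued a clone credential, you can hand it to git through an inline credential helper so it doesn't end up in the remote URL or in `.git/config`. This is a minimal sketch; the host, the `x-token` username, `CLONE_TOKEN`, and `git_with_token` are hypothetical, and your git host may expect a different username.

```bash theme={null}
GIT_HOST_URL="${GIT_HOST_URL:-https://git.example.com}"   # hypothetical host

# Hypothetical helper: run git with the exported CLONE_TOKEN as the password.
git_with_token() {
  # Single quotes keep the token out of argv; git's shell expands it later.
  helper='!f() { test "$1" = get || exit 0; echo username=x-token; echo "password=$CLONE_TOKEN"; }; f'
  # The empty value clears earlier helpers; the second entry matches one host.
  git -c credential.helper= \
      -c "credential.$GIT_HOST_URL.helper=$helper" "$@"
}
```

Export `CLONE_TOKEN` from your credential service's response, then run fetches as `git_with_token -C "$CLAUDE_RUNNER_CHECKOUT_PATH" fetch origin`.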

#### Refuse a session

To refuse a session without other runners trying it, exit `108` from the `checkout` hook. Requires Claude Code v2.1.330 or later.

This example refuses the session when your access check fails:

```bash theme={null}
your-access-check || { echo "Request access first" >&2; exit 108; }
```

The session fails with `A script of this self-hosted environment refused the session`. Keep secrets out of the hook's stderr, because the user sees its tail. A repository [added mid-session](/docs/en/self-hosted-environments-deploy#additional-limitations) skips the hook until the session resumes.

#### When the hook fails

If the hook exits 0 without leaving a usable checkout behind, or exits with a non-zero status other than [`108`](#refuse-a-session), the runner fails the session or skips the repository:

* **A repository the session pushes results to**: the runner fails the session, and on a non-zero exit surfaces the tail of the script's stderr to the user. Write the reason to stderr as one short line, write it last, and then exit non-zero. Don't print secrets to stderr, and remove `set -x` before you deploy the hook.

  If git's `couldn't find remote ref` appears in roughly the last 4 KB of the hook's stderr, the runner reports a missing branch instead. If that branch exists, see [A session fails with `couldn't be found in the remote repository` or `couldn't find remote ref`](/docs/en/self-hosted-environments-deploy#no-longer-exists-on-the-remote).
* **A repository the session only reads from**, such as a repository added to a running session: the runner skips it and continues with the remaining repositories. The runner posts a `Skipped` step to the session and tries to remove whatever the hook left at the checkout path.

  When the `Skipped` step mentions the checkout hook, find the failure detail on the `[runner:warn] checkout hook failed` line in the runner's log. When the step says a source ref `no longer exists on remote`, see [A session fails with `couldn't be found in the remote repository` or `couldn't find remote ref`](/docs/en/self-hosted-environments-deploy#no-longer-exists-on-the-remote). If skipping leaves the session with no repository at all, the runner fails the session anyway.
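
To keep the user-facing reason short and last, you can send each step's output to a log file and print only your own message on failure. This is a minimal sketch; `HOOK_LOG`, `refuse`, `fail`, and `step` are hypothetical names.

```bash theme={null}
HOOK_LOG="${HOOK_LOG:-$(mktemp)}"   # hypothetical log file on the runner host

# Hypothetical helpers: print one line to stderr, then exit.
refuse() { printf '%s\n' "$1" >&2; exit 108; }  # no other runner tries the session
fail()   { printf '%s\n' "$1" >&2; exit 1; }    # runner fails or skips

# Hypothetical helper: run a command quietly and report a short reason.
step() {
  reason=$1; shift
  "$@" >>"$HOOK_LOG" 2>&1 || fail "$reason"
}
```

For example, `step "Mirror unreachable" git ls-remote "$CLAUDE_RUNNER_REPO_URL"`. Because `step` keeps git's messages off stderr, the runner can't detect `couldn't find remote ref` there, so run the fetch outside `step` if you want the missing-branch report.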

The runner can remove, move, or leave the checkout path after a session ends.

### post-session

Runs after the Claude Code child has exited and before the runner tears the workspace down. This hook is your only chance to save uncommitted work, because uncommitted tracked changes don't survive at any `--capacity` setting:

* **At `--capacity` above one**: the runner deletes per-session worktrees right after the hook returns
* **At `--capacity 1`**: the reused [canonical clone](/docs/en/self-hosted-environments-deploy#reuse-a-pre-warmed-checkout) is hard-reset or cloned again when the next session starts

Typical uses are pushing a snapshot branch of uncommitted changes, archiving logs, or emitting a session-ended event to your own systems.

The hook fires when a session that spawned a child process ends; the `CLAUDE_RUNNER_EXIT_REASON` values below enumerate the cases. It can't fire when the runner terminates abruptly, such as a VM preemption or a power loss. If you need guarantees against abrupt termination, snapshot periodically from inside the session with a Claude Code `PostToolUse` hook instead.
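
A periodic snapshot shouldn't disturb the index or branch that Claude is working on. One option is to build the commit from a temporary index, as in this minimal sketch. It assumes the session has a git identity, can push to `origin`, and sees `CLAUDE_CODE_REMOTE_SESSION_ID`; the function names and the `snapshot/` branch prefix are hypothetical.

```bash theme={null}
# Hypothetical helper: print the ID of a commit holding the current working tree.
# The parentheses run the body in a subshell, so the export doesn't leak.
snapshot_commit() (
  tmp=$(mktemp -d) || exit 1
  trap 'rm -rf "$tmp"' EXIT
  export GIT_INDEX_FILE="$tmp/index"   # leaves the real index untouched
  git read-tree HEAD && git add -A && tree=$(git write-tree) &&
    git commit-tree -p HEAD -m "periodic snapshot" "$tree"
)

# Hypothetical helper: push the snapshot off the host so it survives a power loss.
push_snapshot() {
  commit=$(snapshot_commit) || return 1
  # Force, because each snapshot's parent is HEAD, not the previous snapshot.
  git push -q -f origin "$commit:refs/heads/snapshot/$CLAUDE_CODE_REMOTE_SESSION_ID"
}
```

Call `push_snapshot` from the script that your `PostToolUse` hook runs.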

The runner sets these variables for the `post-session` hook:

| Variable | Description |
| :- | :- |
| `CLAUDE_RUNNER_SESSION_ID` | Session ID in the tagged `session_...` form |
| `CLAUDE_RUNNER_SESSION_UUID` | The same session ID in canonical UUID form |
| `CLAUDE_RUNNER_EXIT_REASON` | How the session ended; see the values below the table |
| `CLAUDE_RUNNER_WORKSPACE_PATHS` | Colon-separated absolute paths of the session's working trees. Empty for zero-repo sessions. |
| `CLAUDE_RUNNER_DEBUG_LOG_PATH` | Path to the session's debug log, still on disk while the hook runs |
| `CLAUDE_RUNNER_API_BASE_URL` | Anthropic API base URL for session-scoped calls |
| `CLAUDE_RUNNER_CLIENT_PLATFORM` | The client surface that created the session, such as `web_claude_ai`, `desktop_app`, or `ios`. Unset when the session has no recorded or recognized surface, so reference it as `"${CLAUDE_RUNNER_CLIENT_PLATFORM:-}"` under `set -u`. Requires Claude Code v2.1.229 or later. |
| `CLAUDE_CODE_SESSION_ACCESS_TOKEN` | The session access token, for session-scoped API calls. Behind a self-hosted Agent Proxy, [register the runner directly](/docs/en/self-hosted-agent-proxy-deploy#register-a-runner-directly-with-anthropic) to verify or exchange it, or to send it to the Anthropic API directly. |
| `GIT_CONFIG_COUNT`, `GIT_CONFIG_KEY_n`, `GIT_CONFIG_VALUE_n` | Git settings the runner fixes for the git your hook runs. [Git configuration inside lifecycle hooks](#git-configuration-inside-lifecycle-hooks) describes them. Requires Claude Code v2.1.280 or later. |

`CLAUDE_RUNNER_EXIT_REASON` takes one of four values:

* `completed`: the session ended cleanly. The Claude Code process exited normally, or exited by itself after the session was archived or deleted.
* `failed`: the Claude Code process crashed, or setup failed after it started.
* `interrupted`: the session was stopped or taken off this runner, for example:
  * The runner released the session to free the slot.
  * The session timed out at startup.
  * The server moved the session off this runner.
  * The runner's poll noticed an archive or delete before the process exited.
  * The runner was draining.
  * The session outlasted its [`--kill-session-after-min`](/docs/en/self-hosted-environments-reference#runner-cli-flags) limit.
* `abandoned`: reserved for a session another runner claimed. The hook doesn't currently fire in that case.

Some sessions that the hook reports as `interrupted` count as `completed` in the [session lifecycle counters](/docs/en/self-hosted-environments-reference#session-lifecycle-counter-semantics). The counters count a release, a startup timeout, a server move, and an archive or delete that the runner's poll noticed first as `completed`.
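
A hook can branch on the exit reason, for example to archive the debug log only when a session didn't end cleanly. This is a minimal sketch; `ARCHIVE_DIR`, its default path, and `archive_debug_log` are hypothetical.

```bash theme={null}
ARCHIVE_DIR="${ARCHIVE_DIR:-/var/log/claude/archive}"   # hypothetical location

# Hypothetical helper: keep the debug log for anything other than a clean end.
archive_debug_log() {
  case "$CLAUDE_RUNNER_EXIT_REASON" in
    completed) return 0 ;;   # nothing to keep
    *)                       # failed, interrupted, and any other value
      mkdir -p "$ARCHIVE_DIR" &&
        cp "$CLAUDE_RUNNER_DEBUG_LOG_PATH" \
          "$ARCHIVE_DIR/$CLAUDE_RUNNER_SESSION_UUID-$CLAUDE_RUNNER_EXIT_REASON.log"
      ;;
  esac
}
```

Matching `completed` and treating everything else as the default means the log is also kept if `abandoned` starts firing later.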

The hook's exit status never affects the session outcome; a failure is logged and ignored. The runner waits up to `--post-session-hook-timeout-sec`, 60 seconds by default, on every session end including runner shutdown. This example saves uncommitted work to a rescue branch:

```bash theme={null}
#!/usr/bin/env bash
set -u
export GIT_ALLOW_PROTOCOL=${GIT_ALLOW_PROTOCOL:-https:http:ssh}
IFS=':'
rc=0  # becomes 1 when a step fails; a non-zero exit makes the runner log it
# -c overrides beat repo-local settings, blocking session-written fsmonitor,
# hook-path, and gpg-program config from executing code with the hook's
# privileges. -c commit.gpgsign=false also leaves these rescue commits
# unsigned under --configure-git.
# Repo-local credential.helper and pushurl still apply, and on a runner
# before v2.1.280 so does core.sshCommand; see the note below the script
# before you give this push a credential.
g() { git -c core.fsmonitor=false -c core.hooksPath=/dev/null \
        -c commit.gpgsign=false "$@"; }
for ws in $CLAUDE_RUNNER_WORKSPACE_PATHS; do
  cd "$ws" || { rc=1; continue; }
  g add -A || rc=1
  g diff-index --cached --quiet HEAD && continue  # nothing to save
  g commit -q -m "runner snapshot: $CLAUDE_RUNNER_SESSION_ID ($CLAUDE_RUNNER_EXIT_REASON)" || { rc=1; continue; }
  g push -q origin "HEAD:refs/heads/rescue/$CLAUDE_RUNNER_SESSION_ID" || rc=1
done
exit "$rc"
```

The `GIT_ALLOW_PROTOCOL` line in the script limits git to HTTPS, HTTP, and SSH remotes. If the runner's environment already sets a non-empty `GIT_ALLOW_PROTOCOL` list of its own, the script keeps that list.

The hook pushes with whatever git credentials are available in its own environment on the runner host. Under the [no-credentials-in-the-image posture](/docs/en/self-hosted-environments-deploy#configure-git), including when the built-in clone goes through the Anthropic git proxy, the hook has none. In that case, mint a short-lived push credential inside the hook before pushing: send the session token from `CLAUDE_CODE_SESSION_ACCESS_TOKEN` to your own token service, which verifies it as [Verify session identity](/docs/en/self-hosted-environments-identity) describes and returns the credential.

> [!NOTE]
>
> Behind a self-hosted Agent Proxy, exchanging the session token needs a runner that [registers directly](/docs/en/self-hosted-agent-proxy-deploy#register-a-runner-directly-with-anthropic).

Treat any credential your hook gives git as one a session can obtain, and mint it so that it can do no more than this push. Git in your hook reads configuration files that a session can write, and a credential helper or filter driver named in one of them runs with your hook's privileges. Settings in those files can also change where a push goes, whatever remote you name. For the git settings the runner fixes in your hook and the ones it leaves to those files, see [Git configuration inside lifecycle hooks](#git-configuration-inside-lifecycle-hooks).
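
A minimal sketch of that exchange, assuming an HTTPS remote. The token service URL, its plain-text response, the `git.example.com` host, and the `x-token` username are hypothetical stand-ins for your own setup. The sketch clears inherited credential helpers and answers only for the expected host:

```bash theme={null}
# Hypothetical values: replace with your token service and git host.
TOKEN_SERVICE_URL=https://tokens.example.com/push-token
GIT_HOST=git.example.com

# Exchange the session token for a push credential. Assumes the service
# verifies the token and returns the credential as plain text.
# -H @- (curl 7.55+) reads the header from stdin, keeping it out of argv.
mint_push_token() {
  printf 'Authorization: Bearer %s\n' "$CLAUDE_CODE_SESSION_ACCESS_TOKEN" |
    curl --fail --silent --show-error -X POST -H @- "$TOKEN_SERVICE_URL"
}

# Inline credential helper: replies only to "get" requests for GIT_HOST.
helper='f() { [ "$1" = get ] && grep -qFx "host=$GIT_HOST" && printf "username=x-token\npassword=%s\n" "$PUSH_TOKEN"; }; f'

push_rescue_branch() {
  token=$(mint_push_token) || return 1
  # The empty credential.helper value resets helpers read from config files.
  GIT_HOST=$GIT_HOST PUSH_TOKEN=$token GIT_ALLOW_PROTOCOL=https \
    git -c core.hooksPath=/dev/null \
        -c credential.helper= -c "credential.helper=!$helper" \
        push -q origin "HEAD:refs/heads/rescue/$CLAUDE_RUNNER_SESSION_ID"
}
```

The host check narrows where the credential is offered, but other session-writable settings still apply, so it doesn't replace scoping the credential to this one push.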

#### Hook timing when the runner releases a session

A released session can resume on another runner. On runners at v2.1.236 or later, what the session was doing at release determines whether it can resume before this hook finishes:

* **Idle after a turn, or timed out at startup**: the runner stops the child and runs this hook to completion. Only then does it release the session. A user message sent while the hook runs can't resume the session on another runner before the hook finishes.
* **Waiting for the user to answer a prompt, such as a permission prompt**: the runner releases the session first, then runs this hook. A user message sent while the hook runs can resume the session on another runner before the hook finishes.

This ordering applies whenever the runner releases a session: at the idle timeout, at the [`--retire-at`](/docs/en/self-hosted-environments-reference#runner-cli-flags) time, and, on runners at v2.1.260 or later, at a session's [`--kill-session-after-min`](/docs/en/self-hosted-environments-reference#runner-cli-flags) limit. A session whose turn has ended and that holds only background tasks counts as idle here. Before v2.1.236, the runner released the session first and then ran this hook in both cases.

During a `SIGTERM` drain, the runner holds the session lease until the hook finishes; see [Shutdown timing](/docs/en/self-hosted-environments-deploy#shutdown-timing).

### Git configuration inside lifecycle hooks

The `checkout` and `post-session` hooks run with the session's access token in their environment, and the git they run reads configuration files that sessions can write, such as `~/.gitconfig` and a checkout's `.git/config`. Before either hook runs, the runner sets git settings in the hook's environment, including the ones below, as `GIT_CONFIG_COUNT`/`GIT_CONFIG_KEY_n`/`GIT_CONFIG_VALUE_n` pairs and git environment variables. Git ranks those above every configuration file, and they apply only to the git your hooks run, not to the session's own git. At startup, the runner prints a `[runner:git] lifecycle hooks:` line that shows the hooks path, allowed protocols, gpg programs, and signing mode in effect. Requires Claude Code v2.1.280 or later.

* **Git hooks**: unless you supply a value, `core.hooksPath` is `/dev/null`, so git skips the hooks in a repository's `.git/hooks` and any hooks directory that `~/.gitconfig` names. To supply one, export `core.hooksPath` as a `GIT_CONFIG_KEY_n`/`GIT_CONFIG_VALUE_n` pair in the runner's environment. The runner also reads `core.hooksPath` from the system git configuration, and uses it only when the runner's user can't write that file, the directory it names, or the hook files in it. When the runner ignores a value, a `[runner:warn]` line at startup names the value and the reason.
* **File system monitor**: `core.fsmonitor` is empty, so git in your hook doesn't run a monitor program that a configuration file names.
* **Remote protocols**: `GIT_ALLOW_PROTOCOL` is `https:http:ssh`. A clone, fetch, or push that uses a local path, a `file://` URL, or a `git://` URL fails with `fatal: transport 'file' not allowed` or `fatal: transport 'git' not allowed`.
* **SSH command and credential prompt**: git in your hook ignores `core.sshCommand` and `core.askPass` from configuration files. To use your own SSH command, set `GIT_SSH_COMMAND` in the runner's environment. To use a credential prompt program, set `GIT_ASKPASS` there. Sessions inherit the runner's environment, so both variables also reach the session's own git. Don't put a credential in either.
* **gpg programs**: `gpg.program`, `gpg.openpgp.program`, `gpg.x509.program`, and `gpg.ssh.program` are paths the runner sets, never values from a configuration file.
* **Commit signing**: with [`--configure-git`](/docs/en/self-hosted-environments-deploy#let-the-runner-configure-git), commits you make from a hook are signed as the session. Without the flag, `commit.gpgsign` and `tag.gpgsign` are `false`.

To change one of these settings, use the runner's environment or a `git -c` option inside the hook:

* **Configuration pairs**: a `GIT_CONFIG_KEY_n`/`GIT_CONFIG_VALUE_n` pair you export in the runner's environment replaces the runner's value for the same key. Number your pairs from `0` and set `GIT_CONFIG_COUNT` to how many there are. When the last pair the count announces is missing, the runner ignores all of your pairs and logs a `[runner:warn]` line at startup.
* **Git environment variables**: the runner leaves `GIT_ALLOW_PROTOCOL`, `GIT_SSH_COMMAND`, and `GIT_ASKPASS` as you set them in its environment.
* **`git -c` options**: a `git -c` option inside the hook overrides a `GIT_CONFIG_KEY_n` pair, the runner's or yours. It doesn't change `GIT_ALLOW_PROTOCOL`, `GIT_SSH_COMMAND`, or `GIT_ASKPASS`, which git reads ahead of any configuration.
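
One way to keep `GIT_CONFIG_COUNT` in step with your pairs is a small helper in the script that starts the runner. In this sketch, the `add_git_config` helper and the `/etc/claude/git-hooks` path are hypothetical:

```bash theme={null}
export GIT_CONFIG_COUNT=0

# Hypothetical helper: export one key/value pair and bump the count,
# so the count never announces a pair that doesn't exist.
add_git_config() {
  export "GIT_CONFIG_KEY_${GIT_CONFIG_COUNT}=$1"
  export "GIT_CONFIG_VALUE_${GIT_CONFIG_COUNT}=$2"
  GIT_CONFIG_COUNT=$((GIT_CONFIG_COUNT + 1))
}

add_git_config core.hooksPath /etc/claude/git-hooks  # pair 0, hypothetical path
add_git_config commit.gpgsign false                  # pair 1
```

Start the runner from the same shell, then check the `[runner:git] lifecycle hooks:` line for the values in effect.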

Git in your hook still reads every setting the runner doesn't set, such as credential helpers, `url.*.insteadOf` rewrites, and filter drivers, from every configuration file, including the ones sessions can write. A credential helper or filter driver named in one of those files runs as a program with your hook's privileges, and configuration in those files can still change where a push from your hook goes, including a push to a URL you pass on the command line.

Before v2.1.280, the runner set none of these settings, and under `--configure-git` a commit made from a hook failed unless the hook passed `-c commit.gpgsign=false`.

### command

Runs after checkout each time a session starts or resumes, in place of the built-in child spawn. The hook receives the same environment as a [wrapper script](#wrapper-scripts) and should `exec` into `"$CLAUDE_RUNNER_CLAUDE_BIN"` the same way. Use the `command` hook to keep all customization in one hooks directory; use `--exec-path` when the wrapper lives elsewhere. If `--exec-path` is also set, the flag takes precedence and the `command` hook is ignored.

Always `exec` the runner's own binary rather than a PATH-resolved `claude`; otherwise you defeat [version pinning](/docs/en/self-hosted-environments-deploy#pin-the-version).
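
A minimal sketch of a `command` hook, written to a scratch directory so you can try it locally. It assumes the runner passes the child's arguments to the hook, so the hook forwards them with `"$@"`. The `EXAMPLE_BUILD_CACHE` variable is hypothetical:

```bash theme={null}
hooks_dir=$(mktemp -d)  # scratch directory; copy the file to your hooks directory

cat > "$hooks_dir/command" <<'EOF'
#!/usr/bin/env bash
set -eu
# Hypothetical per-session setup.
export EXAMPLE_BUILD_CACHE=/var/cache/example
# Replace this shell with the runner's pinned binary so signals and the exit
# code propagate. Assumes the arguments should be forwarded unchanged.
exec "$CLAUDE_RUNNER_CLAUDE_BIN" "$@"
EOF
chmod +x "$hooks_dir/command"

# Dry run with echo standing in for the real binary.
CLAUDE_RUNNER_CLAUDE_BIN=echo bash "$hooks_dir/command" hello  # prints: hello
```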

## On-demand runners

Instead of running a fixed fleet, you can boot one runner per session. The orchestrator is a separate, stateless subcommand that polls Anthropic for spawn requests, one per session that's queued with no runner available, and runs your `spawn-runner` hook for each. Your hook submits a workload to your platform: a Kubernetes Job, an EC2 instance, a Nomad dispatch.

On-demand runners improve credential hygiene. On a fixed fleet, every runner host has the environment secret and runs user sessions. When your hook starts each runner on a different host from the orchestrator, the environment secret stays only on the orchestrator host, away from user sessions. Each spawned runner receives a single-use work order that registers exactly one runner and then expires.

To start the orchestrator, pass the environment secret and a hooks directory containing an executable `spawn-runner` script:

```bash theme={null}
claude self-hosted-runner orchestrator \
  --environment-secret-file /etc/claude/environment-secret \
  --hooks-dir /etc/claude/hooks
```

The orchestrator keeps no state between polls, so you can run two or more replicas against the same environment for availability. Each spawn request is claimed server-side by exactly one replica. All replicas must use the same `--expected-spawn-seconds` value; see the [hook contract](#the-spawn-runner-hook).

> [!NOTE]
>
> With a [self-hosted Agent Proxy](/docs/en/self-hosted-agent-proxy), start the orchestrator with `--agent-proxy-url https://<proxy-host>:8443`. The `spawn-runner` hook receives the proxy's address as `SELF_HOSTED_RUNNER_AGENT_PROXY_URL` and must set it on each runner it starts. On a new setup, put the [runner egress rule](/docs/en/self-hosted-agent-proxy-setup#apply-the-runner-egress-rule) in place before the first runner starts. See [Point runners at the Agent Proxy](/docs/en/self-hosted-agent-proxy-setup#point-runners-at-the-agent-proxy).

### The spawn-runner hook

The orchestrator runs `${hooks-dir}/spawn-runner` once per spawn request. The hook must submit work asynchronously, without waiting for the runner to boot, and return within `--hook-timeout`, 60 seconds by default. The hook receives:

| Variable | Description |
| :- | :- |
| `CLAUDE_RUNNER_WORK_ORDER_FILE` | Path to a temp file containing the signed work-order JWT the new runner registers with. Deleted after the hook exits. Don't log the file's contents. |
| `CLAUDE_RUNNER_ORDER_ID` | Opaque idempotency key, unique per spawn request and safe for Kubernetes resource names. Use only the order ID as your provisioner's dedup key. |
| `CLAUDE_RUNNER_SESSION_ID` | The session this request is for, as the `session_...` ID in the session's URL. It repeats on every re-request for the session, so use it for logging and routing, not as a dedup key. Empty for pre-warming requests, which boot a standby runner ahead of any specific session when [`--min-idle`](/docs/en/self-hosted-environments-reference#orchestrator-cli-flags) is set. |
| `CLAUDE_RUNNER_SESSION_UUID` | The same session ID in canonical UUID form. Empty for pre-warming requests. |
| `CLAUDE_RUNNER_ATTEMPT` | A per-session counter to use for logging. It isn't a retry count or a request count. `0` for pre-warming requests, though a request for a session can carry `0` too. |
| `CLAUDE_RUNNER_ORDER_SERVER_TIME` | Server time from the poll response's HTTP `Date` header. When the hook verifies the work-order JWT's `exp`, compare against this value instead of the local clock to tolerate skew. Empty when the gateway omitted the header. |
| `CLAUDE_RUNNER_POOL_ID` | The ID of the environment the new runner should join, in `ccpool_...` form. |
| `CLAUDE_RUNNER_ACCOUNT_ID` | Tagged ID of the account that enqueued the session. Use it for per-account routing, quota, or chargeback, not as a dedup key. Empty when unavailable. |
| `CLAUDE_RUNNER_ACCOUNT_EMAIL` | Email of the account that enqueued the session. Empty when unavailable. Treat the email as personally identifiable information and don't log it. |
| `CLAUDE_RUNNER_PRIMARY_REPO_URL` | URL of the session's first git source, for routing to a runner with that repository pre-warmed. Empty when the session has no git sources. |
| `CLAUDE_RUNNER_PRIMARY_REPO_REVISION` | Revision of the session's first git source: branch, SHA, tag, or full reference name. Empty when unspecified. |
| `CLAUDE_RUNNER_REPO_SOURCES` | JSON array of `{url, revision}` for all the session's git sources, for hooks that route on a secondary repository. Empty when there are no sources. |
| `CLAUDE_RUNNER_CORRELATION_ID` | The correlation ID supplied at session create, echoed back so the hook can map this work order to the request that created the session. Empty when the session has none. |
| `CLAUDE_RUNNER_META_<LABEL>` | The session's value for a label you named with [`--hook-label`](/docs/en/self-hosted-environments-reference#orchestrator-cli-flags). Can be unset. Read label `size` as `"${CLAUDE_RUNNER_META_SIZE:-}"`. |
| `CLAUDE_RUNNER_CLIENT_PLATFORM` | The client surface that created the session, such as `web_claude_ai`, `desktop_app`, `ios`, or `scheduled_trigger`, for adoption analytics. Unset when the session has no recorded or recognized surface, and for pre-warming requests; check it with `[ -n "${CLAUDE_RUNNER_CLIENT_PLATFORM:-}" ]`, which stays safe under `set -u`. |
| `CLAUDE_RUNNER_SPAWN_REASON` | [Why Anthropic sent this spawn request](#find-out-why-a-spawn-request-was-sent), such as `runner_lost` or `resumed`. Unset when the request carries no well-formed reason, so read it as `"${CLAUDE_RUNNER_SPAWN_REASON:-}"`. Requires Claude Code v2.1.318 or later on the orchestrator. |
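
As a sketch of routing on these variables, this function picks where to place the workload. It assumes the orchestrator exposes a `size` label through `--hook-label`; the function name, the `large` value, and the node group names are hypothetical:

```bash theme={null}
# Hypothetical helper: print the node group for this spawn request.
pick_node_group() {
  # An empty session ID marks a pre-warming request. CLAUDE_RUNNER_ATTEMPT
  # can't tell you this, because a session's request can carry 0 too.
  if [ -z "${CLAUDE_RUNNER_SESSION_ID:-}" ]; then
    echo standby
    return 0
  fi
  # The label can be unset, so use :- to stay safe under set -u.
  case "${CLAUDE_RUNNER_META_SIZE:-}" in
    large) echo large-nodes ;;    # hypothetical label value and group
    *)     echo default-nodes ;;  # unset or unrecognized value
  esac
}
```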

The spawned runner registers with the work order in place of the environment secret:

* **Start it with the work order**: point [`--environment-secret-file`](/docs/en/self-hosted-environments-reference#runner-cli-flags) at a file containing the work-order JWT, or set `SELF_HOSTED_RUNNER_ENVIRONMENT_SECRET` to the JWT value.
* **Copy the JWT before the hook exits**: the orchestrator deletes the work-order file after the hook exits, so copy the JWT into the workload you submit, such as a Kubernetes Secret on the spawned Job, rather than passing the file path through.
* **Use `--capacity 1` on spawned runners**: a session-bound work order registers exactly one runner bound to that session, so a higher capacity adds slots that never receive work, and the runner logs a warning at startup.
* **Pre-warming work orders register unbound**: the standby runner isn't bound to a session and claims queued work like a fixed-fleet runner.
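
On Kubernetes, copying the JWT might look like this sketch. The function name, the `claude-runners` namespace, and the `work-order` key are assumptions; the spawned Job would mount the Secret and point `--environment-secret-file` at that key's file:

```bash theme={null}
# Hypothetical helper: copy the work-order JWT into a Secret named after the
# order ID. Namespace and key name are assumptions.
create_work_order_secret() {
  if out=$(kubectl create secret generic "runner-${CLAUDE_RUNNER_ORDER_ID}" \
      --namespace claude-runners \
      --from-file=work-order="$CLAUDE_RUNNER_WORK_ORDER_FILE" 2>&1); then
    return 0
  fi
  case "$out" in
    *"already exists"*) return 0 ;;  # redelivery of the same order
    # Print a fixed message, not kubectl's output, for an object holding a secret.
    *) echo "could not create the work-order Secret" >&2; return 1 ;;
  esac
}
```

`--from-file` passes the file path rather than the JWT, so the token stays off the command line.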

The contract has four rules, whichever platform your hook provisions on:

1. **Be idempotent on `CLAUDE_RUNNER_ORDER_ID`.** Redelivery of the same request must spawn at most one runner. Derive a deterministic resource name from the order ID and let your platform reject the duplicate. Don't key on `CLAUDE_RUNNER_SESSION_ID`: every re-request for a session carries the same session ID with a new order ID, so a workload named or deduplicated by the session ID isn't created again while the first one exists.
2. **Don't retry the workload.** One order ID means at most one created workload. If the runner never registers, Anthropic re-requests with a fresh order ID after `--expected-spawn-seconds`.
3. **Use the exit-code contract.** Exit with the status that matches the outcome:

   * **Exit 0**: submitted.
   * **Exit 1, or still running when `--hook-timeout` ends**: retryable failure. The session backs off and is re-offered. After 10 failed requests in a row, the session is blocked, the same as after exit 2 or higher.
   * **Exit 2 or higher**: non-retryable failure. The session is blocked from spawning again until a user sends it a new message or an [Owner](/docs/en/cloud-environments#organization-shared-environments) selects **Retry** on it in the environment's **Activity** tab.

   While a session backs off, it shows **Queued** in the **Activity** tab. Once blocked, it shows **Failed**. In either state, expand the session to read the spawn error, taken from the last 512 characters of the hook's stderr. Write an actionable error to stderr, and no secrets. In a shell hook, [keep transient failures retryable](#keep-transient-failures-retryable-in-a-shell-hook).

   A pre-warming request has no session to fail: the orchestrator logs a non-zero exit locally only, and the server re-requests the spawn after the `--expected-spawn-seconds` lease expires.
4. **Set `--expected-spawn-seconds` to at least your p99 time from spawn request to runner registration.** Measure from when the orchestrator receives the spawn request, and include any wait for capacity on your platform as well as boot time. This value is the server-side lease, and the work order expires with it, so a runner whose workload takes longer can't register. All orchestrator replicas must use the same value.
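
To size the value in rule 4, you could compute the p99 from your own measurements. This sketch uses the nearest-rank method and assumes one request-to-registration duration in seconds per input line; the `p99` helper is hypothetical:

```bash theme={null}
# Hypothetical helper: read one number per line, print the nearest-rank p99,
# which is the value at rank ceil(0.99 * N) in sorted order.
p99() {
  sort -n | awk '{ v[NR] = $1 }
    END { if (NR == 0) exit 1; print v[int((99 * NR + 99) / 100)] }'
}

seq 1 200 | p99  # prints: 198
```

Treat the result as a floor for `--expected-spawn-seconds`. With fewer than 100 samples, the nearest-rank p99 is simply the maximum.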

The hook's stdout and stderr appear in the orchestrator's log, so keep secrets out of them.

If sessions stay queued, check the orchestrator's `/healthz` body for queue counts, then open your environment's **Activity** tab on the [**Cloud environments** admin page](https://claude.ai/admin-settings/cloud-environments). Expand a failed session there for its spawn error, and select **Retry** to re-request it.

#### Fix re-opened sessions that stay Queued or show Failed

If re-opened sessions stay **Queued** or show **Failed**, or your hook times out on them, one cause is a hook that names or deduplicates workloads by the session ID. A session is re-opened when its user sends it a message after its runner has exited. For example, take a hook that builds each workload's name like this:

```bash theme={null}
name="runner-${CLAUDE_RUNNER_SESSION_ID}"
```

With that name, a re-opened session gets stuck in this sequence:

1. At the session's first spawn request, the hook creates a workload with that name, and a runner starts.
2. The runner exits, for example after [`--release-idle-session-min`](#make-on-demand-runners-exit-when-idle), and the user later re-opens the session.
3. The session's next spawn request carries the same session ID and a new order ID, so the hook builds the same name.
4. If nothing [removed](#make-on-demand-runners-exit-when-idle) the first workload when its runner exited, your platform still has it, so the hook creates no new workload and no runner starts.
5. Each later spawn request for the session ends the same way.

Open your own hook and read what it does when the workload already exists, for example when your platform rejects the duplicate name.

The following table lists hook responses and what the re-opened session shows in the **Activity** tab:

| When the workload exists, your hook | **Queued** changes to **Failed** | Spawn error |
| :- | :- | :- |
| Exits 0 without creating anything | After 10 such requests in a row | `runner did not register within ETA after max attempts` |
| Exits 1 | After 10 such requests in a row | Your hook's stderr tail, or `exit 1` if it wrote nothing to stderr |
| Exits 2 or higher | Right away | Your hook's stderr tail, or `exit` and the code, such as `exit 2`, if it wrote nothing to stderr |
| Waits until `--hook-timeout` ends | After 10 such requests in a row | Your hook's stderr tail, or `spawn-runner hook timed out after 60000ms` if it wrote nothing to stderr |

In the last row's spawn error, `60000` is your `--hook-timeout` in milliseconds. When a hook waits until `--hook-timeout` ends, the orchestrator's log also gets a `timed out after` line.

To fix the hook, build each name or key from `CLAUDE_RUNNER_ORDER_ID`, as [rule 1 of the hook contract](#the-spawn-runner-hook) requires. In the example, the name becomes:

```bash theme={null}
name="runner-${CLAUDE_RUNNER_ORDER_ID}"
```

If your hook waits, also make it exit once it has submitted the workload, because a waiting hook [delays its orchestrator's next hooks](/docs/en/self-hosted-environments-reference#orchestrator-cli-flags). After you change the hook, check each stuck session's status in the **Activity** tab:

* **Queued**: the session gets its next spawn request on its own.
* **Failed**: select **Retry** on it as an Owner, or have its user send it a new message.

#### Make on-demand runners exit when idle

By default, a runner your hook starts doesn't exit when its session's turn finishes, so the workload you submitted keeps running. To make runners exit, have your hook pass these [runner flags](/docs/en/self-hosted-environments-reference#runner-cli-flags):

| Flag, with an example value | Pass it to | What it does |
| :- | :- | :- |
| `--release-idle-session-min 30` | Every runner your hook starts | The runner releases its session after that many idle minutes and then exits 0. The session resumes when its user sends their next message, but [work it hadn't pushed is gone](/docs/en/self-hosted-environments-deploy#resumed-sessions-lose-unpushed-work). [Hold a session](/docs/en/self-hosted-environments-deploy#keep-an-idle-session-while-its-processes-run) for processes it left running. |
| `--kill-session-after-min 480` | Every runner your hook starts | Limits each session to that many minutes, as a backstop for [sessions that don't count as idle](/docs/en/self-hosted-environments-deploy#some-sessions-don’t-count-as-idle). Set it above your longest expected session. |
| `--exit-if-unused-min 60` | Standby runners, which your hook starts for pre-warming requests | A standby that never takes a session exits after that many minutes. If you set [`--min-idle`](/docs/en/self-hosted-environments-reference#orchestrator-cli-flags), you get a replacement unless the standby was surplus, so use a value well above your boot time. |

Remove the workload when the runner exits, for example by setting `ttlSecondsAfterFinished` on a Kubernetes Job or by having the VM's start script delete the VM afterwards.
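
On Kubernetes, the flags and the cleanup could come together in a Job manifest like this sketch. The function names, image, mount path, and 300-second TTL are hypothetical, and it assumes the hook separately creates a Secret named after the order ID that holds the JWT under a `work-order` key:

```bash theme={null}
# Hypothetical helper: flags for every runner, plus one for standby runners.
runner_flags() {
  flags="--capacity 1 --release-idle-session-min 30 --kill-session-after-min 480"
  if [ -z "${CLAUDE_RUNNER_SESSION_ID:-}" ]; then  # pre-warming request
    flags="$flags --exit-if-unused-min 60"
  fi
  printf '%s\n' "$flags"
}

# Hypothetical helper: print a Job manifest. Image and paths are assumptions.
render_job() {
  cat <<EOF
apiVersion: batch/v1
kind: Job
metadata:
  name: runner-${CLAUDE_RUNNER_ORDER_ID}
spec:
  backoffLimit: 0                # don't retry: the work order is single-use
  ttlSecondsAfterFinished: 300   # delete the Job after the runner exits
  template:
    spec:
      restartPolicy: Never
      containers:
        - name: runner
          image: registry.example.com/claude-runner:pinned
          command: ["sh", "-c", "exec claude self-hosted-runner --environment-secret-file /run/work-order/work-order $(runner_flags)"]
          volumeMounts:
            - name: work-order
              mountPath: /run/work-order
              readOnly: true
      volumes:
        - name: work-order
          secret:
            secretName: runner-${CLAUDE_RUNNER_ORDER_ID}
EOF
}
```

Run `render_job > job.yaml` in the hook and submit the file with `kubectl create -f job.yaml`. The TTL removes the Job and its Pod; the Secret needs its own cleanup, such as an owner reference to the Job.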

#### Send a background process's output to a file

If your `spawn-runner` hook leaves a process running in the background, send that process's output to a file that the hook's user can create. For example, append `>> "$HOME/claude-runner.log" 2>&1` to the command that starts the process, ahead of any `&`. This hook line shows where the redirect goes, with `your-background-command` standing in for the command your hook backgrounds:

```bash theme={null}
your-background-command >> "$HOME/claude-runner.log" 2>&1 &
```

Without the redirect, the process writes to the hook's stdout and stderr:

* About a second after the hook exits, the orchestrator logs `exited, but a process it started still has the hook's stdout or stderr open`. From that line on, it logs up to 64 KB more of that output under `[runner:hook:spawn-runner:after-exit jti=<order id>]` and then drops the rest.
* Once the orchestrator exits, the process's writes there fail.

If the background process is itself a runner, it runs sessions on the orchestrator host, which holds the [environment secret](/docs/en/self-hosted-environments-deploy#harden-your-deployment).

Before v2.1.305, a hook that had already exited still reached [`--hook-timeout`](/docs/en/self-hosted-environments-reference#orchestrator-cli-flags) if a process it started kept the hook's stdout or stderr open. The timeout showed up in two places:

* **Activity tab**, in a failed session's spawn error: `spawn-runner hook timed out after 60000ms`, or the last lines on the hook's stderr.
* **Orchestrator log**: `timed out after 60000ms, sending SIGTERM to process tree`.

#### Exit the hook without waiting for the runner

If every on-demand runner stops about 60 seconds after its hook starts, and your hook runs again for the same session, check whether the hook waits for the runner. Sixty seconds is the default [`--hook-timeout`](/docs/en/self-hosted-environments-reference#orchestrator-cli-flags); if you set your own value, runners stop that long after the hook starts.

A hook that starts `claude self-hosted-runner` on the orchestrator's host and waits for it, in the foreground or with `wait`, is still running when `--hook-timeout` ends. The orchestrator then stops the hook and the processes running under it, including that runner and the session's Claude process, so a turn that's still running is cut off.

* **To confirm that the timeout is what stops your runners**: look in the orchestrator's log for `timed out after 60000ms, sending SIGTERM to process tree` on every spawn request. The `60000` is your `--hook-timeout` in milliseconds.
* **To fix it**: have the hook submit the runner to your platform and exit 0. If you raise `--hook-timeout` instead, the runner only stops later.

#### Keep transient failures retryable in a shell hook

In a shell hook that uses `set -e`, a failure that a retry could have cleared can block the session. The hook stops at the failing command and exits with that command's own status, and the orchestrator applies the exit-code contract to that status. Many failures return a status of 2 or higher, such as `127` when a command isn't installed and `22` from `curl --fail` on an HTTP error, so they block the session at its first failure.

A session the hook has already blocked stays blocked until a user sends it a new message or an [Owner](/docs/en/cloud-environments#organization-shared-environments) selects **Retry** on it in the environment's **Activity** tab.

To turn such a failure into exit 1 instead, put these lines directly below the hook's `#!` line, above anything that can fail:

```bash theme={null}
set -e
PERMANENT=; permanent() { printf '%s\n' "$*" >&2; PERMANENT=1; exit 2; }
trap 'rc=$?; [ "$rc" -eq 0 ] || [ -n "${PERMANENT:-}" ] || exit 1' EXIT
```

These lines change how the rest of the hook behaves, so check it for each of these patterns after you add them:

* **Bare `exit 2` or higher**: with the trap set, it becomes exit 1. For an error that no retry can fix, call `permanent` with the reason instead, such as `permanent "namespace claude-runners does not exist"`. Call it in the main shell, not inside `$( )`, `( )`, or a pipe.
* **`exec`**: don't start the hook's last command with `exec`, because `exec` replaces the shell and the trap doesn't run.
* **Second `EXIT` trap**: a second `trap ... EXIT` replaces the first, so merge the two into a single trap. Put your cleanup commands directly after `rc=$?;` and end each with `|| true;`. Cleanup then runs on failure as well as on success, and a failing cleanup command doesn't set the hook's exit status. This merged trap shows the shape, with `your-cleanup-command` standing in for your own:

  ```bash theme={null}
  trap 'rc=$?; your-cleanup-command || true; [ "$rc" -eq 0 ] || [ -n "${PERMANENT:-}" ] || exit 1' EXIT
  ```
* **Commands that are allowed to fail**: if the hook didn't use `set -e` before, it now stops at the first command that returns non-zero, such as a lookup that finds nothing. If the hook acts on the result, make that command the condition of an `if`. If it ignores the result, follow the command with `|| true`.
* **The command that submits the workload**: don't follow it with `|| true`. With `|| true`, the hook exits 0 even when your platform refuses the submit, for example over quota, and the session waits for a runner that was never started.

  Name the workload after `CLAUDE_RUNNER_ORDER_ID`, as [the hook's first rule](#the-spawn-runner-hook) says. An already-exists answer is then a redelivery of the same request, so treat that answer alone as success. For anything else, print the answer to stderr and exit 1, or call `permanent` if no retry can fix it. This example does that for `kubectl create`, with a `job.yaml` that holds only the workload:

  ```bash theme={null}
  if ! out=$(kubectl create -f job.yaml 2>&1); then
    case "$out" in
      *AlreadyExists*) ;;
      *) printf '%s\n' "${out:-kubectl create failed}" >&2; exit 1 ;;
    esac
  fi
  ```

  The orchestrator's log then shows that message. If the hook creates other objects, name each after the order ID, give it its own command, and treat its already-exists answer as success in the same way. For an object that holds a secret, print a fixed message in place of the command's output.

To confirm the trap works, add a line directly below the `trap` line that calls a command that doesn't exist, such as `no-such-command`. Run the hook file from your shell and check that `echo $?` prints `1`, then remove the line.
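
To see how the trap treats several of these patterns without editing your hook, this sketch runs the three lines against throwaway one-line hook bodies. The `status_of` helper is hypothetical and assumes Bash is installed:

```bash theme={null}
# Hypothetical helper: run the preamble plus one line, print the exit status.
status_of() {
  hook=$(mktemp)
  cat > "$hook" <<'EOF'
set -e
PERMANENT=; permanent() { printf '%s\n' "$*" >&2; PERMANENT=1; exit 2; }
trap 'rc=$?; [ "$rc" -eq 0 ] || [ -n "${PERMANENT:-}" ] || exit 1' EXIT
EOF
  printf '%s\n' "$1" >> "$hook"
  status=0
  bash "$hook" 2>/dev/null || status=$?
  rm -f "$hook"
  echo "$status"
}

status_of 'true'                      # prints 0
status_of 'no-such-command'           # prints 1: 127 became retryable
status_of 'permanent "no fix"'        # prints 2: stays non-retryable
status_of '( permanent "no fix" )'    # prints 1: the subshell loses PERMANENT
status_of 'exec sh -c "exit 22"'      # prints 22: exec skips the trap
```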

#### Find out why a spawn request was sent

Your hook receives the reason for each spawn request in `CLAUDE_RUNNER_SPAWN_REASON`, so you can log why the hook ran, together with `CLAUDE_RUNNER_SESSION_UUID`. Requires Claude Code v2.1.318 or later on the orchestrator. Read it as `"${CLAUDE_RUNNER_SPAWN_REASON:-}"`, because it can be unset, and start the runner whatever the value is. If your hook branches on it, keep a default branch, because Anthropic can add values.
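
A minimal sketch of branching on the reason for logging only. The function name, the log format, and the choice of which values count as `warn` are assumptions:

```bash theme={null}
# Hypothetical helper: log why the hook ran. It only picks a log level;
# the hook starts the runner whatever the reason is.
log_spawn_reason() {
  reason=${CLAUDE_RUNNER_SPAWN_REASON:-}
  case "$reason" in
    no_runner_registered|hook_failed|runner_lost|runner_reported_failure)
      level=warn ;;   # assumed: values worth a closer look
    *)
      level=info ;;   # default branch: unset, routine, or newly added values
  esac
  printf 'level=%s session_uuid=%s spawn_reason=%s\n' \
    "$level" "${CLAUDE_RUNNER_SESSION_UUID:-none}" "${reason:-unset}"
}
```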

To find the reason for earlier requests, search the log of every orchestrator replica for `session=` and the session's `CLAUDE_RUNNER_SESSION_UUID`, not its `session_...` ID. The `ok session=` and `nack session=` lines show the value of `CLAUDE_RUNNER_SPAWN_REASON` after `reason=`, or `reason=-` if it was unset:

* **`[runner:orchestrator] ok session=`**: the hook exited 0
* **`[runner:orchestrator] nack session=`**: the orchestrator is reporting a failed spawn request to Anthropic
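
That search could be scripted as in this sketch. The `spawn_reasons` helper is hypothetical, and it assumes the UUID directly follows `session=` and that `reason=` is a space-separated field, so check it against your own log lines:

```bash theme={null}
# Hypothetical helper. Usage: spawn_reasons <session-uuid> <log-file>...
# Prints the outcome and the first reason= field of each matching line.
spawn_reasons() {
  uuid=$1
  shift
  grep -hE "\[runner:orchestrator\] (ok|nack) session=$uuid" "$@" |
    awk '{
      outcome = ($0 ~ / nack session=/) ? "nack" : "ok"
      for (i = 1; i <= NF; i++)
        if ($i ~ /^reason=/) { print outcome, $i; break }
    }'
}
```

Pass the log file of every replica. Results come out file by file, not in time order across replicas.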

Each value gives only the last cause that Anthropic recorded for the session, not its history:

| Value | What happened | What to check |
| :- | :- | :- |
| `session_created` | This is the first spawn request for a new session | Nothing. Don't rely on it to spot a session's first request, because the first request your hook sees can carry `runner_lost` after a fixed-fleet or standby runner held the session. |
| `no_runner_registered` | No runner registered for the previous request within `--expected-spawn-seconds`, and Anthropic recorded no failure report for it | `stop: no nack for session=` or `nack failed session=` among the session's earlier lines means that no failure report was recorded. Read any hook error before it, and if the orchestrator was stopping, see [Stop or restart the orchestrator](#stop-or-restart-the-orchestrator). After an `ok session=` line, check that its runner started and registered within `--expected-spawn-seconds`. If no replica logged the request, check your orchestrators for restarts and `poll failed` lines. |
| `hook_failed` | Your orchestrator reported that the previous request failed and can be retried, for example because your hook exited 1 or was still running when `--hook-timeout` ended. The value is the same when your orchestrator returns a request to Anthropic without running the hook, for example while the orchestrator is stopping. | Find the session's last `[runner:orchestrator] nack session=` or `stop: handing back session=` line before this request. The spawn error that the orchestrator sent follows the `reason=` value and can continue onto the following lines. A `handing back session=` line means that the orchestrator was stopping and didn't run the hook, so the hook has nothing to fix. |
| `runner_lost` | The runner that held the session stopped reporting to Anthropic, deregistered, or was deleted | Find what stopped the runner or cut it off from Anthropic, such as a node eviction, an out-of-memory kill, a spot reclaim, or your own rollout or scale-down |
| `runner_reported_failure` | The previous runner reported that the session failed on it, for example during checkout | Read the previous runner's log. If many sessions get this value, check the image and the repository setup. |
| `resumed` | The session was paused and now needs a runner again. For example, its runner released it under [`--release-idle-session-min`](#make-on-demand-runners-exit-when-idle), and later it received a new message. | Nothing |
| `requeued` | The session was put back in the queue, for example when an Owner selected **Retry** or a blocked session received a new message | If the same session keeps getting this value, read the error on its `nack session=` lines. If its hook exited 0, read the runner's log. |
| `server_retry` | Anthropic gave up on the previous request or on starting the session on its runner, and is retrying. Your hook didn't fail. | Nothing for a single request. If the value keeps appearing, on one session or across many, report it to [your Anthropic account team](/docs/en/self-hosted-environments-deploy#report-an-issue). |
| `prewarm` | This is a pre-warming request, with no session yet | Nothing |

### Stop or restart the orchestrator

To stop or restart the orchestrator without cutting off running `spawn-runner` hooks, start it with [`--shutdown-drain-sec`](/docs/en/self-hosted-environments-reference#orchestrator-cli-flags). On `SIGTERM` it then gives running hooks up to the number of seconds you set to finish. To choose the value and set up your process supervisor to match, see [Size `--shutdown-drain-sec` and the orchestrator's stop timeout](#size-shutdown-drain-sec-and-the-supervisors-stop-timeout-for-the-orchestrator).

This start command allows 70 seconds:

```bash theme={null}
claude self-hosted-runner orchestrator \
  --environment-secret-file /etc/claude/environment-secret \
  --hooks-dir /etc/claude/hooks \
  --shutdown-drain-sec 70
```

The orchestrator exits once the poll it already sent and every running hook have finished. If the `--shutdown-drain-sec` wait runs out first, hooks still running get `SIGTERM` and the orchestrator exits. A second `SIGTERM` or any `SIGINT` does the same immediately, without waiting. The log line containing `[runner:orchestrator] stop summary:` counts hooks and spawn requests by how each one ended.

If you send `SIGTERM` or `SIGINT` to an orchestrator started without `--shutdown-drain-sec`, each running hook gets `SIGTERM` immediately, and Anthropic isn't told that the hook was stopped. A session whose runner never started can then sit in the queue until Anthropic [re-requests it](#the-spawn-runner-hook), which happens after `--expected-spawn-seconds` (120 seconds by default) has passed.
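
If you stop the orchestrator from a script rather than a process supervisor, the key is to signal once and then only watch. This is a minimal sketch: `stop_orchestrator` is a hypothetical helper, and it assumes you already know the orchestrator's process ID.

```bash theme={null}
# Hypothetical helper: send one SIGTERM, then wait for the process to exit.
# Usage: stop_orchestrator PID [LIMIT_SECONDS]
stop_orchestrator() {
  local pid="$1" limit="${2:-85}" waited=0
  # Exactly one SIGTERM: a second one would cut the drain wait short.
  kill -TERM "$pid" || return 1
  # kill -0 sends no signal; it only checks that the process still exists.
  while kill -0 "$pid" 2>/dev/null; do
    if [ "$waited" -ge "$limit" ]; then
      echo "orchestrator still running after ${limit}s" >&2
      return 1
    fi
    sleep 1
    waited=$((waited + 1))
  done
}
```

After it returns, search the orchestrator's log for `stop summary:` to see how each hook ended.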

> [!NOTE]
>
> `--shutdown-drain-sec` requires Claude Code v2.1.299 or later. An older version exits at startup with `error: unknown flag --shutdown-drain-sec`.

#### Size `--shutdown-drain-sec` and the orchestrator's stop timeout

At default settings, use [`--shutdown-drain-sec 70`](/docs/en/self-hosted-environments-reference#orchestrator-cli-flags) with a stop timeout of 85 seconds, meaning `terminationGracePeriodSeconds: 85` on Kubernetes or `TimeoutStopSec=85` under systemd. If you changed `--hook-timeout`, scale both:

* **`--shutdown-drain-sec`**: at least `--hook-timeout` plus 10 seconds, so a hook that started right before `SIGTERM` can still finish
* **Stop timeout**: at least `--shutdown-drain-sec` plus 15 seconds. The orchestrator logs this figure at startup: look for the line that contains `shutdown drain:`.
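
The two rules above reduce to simple arithmetic. In this sketch, `size_stop_timeouts` is a hypothetical helper, and the 60-second input is a sample value; pass your own `--hook-timeout` in seconds.

```bash theme={null}
# Hypothetical helper: print the minimum values for a given --hook-timeout.
size_stop_timeouts() {
  local hook_timeout="$1"
  local drain=$((hook_timeout + 10))  # lets a just-started hook finish
  local stop=$((drain + 15))          # supervisor must outlast the drain
  printf 'shutdown-drain-sec=%s stop-timeout=%s\n' "$drain" "$stop"
}

# Sample input: a 60-second hook timeout.
size_stop_timeouts 60   # shutdown-drain-sec=70 stop-timeout=85
```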

Have your process supervisor send a single `SIGTERM`, to the orchestrator process alone, because a second one cuts the `--shutdown-drain-sec` wait short. If you leave systemd's default [`KillMode=control-group`](/docs/en/self-hosted-environments-deploy#what-reaches-a-running-post-session-hook) in place, the hooks get `SIGTERM` too, and a hook can die before it submits its workload. Before you change `KillMode`, check how your `spawn-runner` hook starts runners:

* **If your hook submits its workload to a platform and exits**: run the orchestrator as the unit's main process and set `KillMode=mixed`, which sends `SIGTERM` to that process alone.
* **If your hook starts runners as processes in the orchestrator's own unit**: `KillMode=mixed` sends those runners no `SIGTERM`. Instead systemd later sends them `SIGKILL`, so they exit without draining their sessions or running their `post-session` hook.
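
For the first case, a hook that submits its workload and exits, a systemd unit might look like the one this sketch prints. The `orchestrator_unit` helper, the `/usr/local/bin/claude` path, the description, and the restart policy are assumptions; the flags and timeouts are the default-sized values from this section.

```bash theme={null}
# Hypothetical helper: print a systemd unit for the orchestrator.
orchestrator_unit() {
  cat <<'UNIT'
[Unit]
Description=Claude Code self-hosted runner orchestrator

[Service]
# Assumption: the binary path. The orchestrator is the unit's main process.
ExecStart=/usr/local/bin/claude self-hosted-runner orchestrator \
  --environment-secret-file /etc/claude/environment-secret \
  --hooks-dir /etc/claude/hooks \
  --shutdown-drain-sec 70
# SIGTERM goes to the main process only, so hooks keep running during the drain.
KillMode=mixed
# --shutdown-drain-sec plus 15 seconds.
TimeoutStopSec=85
Restart=on-failure

[Install]
WantedBy=multi-user.target
UNIT
}
```

Redirect the output to a file under `/etc/systemd/system/`, then run `systemctl daemon-reload`. Don't use this unit as written if your hook starts runners inside it.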

### Serve orchestrator health endpoints on loopback only

To serve the orchestrator's [`/healthz`](/docs/en/self-hosted-environments-reference#health-endpoint) and [`/metrics`](/docs/en/self-hosted-environments-reference#prometheus-metrics) endpoints on `127.0.0.1` only, start it with the [`--health-host 127.0.0.1`](/docs/en/self-hosted-environments-reference#orchestrator-cli-flags) flag. Both endpoints answer without credentials, and by default the orchestrator serves them on every network interface. If you set the flag, a process that shares the orchestrator's loopback interface, such as another container in its pod, can still read them.

Once the flag is set, clients that connect to the health port over the network can no longer reach it. Check each one first, starting with Prometheus and your Kubernetes probes:

* **Prometheus**: if Prometheus scrapes the orchestrator from another pod or host, leave the flag unset and limit access to the health port with your own network controls.
* **Kubernetes probes**: replace `httpGet` and `tcpSocket` probes of the health port with `exec` probes that request `127.0.0.1`. Those probe types connect to the pod IP by default, so they fail once the flag is set, and Kubernetes restarts a container whose liveness probe fails.

The following `exec` liveness probe requests `/healthz` on port `8080`, the `--health-port` default. It runs `curl` inside the orchestrator's container, so your image needs `curl`:

```yaml theme={null}
livenessProbe:
  exec:
    command: ["curl", "-fsS", "--noproxy", "*", "127.0.0.1:8080/healthz"]
```

Keep the `--noproxy "*"` option so that `curl` ignores proxy variables such as `http_proxy`.
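
To confirm the flag took effect, you can check that the port answers on loopback and not on the host's network address. This is a minimal sketch: `check_loopback_only` is a hypothetical helper, and it assumes you run it where the orchestrator runs and pass that host's or pod's own IP address.

```bash theme={null}
# Hypothetical helper. Usage: check_loopback_only HOST_IP [PORT]
check_loopback_only() {
  local addr="$1" port="${2:-8080}"
  # The endpoint must answer successfully on loopback.
  if ! curl -fsS --noproxy '*' --max-time 5 -o /dev/null "http://127.0.0.1:${port}/healthz"; then
    echo "no healthy answer on loopback"
    return 1
  fi
  # No -f here: any HTTP response on the network address means it's exposed.
  if curl -s --noproxy '*' --max-time 5 -o /dev/null "http://${addr}:${port}/healthz"; then
    echo "exposed on ${addr}"
    return 1
  fi
  echo "loopback only"
}
```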

## Send model requests to Bedrock or Agent Platform

If your organization needs model requests to go through its own AWS or Google Cloud account, configure the runner for [Amazon Bedrock](/docs/en/amazon-bedrock) or [Google Cloud's Agent Platform, formerly Vertex AI](/docs/en/google-vertex-ai). Sessions that the runner starts then call the model in your cloud account, with your cloud credentials.

The runner still polls Anthropic for sessions, and each session still sends its event stream to `api.anthropic.com`. The event stream carries prompts, responses, and tool results. The plan requirement and the Zero Data Retention exclusion in [Availability and limitations](/docs/en/self-hosted-environments#availability-and-limitations) still apply.

Sessions are routed to an environment, not to a runner, and a requeued or resumed session can run on a different runner. Configure every runner in the environment the same way. Before you start, read [what differs on these providers](#what-differs-from-sessions-on-the-anthropic-api).

**1. Prepare the cloud account and your egress rules**

Set up model access, a narrowly scoped policy or role, and network access:

* **Amazon Bedrock**: [submit use case details](/docs/en/amazon-bedrock#1-submit-use-case-details), then create the policy in [IAM configuration](/docs/en/amazon-bedrock#iam-configuration), limiting `bedrock:InvokeModel` and `bedrock:InvokeModelWithResponseStream` to the inference profiles your sessions use and the foundation models behind them
* **Agent Platform**: [enable the API](/docs/en/google-vertex-ai#1-enable-agent-platform-api) and [request model access](/docs/en/google-vertex-ai#2-request-model-access), then create the custom role that [IAM configuration](/docs/en/google-vertex-ai#iam-configuration) describes, with only `aiplatform.endpoints.predict`
* **Egress**: allow your provider's endpoints through your egress rules. See [Network requirements](/docs/en/self-hosted-environments-deploy#network-requirements). If sessions can't reach them, Claude Code can keep retrying for hours before the session shows an error.
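
As a rough sketch of the narrow scoping above, the first function prints only the invoke statement of a Bedrock policy, and the second creates a single-permission Agent Platform role. The function names, the `claudeRunnerPredict` role ID, and its title are hypothetical, and the linked IAM configuration pages remain the source for any other actions the policy needs.

```bash theme={null}
# Hypothetical helper. Usage: bedrock_invoke_policy REGION ACCOUNT PROFILE_ID MODEL_ID
bedrock_invoke_policy() {
  local region="$1" account="$2" profile="$3" model="$4"
  # The model ARN uses a wildcard region because a cross-region
  # inference profile can route a request to more than one region.
  cat <<POLICY
{
  "Version": "2012-10-17",
  "Statement": [
    {
      "Effect": "Allow",
      "Action": ["bedrock:InvokeModel", "bedrock:InvokeModelWithResponseStream"],
      "Resource": [
        "arn:aws:bedrock:${region}:${account}:inference-profile/${profile}",
        "arn:aws:bedrock:*::foundation-model/${model}"
      ]
    }
  ]
}
POLICY
}

# Hypothetical helper and role ID. Usage: create_predict_role PROJECT_ID
create_predict_role() {
  gcloud iam roles create claudeRunnerPredict \
    --project="$1" \
    --title="Claude runner predict" \
    --permissions=aiplatform.endpoints.predict
}
```

Add one profile and model pair to `Resource` for each model your sessions use.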

**2. Give sessions narrowly scoped credentials**

Attach the policy or role from step 1 to an identity that can do nothing else. For the methods Claude Code accepts, see [Configure AWS credentials](/docs/en/amazon-bedrock#2-configure-aws-credentials) and [Configure GCP credentials](/docs/en/google-vertex-ai#3-configure-gcp-credentials).

> [!WARNING]
>
> Anyone who can get code to run in a session, including through prompt injection, can use these credentials at your cost for as long as the credentials are valid. Claude Code runs inside the session, so the credential it calls the model with has to be readable there.
>
> The shell commands Claude runs, your [Claude Code hooks](/docs/en/hooks), and stdio MCP servers inherit the session's environment and run as the same user as Claude Code. As a result, they can read credential variables and credential files.
>
> When you [harden your deployment](/docs/en/self-hosted-environments-deploy#harden-your-deployment), you keep host credentials out of sessions, but you can't keep this credential out. Give the identity behind it nothing beyond the policy or role from step 1.

Check the method you choose against these runner behaviors:

* **Metadata endpoint**: if you deny sessions the [cloud metadata endpoint](/docs/en/self-hosted-environments-deploy#harden-your-deployment) outright, credentials served from it, such as an instance profile, don't reach Claude Code either. A file-based web identity, such as IAM Roles for Service Accounts (IRSA) on Amazon EKS or a Workload Identity Federation credential file, doesn't depend on it.
* **Renewal**: a session can outlive a credential, so use a method that renews itself, such as a file-based web identity
* **Wrapper script**: credential values your [wrapper script](#provision-credentials-scoped-to-the-session-creator) exports aren't renewed while Claude Code runs, so they can expire during a long session. Claude Code reads AWS credentials from its environment, so if your wrapper already exports AWS credentials for other work, Claude Code can sign model requests with them.
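
To see which of these cases a session falls into on AWS, you can inspect the standard AWS credential variables from inside it. This sketch assumes the usual AWS SDK order, where static keys in the environment are tried before a web identity token file; `aws_credential_source` and its output labels are hypothetical.

```bash theme={null}
# Hypothetical helper: classify the AWS credentials visible in the environment.
aws_credential_source() {
  if [ -n "${AWS_ACCESS_KEY_ID:-}" ]; then
    # Fixed values, such as ones a wrapper exported. These aren't renewed.
    echo "static-env"
  elif [ -n "${AWS_ROLE_ARN:-}" ] && [ -r "${AWS_WEB_IDENTITY_TOKEN_FILE:-}" ]; then
    # File-based web identity, the form IRSA injects.
    echo "web-identity-file"
  else
    # A profile, the metadata endpoint, or no credentials at all.
    echo "other"
  fi
}
```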

**3. Set one provider's variables in the runner's environment**

Set exactly one provider's variables where you set the runner's other environment variables, such as the container spec or service unit, then restart the runner. The examples show them as shell exports. With [on-demand runners](#on-demand-runners), set them on the workload your `spawn-runner` hook starts.

Start these runners with [`--confine-repo-settings enforce`](/docs/en/self-hosted-environments-deploy#harden-your-deployment). In `enforce` mode, the runner refuses sessions on repositories whose committed settings it flags, so run in the default `warn` mode first and resolve everything it logs.

> [tab] Amazon Bedrock
>
> Replace the region with your own:
>
> ```bash theme={null}
> export CLAUDE_CODE_USE_BEDROCK=1
> export AWS_REGION=us-east-1
> ```
>
> For how Claude Code resolves the region, see [Configure Claude Code](/docs/en/amazon-bedrock#3-configure-claude-code). For which inference profile prefix Claude Code uses for your region, see [Cross-region inference profile prefixes](/docs/en/amazon-bedrock#cross-region-inference-profile-prefixes).

> [tab] Google Cloud's Agent Platform
>
> Replace the region and project ID with your own:
>
> ```bash theme={null}
> export CLAUDE_CODE_USE_VERTEX=1
> export CLOUD_ML_REGION=global
> export ANTHROPIC_VERTEX_PROJECT_ID=YOUR-PROJECT-ID
> ```
>
> To choose a region, see [Region configuration](/docs/en/google-vertex-ai#region-configuration).

**4. Check that the variables reached a session**

Your own shell on the host is a separate process with its own environment, so check from inside a session. Start one in the environment and ask Claude to run this command:

```bash theme={null}
env | grep -E 'CLAUDE_CODE_USE_(BEDROCK|VERTEX)'
```

A line that sets `CLAUDE_CODE_USE_BEDROCK` or `CLAUDE_CODE_USE_VERTEX` to `1` means the variable reached the session. If both appear, Claude Code uses Amazon Bedrock. No output means neither reached it.

The command shows configuration, not traffic. To confirm the requests themselves, look for them in your cloud account's own metrics or request logs. If the first message fails instead, see troubleshooting for [Amazon Bedrock](/docs/en/amazon-bedrock#troubleshooting) or [Agent Platform](/docs/en/google-vertex-ai#troubleshooting).
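
To catch a missing or doubled provider setting before any session starts, you can also check the variables in the runner's entrypoint. This is a minimal sketch: `require_one_provider` is a hypothetical helper, and requiring the region and project variables is an assumption that may be stricter than Claude Code itself.

```bash theme={null}
# Hypothetical preflight: print the provider, or fail unless exactly one is set.
require_one_provider() {
  case "${CLAUDE_CODE_USE_BEDROCK:-}:${CLAUDE_CODE_USE_VERTEX:-}" in
    1:1)
      echo "both providers are set; Claude Code would use Bedrock" >&2
      return 1 ;;
    1:*)
      # Assumption: require an explicit region.
      [ -n "${AWS_REGION:-}" ] || { echo "AWS_REGION is unset" >&2; return 1; }
      echo "bedrock" ;;
    *:1)
      # Assumption: require an explicit region and project ID.
      if [ -z "${CLOUD_ML_REGION:-}" ] || [ -z "${ANTHROPIC_VERTEX_PROJECT_ID:-}" ]; then
        echo "region or project ID is unset" >&2
        return 1
      fi
      echo "vertex" ;;
    *)
      echo "no provider is set" >&2
      return 1 ;;
  esac
}
```

Call `require_one_provider || exit 1` before the command that starts the runner.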

### What differs from sessions on the Anthropic API

A session that sends model requests to Amazon Bedrock or Google Cloud's Agent Platform differs from a session on the Anthropic API in these ways:

* **Policy from claude.ai**: [server-managed settings](/docs/en/server-managed-settings) don't reach these sessions. Neither do the organization policies an Owner sets in Claude Code admin settings, so Claude Code doesn't enforce them inside the session. Put the rules you rely on in the runner image's [managed settings file](/docs/en/managed-settings#delivery-mechanisms).
* **Account skills and plugins**: these sessions don't download the skills or plugins enabled for a person's claude.ai account. See [How each session's config is assembled](#how-each-session’s-config-is-assembled).
* **Files**: files that developers attach to a session in claude.ai or the mobile or desktop app don't reach it, and Claude can't send files back with the [`SendUserFile` tool](/docs/en/tools-reference). Put input files in the repository or on the runner instead.
* **Model selection**: Anthropic's control plane sends each session's model, and when a session starts without one, Claude Code uses its default for the provider. You can't choose the model with `ANTHROPIC_MODEL` or `ANTHROPIC_DEFAULT_MODEL` in the runner's environment, but you can pin what an alias resolves to:
  * **`ANTHROPIC_MODEL` and `ANTHROPIC_DEFAULT_MODEL`**: the runner removes them from the environment it passes to sessions, even though the provider pages' examples set `ANTHROPIC_MODEL`.
  * **Per-family pinning variables**: the variables in the Pin model versions section for [Amazon Bedrock](/docs/en/amazon-bedrock#4-pin-model-versions) and [Agent Platform](/docs/en/google-vertex-ai#5-pin-model-versions) do reach sessions. They decide what an alias such as `opus` resolves to, not what a full model ID resolves to.
* **Models your account doesn't serve**: a session can fail on a message with an error that names the model. Enable the models your developers can choose, the background model described in the Pin model versions section, and the classifier model that [auto mode](/docs/en/permission-modes#enable-auto-mode-on-bedrock-agent-platform-or-foundry) uses. On Amazon Bedrock, allow each of them in your policy.
* **Web search**: [web search](/docs/en/tools-reference#websearch-tool-behavior) isn't available on Amazon Bedrock. For other capabilities that differ by provider, see [CLI capabilities that vary by provider](/docs/en/feature-availability#cli-capabilities-that-vary-by-provider).
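
The model selection rule can be previewed in a shell. This sketch imitates the runner's filtering with `env -u` rather than calling the runner. The model IDs are placeholders, `session_model_env` is a hypothetical helper, and you should confirm the per-family variable names against the Pin model versions section for your provider.

```bash theme={null}
# Per-family pins reach sessions. The values are placeholders.
export ANTHROPIC_DEFAULT_OPUS_MODEL='YOUR-OPUS-MODEL-ID'
export ANTHROPIC_DEFAULT_SONNET_MODEL='YOUR-SONNET-MODEL-ID'
export ANTHROPIC_DEFAULT_HAIKU_MODEL='YOUR-HAIKU-MODEL-ID'

# Set only to show that it's filtered out; the runner removes it.
export ANTHROPIC_MODEL='YOUR-MODEL-ID'

# Hypothetical helper: list the model variables left after the two removals.
session_model_env() {
  env -u ANTHROPIC_MODEL -u ANTHROPIC_DEFAULT_MODEL | grep '^ANTHROPIC_.*MODEL=' | sort
}

session_model_env
```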

## MCP servers

To make [MCP servers](/docs/en/mcp) available in every session, add them at image build time with the same `claude mcp add` command used on a desktop install. If your runner is a bare process rather than a container, run the command on the host as the runner's user, then restart the runner, because it reads host config only once, at startup. The `--scope user` flag is required: the default local scope writes under a per-directory key that the runner doesn't seed into sessions. For example, in your Dockerfile:

```dockerfile theme={null}
RUN claude mcp add --scope user sidecar -- /usr/local/bin/mcp-sidecar
RUN claude mcp add --scope user --transport http internal http://mcp-gateway.svc.cluster.local:8080
```

The runner snapshots the host's config once at startup. The snapshot captures the `mcpServers` key from the host's `.claude.json`, which lives next to `~/.claude/` rather than inside it. The runner seeds only that key into each session's isolated config and drops account state and project history. When `SELF_HOSTED_RUNNER_HOST_CONFIG_DIR` is set, the runner reads `.claude.json` from that directory instead, so pointing the variable at an empty directory disables MCP seeding too.

To confirm the servers reached sessions, start a session on the environment and ask Claude to list its MCP tools. If a server is missing, check the runner's log: the runner drops any captured entry whose `type` it doesn't recognize and logs a startup warning for it.
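
Before you restart the runner, you can preview which entries its snapshot would pick up. This is a minimal sketch that follows the lookup rule described here; both helpers are hypothetical, it assumes you run it as the runner's user with the runner's environment, and the listing needs `jq`.

```bash theme={null}
# Hypothetical helper: the .claude.json path the runner is expected to read.
host_claude_json() {
  echo "${SELF_HOSTED_RUNNER_HOST_CONFIG_DIR:-$HOME}/.claude.json"
}

# Hypothetical helper: list server names under the top-level mcpServers key.
# Local-scope servers live under a per-directory key, so they don't appear.
list_seeded_servers() {
  local file
  file=$(host_claude_json)
  [ -f "$file" ] || return 0  # no file, nothing to seed
  jq -r '.mcpServers // {} | keys[]' "$file"
}
```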

Claude Code also loads MCP servers from other sources:

* The enterprise-scope [managed MCP file](/docs/en/managed-mcp) at its standard system path: `/etc/claude-code/managed-mcp.json` on Linux runner hosts, `/Library/Application Support/ClaudeCode/managed-mcp.json` on macOS hosts. See [exclusive control with managed-mcp.json](/docs/en/managed-mcp#exclusive-control-with-managed-mcp-json) for the precedence rules.

  When this file is on the runner host, Claude Code skips the MCP servers Anthropic's control plane delivers, including claude.ai connectors, apart from [a few exceptions](/docs/en/managed-mcp#exclusive-control-with-managed-mcp-json). To see which it skipped, look for a warning on the session child's stderr, which the runner records at the `debug` log level.

  Before v2.1.229, those sessions exited at startup with `You cannot dynamically configure MCP servers when an enterprise MCP config is present`.
* The [`managedMcpServers`](/docs/en/settings-reference#managedmcpservers) key in [managed settings](/docs/en/managed-settings) on the runner host: provides HTTP and SSE servers without taking exclusive control, so servers from the other sources still load. Requires Claude Code v2.1.259 or later.
* `<repo>/.mcp.json`: project scope. Outside a [project](/docs/en/claude-projects#what-threads-pick-up-from-your-repositories) thread, cloud sessions auto-approve the file's servers once you commit it to the repository. In a session with several repositories, [at most one repository's file loads](#repository-settings-in-sessions-with-several-repositories). With [`--trust-workspace false`](/docs/en/self-hosted-environments-reference#runner-cli-flags), sessions skip the file's servers unless they're approved by settings that aren't committed to the repository, such as [`enabledMcpjsonServers`](/docs/en/settings-reference#enabledmcpjsonservers) in the host's `~/.claude/settings.json`. Requires Claude Code v2.1.319 or later.
* A [`--mcp-config`](/docs/en/cli-reference#cli-flags) file from your wrapper script: append the flag after `"$@"`, as in `exec "$CLAUDE_RUNNER_CLAUDE_BIN" "$@" --mcp-config /etc/claude/mcp.json`. To keep that file's servers running when the session's delivered servers are updated mid-session, have your wrapper pass the [full environment](#wrapper-scripts) to the child, as `exec` does. Before v2.1.299, the stdio, HTTP, and SSE servers in that file shut down at the first such update that didn't name them.
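
The wrapper option needs two files, the server definitions and the wrapper itself. This sketch writes both; `install_mcp_wrapper`, the `wrapper.sh` file name, and the `build-tools` server and its path are hypothetical.

```bash theme={null}
# Hypothetical helper. Usage: install_mcp_wrapper /etc/claude
install_mcp_wrapper() {
  local dir="$1"
  mkdir -p "$dir"
  # Hypothetical stdio server.
  cat > "$dir/mcp.json" <<'JSON'
{
  "mcpServers": {
    "build-tools": { "type": "stdio", "command": "/usr/local/bin/mcp-build-tools" }
  }
}
JSON
  # $dir expands now; the escaped variables expand when the wrapper runs.
  # exec passes the full environment through to Claude Code.
  cat > "$dir/wrapper.sh" <<WRAPPER
#!/bin/bash
exec "\$CLAUDE_RUNNER_CLAUDE_BIN" "\$@" --mcp-config "$dir/mcp.json"
WRAPPER
  chmod +x "$dir/wrapper.sh"
}
```

To inspect the arguments without starting Claude Code, run the wrapper with `CLAUDE_RUNNER_CLAUDE_BIN=echo`.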

When connector delivery is enabled for your organization, Anthropic's control plane delivers the connectors you've configured on claude.ai to interactively created sessions through server-provided MCP configuration, routed through `api.anthropic.com`. Sessions created programmatically, such as [CLI dispatches](/docs/en/self-hosted-environments-testing#run-the-test-loop), don't receive connectors; give them MCP servers through one of the other sources in this section instead. Delivery is server-driven: the session child's OAuth token has no scope for fetching connectors directly, so the child doesn't attempt that fetch.

> [!NOTE]
>
> In a session that received a connector, a server of the same name from the host's `.claude.json` or a repository's `.mcp.json` isn't connected. To use both, give your server a different name.

`settings.json` doesn't carry MCP server definitions, and there is no top-level `mcpServers` field in the settings schema. In managed settings, provide servers with the [`managedMcpServers`](/docs/en/settings-reference#managedmcpservers) key instead.

Sessions inherit the runner's environment, so set [`ENABLE_TOOL_SEARCH`](/docs/en/mcp#scale-with-mcp-tool-search) there to control MCP tool search for every session a runner spawns. The linked MCP page lists the accepted values.

### Wait for MCP servers before the first turn

A self-hosted session waits briefly, at two separate points, for MCP servers that are still connecting. If a server misses its wait, its tools are missing when the first turn starts and become available later with no action on your part. The two waits are:

* **Session startup**: before the session first builds its tool list, it waits up to 5 seconds by default for an HTTP or SSE server whose entry sets [`alwaysLoad: true`](/docs/en/mcp#exempt-a-server-from-deferral), or for all servers when you set [`MCP_CONNECTION_NONBLOCKING=0`](/docs/en/env-vars) in the runner's environment. HTTP and SSE servers otherwise connect in the background. This wait slows session initialization. [`MCP_CONNECT_TIMEOUT_MS`](/docs/en/env-vars) changes the 5-second default.
* **First turn**: after the message arrives, the first turn waits up to 2 seconds for stdio servers that are still connecting. While the session waits here, the first reply is slower. To change how long this wait lasts, set [`CLAUDE_CODE_MCP_STARTUP_WAIT_MS`](/docs/en/env-vars) in the runner's environment. It doesn't change which servers the wait covers. Requires Claude Code v2.1.274 or later.
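
If your servers are slow to start, you might lengthen both waits in the runner's environment. The durations below are illustrative assumptions, and reading them as milliseconds follows from the `_MS` suffix; check the environment variables page before you rely on them.

```bash theme={null}
# Session startup: wait for all servers, not only alwaysLoad entries.
export MCP_CONNECTION_NONBLOCKING=0
# Illustrative value: 10 seconds instead of the 5-second default.
export MCP_CONNECT_TIMEOUT_MS=10000
# First turn, stdio servers only. Illustrative value: 5 seconds instead of 2.
export CLAUDE_CODE_MCP_STARTUP_WAIT_MS=5000
```

Longer waits trade a slower start for a more complete tool list on the first turn.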

`claude mcp add` has no `alwaysLoad` flag. To set the key, add the server with `claude mcp add-json` instead, which takes it in the server's JSON and writes it to `.claude.json`. In your Dockerfile:

```dockerfile theme={null}
RUN claude mcp add-json core '{"type":"http","url":"https://mcp.example.com/mcp","alwaysLoad":true}' --scope user
```

If a server's tools don't appear on later turns either, check whether the server reached the session at all, as [MCP servers](#mcp-servers) describes.

### Turn off built-in session tools

Anthropic's control plane attaches its own MCP server, named Claude Code Remote, to cloud sessions. Claude uses the server's tools to create [cloud scheduled tasks](/docs/en/routines), start and steer other cloud sessions, attach more repositories, and follow pull request activity.

To turn off the whole server, add a [server-level deny rule](/docs/en/permissions#mcp) to your settings. The control plane registers the server under one of three names, depending on how the session was created. Claude Code matches the name in a rule exactly, including case, so write the rule once per name as shown:

```json theme={null}
{
  "permissions": {
    "deny": [
      "mcp__Claude_Code_Remote",
      "mcp__claude-code-remote",
      "mcp__bf7c680d-5fdc-5ef4-b4a0-abadb619bf0a"
    ]
  }
}
```

A rule that names the whole server covers tools the server gains later too. To turn off one tool and keep the rest, append two more underscores and the tool name to each rule, as in `mcp__Claude_Code_Remote__add_repo`. To block the server from connecting at all rather than removing its tools, add the three names without the `mcp__` prefix as `serverName` entries under [`deniedMcpServers`](/docs/en/managed-mcp#policy-based-control-with-allowlists-and-denylists) instead.
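
Because every rule has to be repeated for all three names, generating them avoids a typo in case or punctuation. This is a minimal sketch; both helpers are hypothetical, and they print entries for you to paste into the matching settings array.

```bash theme={null}
remote_names='Claude_Code_Remote claude-code-remote bf7c680d-5fdc-5ef4-b4a0-abadb619bf0a'

# Hypothetical helper: one permissions.deny rule per name for a single tool.
deny_rules_for_tool() {
  local name
  for name in $remote_names; do  # unquoted on purpose, to split on spaces
    printf 'mcp__%s__%s\n' "$name" "$1"
  done
}

# Hypothetical helper: deniedMcpServers entries, with no mcp__ prefix.
denied_server_entries() {
  local name
  for name in $remote_names; do
    printf '{"serverName": "%s"}\n' "$name"
  done
}

deny_rules_for_tool add_repo
# mcp__Claude_Code_Remote__add_repo
# mcp__claude-code-remote__add_repo
# mcp__bf7c680d-5fdc-5ef4-b4a0-abadb619bf0a__add_repo
```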

Put the rules in [server-managed settings](/docs/en/server-managed-settings) to reach sessions with no change to the runner, or in `~/.claude/settings.json` on the runner. On a runner that [sends model requests to Bedrock or Agent Platform](#send-model-requests-to-bedrock-or-agent-platform) or serves Claude Tag channel sessions, use the runner's `~/.claude/settings.json`, because server-managed settings don't reach those sessions. [Permissions and tool approval](#permissions-and-tool-approval) explains how settings on the runner reach sessions.

To confirm the rules took effect, start a session on the environment and ask Claude to list its MCP tools. Claude Code removes a denied tool from Claude's context, so the denied tools are absent from its answer.

> [!NOTE]
>
> If you block the `claude-code-remote` server with a `managed-mcp.json` file, the `disableSideloadFlags` setting, or an `allowedMcpServers` list, new sessions still load its repository tools. These can include `add_repo`, `check_repo_access`, `list_repos`, and `register_repo_root`. To remove them, add the deny rules in this section. Requires Claude Code v2.1.301 or later.

## Prompt sessions to push their work

Anthropic-hosted sessions use a [`Stop` hook](/docs/en/hooks#stop), which runs when Claude finishes responding, to prompt Claude to commit and push its work. The runner doesn't install one. Without it, a session that ends with uncommitted changes leaves that work only on the runner's disk, and the **Create PR** button in claude.ai/code stays inactive until the branch exists on the remote.

The reference implementation below has two parts, both installed on the runner host. Merge the settings block into `~/.claude/settings.json`, which the runner seeds into every session. Then save the script as `~/.claude/hooks/stop-hook-nudge.sh` and make it executable:

```json theme={null}
{
  "hooks": {
    "Stop": [
      {
        "hooks": [
          {
            "type": "command",
            "timeout": 10,
            "command": "\"$CLAUDE_CONFIG_DIR/hooks/stop-hook-nudge.sh\""
          }
        ]
      }
    ]
  }
}
```

```sh theme={null}
#!/bin/sh
# Stop-hook reference implementation for self-hosted runners.
#
# Nudges Claude once per turn if the project directory has uncommitted
# changes OR unpushed commits, so work isn't lost when an idle session
# is released and so the "Create PR" button on claude.ai/code lights up.
#
# Runner-level (no repo changes): drop this file at ~/.claude/hooks/ on
# the runner host and merge the accompanying Stop-hook settings block
# into ~/.claude/settings.json — the runner seeds both into every session.
# Repo-level alternative: commit to <repo>/.claude/hooks/ and change the
# settings.json command path to $CLAUDE_PROJECT_DIR/.claude/hooks/.
#
# stdin: hook JSON payload (see https://code.claude.com/docs/en/hooks)
# stdout: {"decision":"block","reason":"..."} to nudge, or nothing to allow stop.

# Re-entry guard: the harness sets stop_hook_active=true when re-invoking
# the Stop hook after a block. Bail so we only nudge once per turn. The
# harness emits compact JSON (no space after the colon), which this
# pattern relies on; use jq if you need a whitespace-tolerant check.
in=$(cat)
case "$in" in *'"stop_hook_active":true'*) exit 0 ;; esac

d="$CLAUDE_PROJECT_DIR"

# Hardening: this script runs outside Claude Code's Bash sandbox, so its git
# calls skip some features that can start a program named in the checkout's
# git settings. They don't skip them all, so don't count on the sandbox alone.
GIT_OPTIONAL_LOCKS=0
export GIT_OPTIONAL_LOCKS
git() { command git -c core.fsmonitor= -c core.hooksPath=/dev/null "$@"; }

# Not a git repo → nothing to nudge.
git -C "$d" rev-parse --git-dir >/dev/null 2>&1 || exit 0

# No remote → "push to the remote" is unsatisfiable; bail.
[ -z "$(git -C "$d" remote 2>/dev/null)" ] && exit 0

# Uncommitted changes (staged, unstaged, or untracked). Exclude .claude/
# entirely — operator-seeded settings and CLI-written runtime state
# (scheduler lock, worktrees, routine state) live there and neither is
# "uncommitted work" the model needs to push.
s=$(git -C "$d" status --porcelain --ignore-submodules=dirty -- . ':(exclude).claude/' 2>/dev/null)
if [ -n "$s" ]; then
  printf '{"decision":"block","reason":"There are uncommitted changes in the repository. Please commit and push these changes to the remote branch."}'
  exit 0
fi

# Unpushed commits. Count commits on HEAD not reachable from any
# remote-tracking ref or FETCH_HEAD. This works uniformly for:
#   - init+fetch checkouts (runner default: only FETCH_HEAD exists)
#   - clone-based checkouts (origin/* exist)
#   - the runner default: the child starts on the session's outcome
#     branch, which the runner creates after checkout
#   - detached HEAD, when a custom setup skips that branch creation
# With no reference point at all (never fetched), stay silent rather
# than false-positive on a read-only turn.
base=""
git -C "$d" rev-parse --verify -q FETCH_HEAD >/dev/null && base="FETCH_HEAD"
if [ -z "$base" ] && [ -z "$(git -C "$d" for-each-ref --count=1 refs/remotes/origin 2>/dev/null)" ]; then
  exit 0
fi
# shellcheck disable=SC2086  # $base is either "" or "FETCH_HEAD", intentional word-split
unpushed=$(git -C "$d" rev-list HEAD --not $base --remotes=origin --count 2>/dev/null) || unpushed=0
if [ "$unpushed" -gt 0 ]; then
  # The branch name is not trusted text, so the message leaves it out.
  # $unpushed is a count from git rev-list, or 0.
  # With -q, symbolic-ref exits 1 on a detached HEAD.
  git -C "$d" symbolic-ref -q HEAD >/dev/null 2>&1
  if [ $? -eq 1 ]; then
    printf '{"decision":"block","reason":"There are %s unpushed commit(s) on a detached HEAD. Please create a branch and push it to the remote repository."}' "$unpushed"
  else
    printf '{"decision":"block","reason":"There are %s unpushed commit(s) on the branch checked out in the project directory. Please push these changes to the remote repository."}' "$unpushed"
  fi
  exit 0
fi

exit 0
```

The hook prompts Claude to commit and push before the session ends, and stays silent when the directory isn't a git repository or has no remote. For a session with several repositories, see [what `$CLAUDE_PROJECT_DIR` names](#repository-settings-in-sessions-with-several-repositories).
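
You can exercise the script locally before you roll it out. This sketch feeds it a stripped-down payload with only the `stop_hook_active` field, which is all the script reads; both helpers and the placeholder remote URL are hypothetical.

```bash theme={null}
# Hypothetical helper. Usage: run_stop_hook SCRIPT PROJECT_DIR true|false
run_stop_hook() {
  # Compact JSON, matching the pattern the script's re-entry guard expects.
  printf '{"stop_hook_active":%s}' "$3" | CLAUDE_PROJECT_DIR="$2" sh "$1"
}

# Hypothetical helper: a scratch repository with a remote and an untracked file.
make_dirty_repo() {
  local d
  d=$(mktemp -d)
  git init -q "$d"
  git -C "$d" remote add origin https://example.com/placeholder.git  # never contacted
  echo draft > "$d/notes.txt"
  echo "$d"
}
```

Running `run_stop_hook ~/.claude/hooks/stop-hook-nudge.sh "$(make_dirty_repo)" false` should print the uncommitted-changes `block` decision. Passing `true` instead should print nothing.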

The Stop hook only prompts Claude. For the commit and push to work, set up:

* **A git identity**: set `user.name` and `user.email` in your runner image, or start the runner with [`--configure-git`](/docs/en/self-hosted-environments-deploy#let-the-runner-configure-git)
* **Push credentials**: use [Anthropic-managed git](/docs/en/self-hosted-environments-deploy#use-the-anthropic-git-proxy), or supply credentials as [Ship git config in your image](/docs/en/self-hosted-environments-deploy#ship-git-config-in-your-image) describes
* **For resumed sessions**: set [`--push-outcome-on-release`](/docs/en/self-hosted-environments-reference#runner-cli-flags) on every runner in the environment. A resumed session then starts from the commits that Claude pushed to the session's branch. For the flag's limits, see [Resumed sessions lose unpushed work](/docs/en/self-hosted-environments-deploy#resumed-sessions-lose-unpushed-work). Behind a self-hosted Agent Proxy, see [Git and GitHub limits behind a self-hosted Agent Proxy](/docs/en/self-hosted-agent-proxy-deploy#git-and-github-limits-behind-a-self-hosted-agent-proxy) before you set the flag.
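
If you set the identity in your image rather than with `--configure-git`, a quick check run as the runner's user can confirm it's there. This is a minimal sketch, and `check_git_identity` is a hypothetical helper; it doesn't test push credentials.

```bash theme={null}
# Hypothetical helper: name each missing identity key and fail if any is unset.
check_git_identity() {
  local key missing=0
  for key in user.name user.email; do
    if [ -z "$(git config --get "$key")" ]; then
      echo "missing $key"
      missing=1
    fi
  done
  return "$missing"
}
```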

The Stop hook prompts at most once per turn. If the commit or push fails, the turn still ends. Look for git's error in the session and fix what it names.

On a large checkout, raise `timeout` in the Stop hook settings and restart the runners. The script's `git status` skips `core.fsmonitor`, so it can take longer than the 10 seconds set there. A hook that times out ends the turn with no prompt.

### Submodules and the Stop hook

The Stop hook checks which commit each submodule is on, not the files inside it:

* **A new commit in a submodule**: Claude is prompted until the parent repository records it, even if `.gitmodules` sets `ignore = all` for that submodule
* **Uncommitted files in a submodule**: Claude isn't prompted, so that work stays only on the runner's disk
* **Unpushed commits in a submodule**: the Stop hook doesn't check whether they're pushed, so the parent can point at a commit that nobody else can fetch
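
To cover the last two gaps, you can ask Claude to run a check like this one inside the session. It's a minimal sketch with a hypothetical `report_submodules` helper. Keep it out of the Stop hook itself, because it runs git inside each submodule without the hook's hardening.

```bash theme={null}
# Hypothetical helper. Usage: report_submodules REPO_DIR
# Prints, per submodule, the number of changed or untracked paths and the
# number of commits on HEAD that no remote-tracking ref contains.
report_submodules() {
  git -C "$1" submodule --quiet foreach --recursive '
    dirty=$(git status --porcelain | wc -l | tr -d " ")
    unpushed=$(git rev-list HEAD --not --remotes --count)
    echo "$displaypath dirty=$dirty unpushed=$unpushed"
  '
}
```

Any nonzero count marks work that exists only on the runner's disk, as far as the local remote-tracking refs show.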

### Replace an earlier copy of the Stop hook script

Search your copy of `stop-hook-nudge.sh` for the text `checked out in the project directory`. If the text is missing, replace that earlier copy now with the [current script](#prompt-sessions-to-push-their-work) wherever you installed it, then restart the runners. Keep your Stop hook settings, except to raise `timeout` on a large checkout.
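
If you installed the script in more than one place, a search like this sketch lists the copies that lack the text. `find_outdated_hooks` is a hypothetical helper, and it assumes the copies kept the original file name.

```bash theme={null}
# Hypothetical helper. Usage: find_outdated_hooks DIR...
# Prints each stop-hook-nudge.sh that doesn't contain the marker text.
find_outdated_hooks() {
  find "$@" -type f -name stop-hook-nudge.sh \
    ! -exec grep -qF 'checked out in the project directory' {} \; -print
}
```

For example, run `find_outdated_hooks ~/.claude/hooks` on the runner host, and add any repository checkouts that commit their own copy.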

If your checkouts have submodules, check [how the current script treats them](#submodules-and-the-stop-hook). Any prompt about uncommitted files in a submodule stops after you replace the script.

> [!WARNING]
>
> Hooks run outside the [Bash sandbox](/docs/en/sandboxing), so the current script's git calls skip some git features that can start a program named in the checkout's git settings. They don't skip them all. Don't count on the sandbox alone, and isolate sessions as [Harden your deployment](/docs/en/self-hosted-environments-deploy#harden-your-deployment) describes.

## Permissions and tool approval

A self-hosted session has no terminal attached, so an unanswered permission prompt stalls the turn until the user responds in the UI.

Anthropic's control plane sends each session's tool list and permission rules with the work payload. The default configuration pre-approves routine tool calls, including `Bash`. In Accept edits mode, Claude can also [make most file edits](/docs/en/permission-modes#switch-permission-modes) in most cloud sessions without asking. A call that nothing pre-approves prompts through the session UI.

### Pin a permission mode from your wrapper

> [!NOTE]
>
> Only pin auto mode on an environment whose session containers run with [default-deny network egress](/docs/en/self-hosted-environments-deploy#default-deny-egress) and the rest of the [hardening section](/docs/en/self-hosted-environments-deploy#harden-your-deployment) in place. Routine tool calls, including `Bash` network requests, run without a human in the loop both with the default pre-approved tool set and in auto mode, so the network boundary is what limits where those calls can reach.

To start sessions in [auto mode](/docs/en/permission-modes#eliminate-prompts-with-auto-mode) until claude.ai/code or another client sets a permission mode for them, pin it from your wrapper script or [`command` hook](#command). The runner invokes the wrapper with its own flags as arguments, and Claude Code applies the last `--permission-mode` on the command line, so append yours after `"$@"`:

```bash theme={null}
#!/bin/bash
# Forward the runner's flags first so this --permission-mode comes last and wins.
exec "$CLAUDE_RUNNER_CLAUDE_BIN" "$@" --permission-mode auto
```
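
One way to check the argument order before you deploy is a dry run that substitutes `/bin/echo` for the Claude Code binary. In this sketch, the `wrapper.sh` filename is an assumption, and `--permission-mode default` is only a stand-in for whatever flags the runner actually passes.

```bash theme={null}
#!/bin/bash
# Write the wrapper to a scratch directory (wrapper.sh is a hypothetical name).
dir="$(mktemp -d)"
cat > "$dir/wrapper.sh" <<'EOF'
#!/bin/bash
exec "$CLAUDE_RUNNER_CLAUDE_BIN" "$@" --permission-mode auto
EOF

# Replace the binary with echo so the final command line is printed instead of run.
# "--permission-mode default" is a stand-in for the runner's flags.
args="$(CLAUDE_RUNNER_CLAUDE_BIN=/bin/echo bash "$dir/wrapper.sh" --permission-mode default)"
echo "$args"
# Prints: --permission-mode default --permission-mode auto
```

The dry run confirms only that `auto` is the last mode on the command line, not how a session behaves.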

Once a client sets a mode, your appended mode no longer applies, even after the session restarts on the runner. For example, claude.ai/code sets one with the session's first message when its mode dropdown shows Auto or someone has picked a mode there.

In auto mode, a classifier model reviews actions before they run and blocks the ones it rejects. A call that a [deny rule](/docs/en/permissions#manage-permissions) blocks stays blocked in every mode.

### Pre-approve specific tools

To pre-approve specific tools, append `--allowed-tools` with your rules after `"$@"` in your wrapper script, for example `--allowed-tools "Bash(bazel *) Bash(yarn *) mcp__internal__*"`. List flags such as `--allowed-tools` and `--disallowed-tools` accumulate across occurrences rather than overriding each other, so your rules apply on top of any rules the control plane sends. To narrow the set, append `--disallowed-tools`, which denies tools even if another rule allows them.
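
A minimal sketch that combines both flags might write a wrapper like this one. The `STAGE_DIR` variable, the `wrapper.sh` filename, and the `Bash(yarn publish *)` deny rule are assumptions for illustration.

```bash theme={null}
#!/bin/bash
# STAGE_DIR is a hypothetical staging directory for your runner image build.
stage="${STAGE_DIR:-$(mktemp -d)}"
mkdir -p "$stage"

cat > "$stage/wrapper.sh" <<'EOF'
#!/bin/bash
# Quote each rule list so the shell doesn't expand the * characters as globs.
# The deny rule (an example) carves "yarn publish" out of the broader yarn rule.
exec "$CLAUDE_RUNNER_CLAUDE_BIN" "$@" \
  --allowed-tools "Bash(bazel *) Bash(yarn *) mcp__internal__*" \
  --disallowed-tools "Bash(yarn publish *)"
EOF

# Wrappers run as executable files on the runner host.
chmod +x "$stage/wrapper.sh"
echo "wrote $stage/wrapper.sh"
```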

### How each session's config is assembled

A self-hosted runner gives each session its own config directory, seeded from a snapshot of the host's `~/.claude/` that the runner captures once at startup. The `settings.json`, `CLAUDE.md`, hooks, agents, commands, and skills in your runner image apply to sessions as the user-level baseline. If you change config on a running host, the change takes effect only after you restart the runner.

Set `SELF_HOSTED_RUNNER_HOST_CONFIG_DIR` to seed from a different path, or point it at an empty directory to disable seeding.
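
As a sketch, a runner entrypoint could build a dedicated seed directory before the runner starts. The `SEED_DIR` variable and the `CLAUDE.md` contents are assumptions, and the runner's own start command is left out.

```bash theme={null}
#!/bin/bash
# SEED_DIR is a hypothetical override; the default is a fresh temporary directory.
seed="${SEED_DIR:-$(mktemp -d)}"
mkdir -p "$seed/hooks" "$seed/skills"

# Example user-level instructions for sessions on this runner.
cat > "$seed/CLAUDE.md" <<'EOF'
Run the project's tests before committing.
EOF

# Seed sessions from this directory instead of ~/.claude/.
export SELF_HOSTED_RUNNER_HOST_CONFIG_DIR="$seed"

# To disable seeding instead, point the variable at an empty directory:
#   export SELF_HOSTED_RUNNER_HOST_CONFIG_DIR="$(mktemp -d)"

# Start the runner after this point: it snapshots the directory once at startup.
```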

Sessions also read these settings files:

* **Project settings**: outside a [project](/docs/en/claude-projects#what-threads-pick-up-from-your-repositories) thread, a repository-committed `.claude/settings.json` layers on top of the user-level baseline. In a session with several repositories, [at most one repository's file takes effect](#repository-settings-in-sessions-with-several-repositories).
* **Managed settings**: sessions read [`managed-settings.json`](/docs/en/settings#where-settings-live) from the standard system path in your runner image. For whether its keys apply alongside [server-managed settings](/docs/en/server-managed-settings), see [how Claude Code combines managed sources](/docs/en/managed-settings#how-claude-code-combines-managed-sources).

For the order these sources apply in, see [settings precedence](/docs/en/settings#settings-precedence).

> [!NOTE]
>
> In a [PR Steward](/docs/en/pr-steward-setup#choose-the-environment-pr-steward-runs-in) session, Claude Code loads no `CLAUDE.md` or rules file from the runner. That covers your runner image and the repository's checkout. PR Steward reads the repository's instruction files [from its default branch](/docs/en/pr-steward-pull-requests#save-pr-steward-instructions-for-everyone-in-a-repository), so put what it should follow there.

When Anthropic's control plane supplies a session with [Claude Code hooks](/docs/en/hooks), the runner installs them alongside, not over, your own configuration. Requires Claude Code v2.1.229 or later; older runners ignore supplied hooks. The supplied hooks run `python3`, so install `python3` in your [runner image](/docs/en/self-hosted-environments-deploy#build-the-runner-image).

* **Where they land**: the runner writes each supplied hook script to a reserved `hooks/.ccr-launcher/` subdirectory of the session's config directory and registers the scripts in a separate settings file it passes to the session with `--settings`, leaving the seeded `settings.json` and your own scripts at `hooks/<name>` untouched. The runner recreates the reserved subdirectory for each session and doesn't seed host content at `~/.claude/hooks/.ccr-launcher/` into sessions.
* **Who authors them**: the control plane populates the scripts from fixed constants in its own deployment, never from per-session or third-party input.
* **What still governs them**: the [managed settings Claude Code applies](/docs/en/managed-settings#how-claude-code-combines-managed-sources). If you set [`disableAllHooks`](/docs/en/settings-reference#disableallhooks) there, the supplied hooks don't run. They also aren't among the categories [`allowManagedHooksOnly`](/docs/en/settings-reference#allowmanagedhooksonly) keeps loaded, so setting that key stops them too.
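
An image build step could catch two mistakes these rules allow: a missing `python3`, and your own files placed in the reserved directory, where they never reach a session. This is a rough sketch, and `check_hook_prereqs` is a hypothetical helper name.

```bash theme={null}
#!/bin/bash
# check_hook_prereqs (hypothetical helper) reports problems on stderr and
# returns non-zero if it finds any. The argument defaults to ~/.claude.
check_hook_prereqs() {
  local config_dir="${1:-$HOME/.claude}"
  local status=0

  # The supplied hooks run python3.
  if ! command -v python3 >/dev/null 2>&1; then
    echo "python3 is not on PATH" >&2
    status=1
  fi

  # The runner doesn't seed host content from the reserved subdirectory.
  if [ -e "$config_dir/hooks/.ccr-launcher" ]; then
    echo "move your files out of $config_dir/hooks/.ccr-launcher" >&2
    status=1
  fi

  return "$status"
}

check_hook_prereqs || echo "runner image needs changes for supplied hooks" >&2
```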

When a person starts their own session, Claude Code downloads the [skills enabled for their claude.ai account](/docs/en/skills#skills-in-cowork-and-cloud-sessions) into that session's config directory. A [cloud scheduled task](/docs/en/routines) run doesn't get its owner's skills, and a session that [sends model requests to Bedrock or Agent Platform](#send-model-requests-to-bedrock-or-agent-platform) doesn't download any. For a skill those sessions need, add it to your runner image or, outside a [project](/docs/en/claude-projects#what-threads-pick-up-from-your-repositories) thread, commit it to the repository's `.claude/skills/`.
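
A minimal sketch of adding a skill to the runner image, assuming your build copies a staging directory's `.claude/` to the runner user's `~/.claude/`. The `STAGE_DIR` variable, the `release-checklist` name, and the skill's contents are placeholders.

```bash theme={null}
#!/bin/bash
# STAGE_DIR is a hypothetical staging directory for your runner image build.
stage="${STAGE_DIR:-$(mktemp -d)}"

# Each skill is a directory containing a SKILL.md (release-checklist is a placeholder).
skill_dir="$stage/.claude/skills/release-checklist"
mkdir -p "$skill_dir"

cat > "$skill_dir/SKILL.md" <<'EOF'
---
name: release-checklist
description: Steps to follow before tagging a release.
---

Update the changelog, run the full test suite, then tag the release.
EOF

echo "wrote $skill_dir/SKILL.md"
```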

Outside [Claude Tag](https://claude.com/docs/claude-tag/overview) sessions, a session in a self-hosted environment runs with [auto memory](/docs/en/memory#auto-memory) off by default. For instructions that should carry across sessions, use the `CLAUDE.md` in your runner image or in the repository.

The runner's snapshot of the host's `~/.claude/` leaves out the `projects/` directory, which holds auto memory's default storage location. If you put memory files there, the runner doesn't seed them into sessions, and they don't turn auto memory on.

#### Seed from a Kubernetes ConfigMap or Secret

To seed sessions from a Kubernetes ConfigMap or Secret on Linux, mount it read-only at the runner's [host config directory](/docs/en/self-hosted-environments-reference#environment-variable-only-settings), `~/.claude` by default. You can also mount it at or below a Claude Code folder there, such as `hooks/` or `skills/`. Requires Claude Code v2.1.339 or later. For hook scripts, set `defaultMode: 0755` on the volume. Keep credentials out of the volume, because sessions can read its files.
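
As a sketch, this script writes a Deployment patch that mounts a ConfigMap of hook scripts read-only at `hooks/`. The `runner` container name, the `claude-hooks` ConfigMap name, the `/home/runner` home directory, and the `STAGE_DIR` variable are assumptions; substitute your own.

```bash theme={null}
#!/bin/bash
# STAGE_DIR is a hypothetical working directory for your manifests.
stage="${STAGE_DIR:-$(mktemp -d)}"
mkdir -p "$stage"

cat > "$stage/hooks-volume-patch.yaml" <<'EOF'
spec:
  template:
    spec:
      containers:
        - name: runner  # assumed container name
          volumeMounts:
            - name: claude-hooks
              mountPath: /home/runner/.claude/hooks  # assumed home directory
              readOnly: true
      volumes:
        - name: claude-hooks
          configMap:
            name: claude-hooks  # assumed ConfigMap name
            defaultMode: 0755  # makes the hook scripts executable
EOF

echo "wrote $stage/hooks-volume-patch.yaml"
```

You might create the ConfigMap with `kubectl create configmap claude-hooks --from-file=hooks/` and apply the patch with `kubectl patch deployment <name> --patch-file hooks-volume-patch.yaml`. Because the runner snapshots its config once at startup, later edits to the ConfigMap need a runner restart.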

> [!WARNING]
>
> Before you update to v2.1.339 or later, review any ConfigMap or Secret you mount at or below the host config directory. After you update, sessions use the settings, rules, hooks, and `env` in it. If your wrapper script or a hook copies or links files from the volume into a session's `CLAUDE_CONFIG_DIR`, have it add only the files missing there.
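
One way for a wrapper or hook to add only the missing files is to test each destination path before copying. In this sketch, `copy_missing` is a hypothetical helper, and it assumes filenames contain no newlines.

```bash theme={null}
#!/bin/bash
# copy_missing (hypothetical helper) copies files from $1 to $2 without
# overwriting anything that already exists in $2.
copy_missing() {
  local src="$1" dest="$2" rel

  # -L follows the symlinks Kubernetes creates for each key. The prune skips
  # the volume's internal entries, such as ..data, whose names start with "..".
  (cd "$src" && find -L . -name '..*' -prune -o -type f -print) |
    while IFS= read -r rel; do
      # Skip existing files and existing symlinks, including broken ones.
      if [ ! -e "$dest/$rel" ] && [ ! -L "$dest/$rel" ]; then
        mkdir -p "$(dirname "$dest/$rel")"
        cp -L "$src/$rel" "$dest/$rel"
      fi
    done
}
```

A wrapper could call `copy_missing "$HOME/.claude" "$CLAUDE_CONFIG_DIR"` before its `exec` line, assuming the volume is mounted at the default path.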

### Stop sessions that fail to fetch server-managed settings

To keep a session that fetches [server-managed settings](/docs/en/server-managed-settings) from starting when that fetch fails, set [`forceRemoteSettingsRefresh`](/docs/en/settings-reference#forceremotesettingsrefresh) to `true` in the [`managed-settings.json`](/docs/en/settings#where-settings-live) in your runner image. A reply from Anthropic's API that your organization has no server-managed settings counts as a successful fetch.

Before you add the key, check whether the environment runs Claude Tag channel sessions or sends model requests to Bedrock or Agent Platform:

* **Claude Tag channel sessions**: leave the key out on runners in an environment that an Owner [routes Claude Tag channels to](/docs/en/cloud-environments#set-the-environment-a-claude-tag-channel-uses). Anthropic's API refuses these sessions' request for server-managed settings, so with the key set they fail to start. Put their rules in the runner image's `managed-settings.json`, which [they still read](/docs/en/managed-settings#where-and-when-a-policy-applies). To use the key for your other sessions, run those in a separate environment.
* **Bedrock or Agent Platform**: sessions on these providers [don't fetch server-managed settings](#what-differs-from-sessions-on-the-anthropic-api), so they start whether or not you set the key. Enforce your rules from the same `managed-settings.json` instead.

This `managed-settings.json` sets the key:

```json managed-settings.json theme={null}
{
  "forceRemoteSettingsRefresh": true
}
```

Set the key in that file even if you also set it in the claude.ai admin console. A new session has no [cached copy](/docs/en/server-managed-settings#fetch-and-caching-behavior) of your server-managed settings, so a key set only in the console doesn't reach the session until a fetch succeeds. If the first fetch fails, the session runs without those settings until a later fetch succeeds.

To confirm that a failed settings fetch is why a session didn't start, look at [Claude Code's last output](#keep-stdin-and-file-descriptor-3-attached) in the session or the runner's log. It includes `Your organization requires remote managed settings to load, but they could not be loaded.`
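
If you save the runner's log to a file, a fixed-string search can make that check scriptable. This is a sketch: `settings_fetch_failed`, `RUNNER_LOG`, and the default path are assumptions, since where the log lands depends on your deployment.

```bash theme={null}
#!/bin/bash
# settings_fetch_failed (hypothetical helper) succeeds when the log file in $1
# contains the failed-fetch message. -F matches the text literally.
settings_fetch_failed() {
  grep -qF 'Your organization requires remote managed settings to load, but they could not be loaded.' "$1"
}

# RUNNER_LOG and its default path are assumptions.
log="${RUNNER_LOG:-/var/log/claude-runner.log}"
if [ -r "$log" ] && settings_fetch_failed "$log"; then
  echo "a session stopped because its settings fetch failed"
fi
```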

### Repository settings in sessions with several repositories

In a thread in a [project](/docs/en/claude-projects#what-threads-pick-up-from-your-repositories), no repository's `.claude/settings.json` takes effect as project settings and no repository's `.mcp.json` or skills load, wherever the thread starts. To give those threads a skill, add it to your runner image.

In any other session with several repositories, Claude Code reads project settings from the directory the session starts in, so at most one repository's `.claude/settings.json` takes effect as project settings. A hook defined in another repository's file doesn't run, a deny rule in it doesn't apply, and its `env` isn't set.

* **`--capacity 1`, the default, with the built-in checkout**: the session starts in the first repository in its list of repositories. That repository's `.claude/settings.json` takes effect as project settings and its [`.mcp.json`](#mcp-servers) loads, and the other repositories' don't.
* **A `--capacity` above one, or a [`checkout` hook](#checkout)**: the session starts in a per-session directory that contains the checkouts. No repository's `.claude/settings.json` takes effect as project settings, no repository's `.mcp.json` loads, and [`$CLAUDE_PROJECT_DIR`](/docs/en/hooks#reference-scripts-by-path) in a hook command is that directory, not a checkout.
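
These cases can be summarized as a small decision function. It's a sketch of the rules on this page for sessions with several repositories, not the runner's own logic; `project_settings_repo`, its arguments, and the repository names are hypothetical.

```bash theme={null}
#!/bin/bash
# project_settings_repo (hypothetical helper) prints which repository supplies
# project settings in a session with several repositories, or "none".
# Usage: project_settings_repo <project-thread: yes|no> <capacity> <checkout: builtin|hook> <repo>...
project_settings_repo() {
  local project_thread="$1" capacity="$2" checkout="$3"
  shift 3

  if [ "$project_thread" = "yes" ]; then
    echo "none"   # project threads load no repository's settings
  elif [ "$capacity" -eq 1 ] && [ "$checkout" = "builtin" ]; then
    echo "$1"     # the session starts in the first repository in the list
  else
    echo "none"   # the session starts in a per-session parent directory
  fi
}

project_settings_repo no 1 builtin api web   # Prints: api
project_settings_repo no 4 builtin api web   # Prints: none
```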

Each repository's `CLAUDE.md` loads wherever the session starts. Outside a project thread, its skills load too. The runner passes every repository to Claude Code as an [additional directory](/docs/en/permissions#additional-directories-grant-file-access-not-configuration). Outside a project thread, the `enabledPlugins` and `extraKnownMarketplaces` keys can also come from each repository's `.claude/settings.json`. If you start the runner with [`--trust-workspace false`](/docs/en/self-hosted-environments-reference#runner-cli-flags), Claude Code skips both keys. Skipping `enabledPlugins` requires Claude Code v2.1.323 or later.

### Apply a hook or rule across sessions

To run a hook or apply a permission rule whichever directory a session starts in, put it in `~/.claude/settings.json` on the runner host. The runner [seeds the host file into every session](#how-each-session’s-config-is-assembled).

In that file, write `Read` and `Edit` rule paths as `//` absolute or `~/` home-relative [patterns](/docs/en/permissions#read-and-edit). Other patterns anchor at the settings source or the current directory.
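
A minimal sketch of such a file, written to a staging directory that your image build copies to `~/.claude/`. The `STAGE_DIR` variable, the `/etc/runner-secrets` path, and the `check-bash.sh` hook script are assumptions.

```bash theme={null}
#!/bin/bash
# STAGE_DIR is a hypothetical staging directory for your runner image build.
stage="${STAGE_DIR:-$(mktemp -d)}"
mkdir -p "$stage/.claude"

# This replaces any settings.json already staged; merge by hand if you have one.
# The deny rules use // (absolute) and ~/ (home-relative) patterns.
# The secrets path and the hook script path are placeholders.
cat > "$stage/.claude/settings.json" <<'EOF'
{
  "permissions": {
    "deny": ["Read(//etc/runner-secrets/**)", "Edit(~/.ssh/**)"]
  },
  "hooks": {
    "PreToolUse": [
      {
        "matcher": "Bash",
        "hooks": [
          { "type": "command", "command": "/opt/runner/hooks/check-bash.sh" }
        ]
      }
    ]
  }
}
EOF
```

The hook command uses an absolute path rather than `$CLAUDE_PROJECT_DIR`, so it resolves the same way whichever directory the session starts in.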

### Repository-committed permission rules

Don't put a bare `"Edit"`, `"Write"`, or `"NotebookEdit"` entry in a repository-committed `permissions.allow`. A bare file-tool rule matches the tool regardless of path, granting writes anywhere on the host rather than only in the workspace, so the runner's write-scope confine guard flags the session. With [`--confine-repo-settings enforce`](/docs/en/self-hosted-environments-reference#runner-cli-flags), the runner refuses to spawn the session instead of logging and continuing. See the [hardening section](/docs/en/self-hosted-environments-deploy#harden-your-deployment).

How you write a file-tool rule depends on which settings file holds it:

* **Repository-committed settings**: scope the rule to the workspace, such as `"Edit(/**)"`. A single leading slash is relative to the project root.
* **`settings.json` on the runner host**: you can use a bare file-tool rule.
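
For the repository-committed case, a sketch of a workspace-scoped settings file might look like this. The `REPO_DIR` variable is an assumption that stands in for your repository's root.

```bash theme={null}
#!/bin/bash
# REPO_DIR is a hypothetical path to the repository root.
repo="${REPO_DIR:-$(mktemp -d)}"
mkdir -p "$repo/.claude"

# Create the file only if the repository doesn't have one yet.
if [ ! -e "$repo/.claude/settings.json" ]; then
  # "Edit(/**)" is anchored at the project root; a bare "Edit" would match any path.
  cat > "$repo/.claude/settings.json" <<'EOF'
{
  "permissions": {
    "allow": ["Edit(/**)"]
  }
}
EOF
fi
```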

A `defaultMode` of `auto` is honored only when it comes from the image-wide or user-level settings file, so a checked-out repository can't grant itself auto mode. For which modes cloud sessions accept and the full rule syntax, see [permission modes](/docs/en/permission-modes).

## What's next

* [Reference](/docs/en/self-hosted-environments-reference): every CLI flag, environment variable, and metric
* [Verify session identity](/docs/en/self-hosted-environments-identity): validate the session token from services outside the runner