# Deploy self-hosted environments to production
Source: https://code.claude.com/docs/en/self-hosted-environments-deploy

Run self-hosted runners in production: security hardening, network egress control, git credentials, Kubernetes and Compose recipes, and troubleshooting.

> [!NOTE]
>
> Self-hosted environments are in public beta on Team and Enterprise plans; [Availability and limitations](/docs/en/self-hosted-environments#availability-and-limitations) covers the enablement path. This page covers running the fleet in production; see the [quickstart](/docs/en/self-hosted-environments-quickstart) for your first runner and session.

A [self-hosted environment](/docs/en/self-hosted-environments) runs Claude Code [cloud sessions](/docs/en/claude-code-on-the-web) on runners you deploy inside your network. In production, those sessions execute model-directed code on behalf of everyone who can dispatch a session to the environment. This page is for the operator taking a working environment to production. It follows the deployment in order: what to lock down before connecting real systems, the egress the fleet needs, how sessions authenticate to your git host, the deployment recipes themselves, and what to check when sessions misbehave.

## Harden your deployment

A self-hosted runner executes arbitrary, model-directed code on your infrastructure on behalf of everyone who can dispatch a session to its environment. That's any member of your Anthropic organization, and anyone who can start a [Claude Tag](https://claude.com/docs/claude-tag/overview) channel session in a scope an Owner routed to the environment. Work through each item before you connect an environment to production systems:

* **Ephemeral, per-session containers**: run each runner process in a fresh container or VM that's destroyed when the process exits, with `--capacity 1` and the default `--drain-grace-sec 0` so each container serves exactly one session. At a higher capacity, or with a positive drain grace, one container serves multiple sessions from the same [locked owner](/docs/en/self-hosted-environments#key-concepts); see [Runner lifecycle](/docs/en/self-hosted-environments#runner-lifecycle). Don't reuse a filesystem between runner restarts, except in the deliberate [pre-warmed checkout](#reuse-a-pre-warmed-checkout) setup, and never across owners.
  * When the runner stops a session, it doesn't signal a process that outlived the shell command that started it, such as a service that daemonized. Destroying the container or VM ends that process.
* **No broad credentials in the image**: don't include long-lived SSH keys, cloud-provider credentials, or personal access tokens that grant more than a session needs. Mint credentials used during a session, such as push or API tokens, per session from your [wrapper script](/docs/en/self-hosted-environments-configuration#wrapper-scripts). The initial clone happens before the wrapper runs, so handle it with a [`checkout` lifecycle hook](/docs/en/self-hosted-environments-configuration#checkout), or with [`--use-anthropic-git-proxy`](#use-the-anthropic-git-proxy) when all of a session's repositories are on github.com. For both, see [Configure git](#configure-git).
* **Keep the host's GitHub credentials away from sessions**: Claude can use any GitHub credential a session can read, with whatever access that credential grants. Keep the runner host's own broadly scoped GitHub credentials out of anything a session can read. Such a credential can be a personal access token, the token `gh auth login` saves for your account, or a `GH_TOKEN` in the runner's environment.
  * **With [Anthropic-managed git](#use-the-anthropic-git-proxy)**: with such a credential, Claude reaches GitHub directly instead of through Anthropic-managed git.
  * **Without Anthropic-managed git**: a clone credential can stay in the image if you scope it as tightly as [Ship git config in your image](#ship-git-config-in-your-image) describes.
* **Keep the environment secret off session-running hosts**: the environment secret can register runners and pick up any session queued on the environment. Prefer [on-demand runners](/docs/en/self-hosted-environments-configuration#on-demand-runners) that start on a different host from the orchestrator that launches them, so the secret stays on the orchestrator host. On a fixed fleet, treat the environment-secret file as readable by every session and rotate the secret after any suspected session compromise.
  * **After a suspected compromise, first revoke the suspect session**: before you stop its runner or revoke the secret, select **Revoke token** in the session's menu on the **Activity** tab. No runner can then resume it.
  * **Then replace the secret**: have an [Owner](/docs/en/cloud-environments#organization-shared-environments) create a new secret and revoke the old one from the environment's **Configuration** tab, then roll out the new one. Anthropic refuses every orchestrator and runner that uses the old secret, including on-demand runners started from its [work orders](/docs/en/self-hosted-environments-configuration#on-demand-runners). Those runners exit, which interrupts their sessions.
* **Default-deny network egress**: restrict runner and session container outbound traffic at your own network boundary on every environment; [Default-deny egress](#default-deny-egress) covers what to allow and why.
* **Least-privilege host IAM**: the compute identity attached to the runner host, such as an instance profile or node service account, should grant only what the runner itself needs. Sessions should obtain their own credentials through your wrapper script rather than inheriting the host's.
* **Block the cloud metadata endpoint from sessions**: to keep sessions off the host identity, block their access to the cloud metadata endpoint. Subnet-level egress policies don't intercept link-local metadata traffic, so block it for the container itself with a mechanism that fits your platform:

  * IMDSv2 with a hop limit of one
  * GKE Workload Identity with metadata concealment
  * An explicit deny for `169.254.169.254` in the session container's network namespace

  The block applies to your wrapper script and lifecycle hooks too, since they share the container. Authenticate any token exchange with the [session JWT](/docs/en/self-hosted-environments-identity) against your own token service over allowlisted egress, or use a file-based web identity such as IAM Roles for Service Accounts (IRSA) on Amazon EKS.

  Behind a [self-hosted Agent Proxy](/docs/en/self-hosted-agent-proxy), a session JWT exchange needs a runner that [registers directly](/docs/en/self-hosted-agent-proxy-deploy#register-a-runner-directly-with-anthropic).
* **Per-runner filesystem isolation**: each runner process gets its own working directory that no other process on the host can read or write. Make `--hooks-dir`, the wrapper script, and the host's `~/.claude/` read-only to the session, either built into the image or mounted read-only.
* **Network isolation**: give each runner container its own network namespace, so it doesn't share the loopback address of the host or of other containers.
* **Dispatch has no per-environment access control**: any member of your Anthropic organization can dispatch a session to any of its environments. If an Owner [routes Claude Tag channels to the environment](/docs/en/cloud-environments#set-the-environment-a-claude-tag-channel-uses), anyone the [Claude Tag access setting](https://claude.com/docs/claude-tag/admins/restrict-access#restrict-who-can-use-claude) admits can start channel sessions that run there. By default that's anyone in the connected Slack workspace, with or without a Claude account.

  Treat every runner host as reachable for code execution by everyone who can dispatch to it, and place on a runner host only data and credentials that all of those people are allowed to read. [`--lock-to-account`](/docs/en/self-hosted-environments-reference#runner-cli-flags) bounds which account's sessions a given host executes, but it doesn't narrow who can dispatch into the environment.

  To make self-hosted environments the only picker option, an [Owner](/docs/en/cloud-environments#organization-shared-environments) can hide Anthropic-hosted environments for the whole organization from the [**Cloud environments** page](https://claude.ai/admin-settings/cloud-environments).
* **Enforce the repo-settings guard**: choose the guard mode with [`--confine-repo-settings`](/docs/en/self-hosted-environments-reference#runner-cli-flags). The default `warn` logs a violation and still spawns the session, `enforce` refuses the session, and `off` disables the scan. The runner scans each repository's committed settings for:

  * A grant that resolves outside that session's own workspace: an `additionalDirectories` entry, an `Edit`, `Write`, or `NotebookEdit` rule in `permissions.allow`, or a `sandbox.filesystem.allowWrite` or `allowRead` entry
  * A non-empty `env` block
  * An operator-posture override such as `sandbox.enabled: false`

  The guard runs regardless of [`--trust-workspace`](/docs/en/self-hosted-environments-reference#runner-cli-flags). It doesn't cover other repository configuration, such as hooks, `.mcp.json`, or Bash rules. See [Permissions and tool approval](/docs/en/self-hosted-environments-configuration#permissions-and-tool-approval) for where those grants belong.
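
Several checklist items can be combined in one launch command. This is a minimal sketch, assuming a Docker host and an image whose entrypoint is the runner process. The image name, network name, and every path are hypothetical, and the sketch leaves out how the runner receives its registration credentials and wrapper script setting.

```shell
# Start one throwaway runner container that serves a single session.
# Hypothetical: the image name, the network name, and all paths below.
# Assumption: the image's entrypoint is the runner, so trailing arguments are runner flags.
start_ephemeral_runner() {
  # --rm deletes the container and its filesystem when the runner exits.
  # A user-defined network gives the container its own network namespace.
  # :ro mounts keep hooks, the wrapper script, and ~/.claude read-only.
  docker run --rm \
    --network runner-egress \
    -v /srv/runner/hooks:/opt/runner/hooks:ro \
    -v /srv/runner/wrapper.sh:/opt/runner/wrapper.sh:ro \
    -v /srv/runner/claude:/home/runner/.claude:ro \
    registry.example.com/claude-runner:latest \
    --capacity 1 \
    --drain-grace-sec 0 \
    --hooks-dir /opt/runner/hooks \
    --confine-repo-settings enforce \
    "$@"
}
```

Any arguments you pass to the function are appended as extra runner flags. The Docker network alone doesn't restrict egress or block the metadata endpoint, so those controls still need their own rules.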

> [!NOTE]
>
> If your organization has [IP allowlisting](https://support.claude.com/en/articles/13200993-restrict-access-to-claude-with-ip-allowlisting) enabled, add the public egress addresses of your runners and session containers to the allowlist before you start them. If you run [on-demand runners](/docs/en/self-hosted-environments-configuration#on-demand-runners), add the orchestrator host's address too. With a [self-hosted Agent Proxy](/docs/en/self-hosted-agent-proxy), add the proxy's outbound address. Don't rely on the allowlist as a network control for runner or session traffic. Apply default-deny egress at your own network boundary instead.
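
The explicit-deny option for the metadata endpoint can be sketched as two hypothetical helpers: one adds the rule from the host, and one confirms it from inside the container. The sketch assumes a Linux host with `nsenter` and `iptables`, an image that includes `curl`, and a container without the `NET_ADMIN` capability, so the session can't remove the rule.

```shell
# Hypothetical helper, run on the host as root.
# $1: PID of a process inside the session container.
deny_metadata() {
  # Enter only the container's network namespace and reject metadata traffic.
  nsenter -t "$1" -n iptables -I OUTPUT -d 169.254.169.254/32 -j REJECT
}

# Hypothetical helper, run inside the container.
# Succeeds only when the metadata address gives no HTTP response at all.
metadata_blocked() {
  # Fail closed when curl is missing, since nothing was actually tested.
  command -v curl >/dev/null || return 2
  ! curl --noproxy '*' --silent --output /dev/null --max-time 2 \
    http://169.254.169.254/
}
```

Calling `metadata_blocked || exit 1` in the entrypoint before the runner starts keeps a container from serving a session while the rule is missing. The probe fits only the explicit deny: the other two options can still return an HTTP response.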

## Network requirements

The runner and the session children it spawns make outbound connections to the hosts below. Restrict session-container egress to these hosts and the specific internal services that sessions need to reach; [Default-deny egress](#default-deny-egress) covers how and why. Behind a [self-hosted Agent Proxy](/docs/en/self-hosted-agent-proxy), narrow it further to the [runner egress rule](/docs/en/self-hosted-agent-proxy-setup#apply-the-runner-egress-rule).

Without a self-hosted Agent Proxy, these hosts are required:

| Host | Port | Used for |
| :- | :- | :- |
| `api.anthropic.com` | 443, HTTPS; WSS for [Anthropic-managed git](#use-the-anthropic-git-proxy) | Runner control plane and session streaming, model inference, feature flags, product analytics, [JWKS](/docs/en/self-hosted-environments-identity) key fetches, commit signing, and Anthropic-managed git when `--use-anthropic-git-proxy` is set |
| Your git host, such as `github.com` or your GitHub Enterprise host | 443 or 22 | Cloning and pushing repositories on each git host the runner's sessions use. On a runner that uses [`--use-anthropic-git-proxy`](#use-the-anthropic-git-proxy), see [when the `github.com` path is still needed](#github-com-egress-with-the-anthropic-git-proxy). |

A runner that uses [`--use-anthropic-git-proxy`](#use-the-anthropic-git-proxy) routes its `github.com` git traffic through `api.anthropic.com`, so it doesn't need the git host path for `github.com`. It still needs that path if you set `--push-outcome-on-release` or push from a `post-session` hook.

Whether these hosts are needed depends on your configuration:

| Host | Port | When required |
| :- | :- | :- |
| `api.github.com` | 443 | With or without `--use-anthropic-git-proxy`, when the runner image includes the [GitHub CLI](#github-api-access-with-the-github-cli) and you give sessions a github.com credential, such as a `GH_TOKEN` |
| `downloads.claude.ai` | 443 | At install time, when you install or update Claude Code on the host with the native installer; the `install.sh` script itself is served from `claude.ai`. At session runtime, only when sessions install plugins from the official Anthropic marketplace. |
| `storage.googleapis.com` | 443 | At session runtime, for the plugin install counts and metadata shown in `/plugin`. |
| `code.claude.com` and `claude.com` | 443 | Documentation lookups by the built-in claude-code-guide agent and pre-approved WebFetch requests during sessions. Blocking these hosts only affects documentation lookups. |
| `*.frame.claudeusercontent.com` | 443 | Only when the [Artifact tool](/docs/en/artifacts#availability) is available for sessions in your organization; defaults vary by plan, per the availability table there. Set `CLAUDE_CODE_DISABLE_ARTIFACT=1` on the runner to keep the tool disabled regardless of the organization setting. |
| `registry.npmjs.org` | 443 | When a session installs a plugin, both for fetching npm-source plugin packages and for installing a plugin's Node.js dependencies, or when an `npx`-launched MCP server runs |
| An internal mirror of the package registries your builds use, or the registries themselves | 443, or your mirror's port | When sessions install dependencies to build or test your repositories |
| `http-intake.logs.us5.datadoghq.com` | 443 | Anthropic operational metrics. Only when `CLAUDE_CODE_BYOC_ENABLE_DATADOG=1` is set; off by default in self-hosted environments. |
| `browser-intake-us5-datadoghq.com` | 443 | Anthropic error-report uploads, sent only when [error reporting](/docs/en/data-usage#telemetry-services) is enabled for the session's account. Suppressed by `DISABLE_ERROR_REPORTING=1` or `DISABLE_TELEMETRY=1`. |
| Your cloud provider's endpoints for model requests, model lookups, and renewing credentials, such as `bedrock-runtime.us-east-1.amazonaws.com` or `aiplatform.googleapis.com` | 443 | Only when the runner [sends model requests to Amazon Bedrock or Google Cloud's Agent Platform](/docs/en/self-hosted-environments-configuration#send-model-requests-to-bedrock-or-agent-platform) |
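
The two tables above can be turned into an allowlist for your firewall tooling. In this minimal sketch, the function name and the feature keywords are hypothetical; the hostnames and `CLAUDE_CODE_BYOC_ENABLE_DATADOG` come from the tables. It assumes no self-hosted Agent Proxy and omits package mirrors and cloud provider endpoints, which depend on your setup.

```shell
# Hypothetical helper: print one allowed host per line.
# $1: your git host. Remaining arguments: hypothetical feature keywords.
egress_hosts() {
  git_host=$1
  shift
  echo api.anthropic.com
  echo "$git_host"
  for feature in "$@"; do
    case "$feature" in
      gh-cli) echo api.github.com ;;
      marketplace) echo downloads.claude.ai ;;
      plugin-metadata) echo storage.googleapis.com ;;
      docs) echo code.claude.com; echo claude.com ;;
      artifacts) echo '*.frame.claudeusercontent.com' ;;
      npm) echo registry.npmjs.org ;;
      error-reports) echo browser-intake-us5-datadoghq.com ;;
      *) echo "unknown feature: $feature" >&2; return 1 ;;
    esac
  done
  # Operational metrics are off unless this variable is set to 1.
  if [ "${CLAUDE_CODE_BYOC_ENABLE_DATADOG:-}" = 1 ]; then
    echo http-intake.logs.us5.datadoghq.com
  fi
}
```

For example, `egress_hosts github.com npm` prints `api.anthropic.com`, `github.com`, and `registry.npmjs.org` when the metrics variable is unset.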

You don't need to allowlist these hosts for runner or session traffic:

* **`statsig.anthropic.com`, `*.sentry.io`, `claude.ai`, and `platform.claude.com`**: these hosts appear in some older enterprise network checklists, but the runner doesn't reach them. Feature-flag fetches go to `api.anthropic.com`, and the runner authenticates with the environment secret rather than interactive OAuth.
* **`mcp-proxy.anthropic.com`**: self-hosted sessions don't use it. When connector delivery is enabled for your organization, your organization's claude.ai connectors reach sessions through `api.anthropic.com`. See [MCP servers](/docs/en/self-hosted-environments-configuration#mcp-servers).

These host-side flows do reach `claude.ai`, so run them from a host whose egress allows it rather than widening session-container egress:

* **The one-line installer**: fetches `install.sh` from `claude.ai` at install time.
* **Interactive `claude auth login`**: signs in through `claude.ai`, `claude.com`, and `platform.claude.com`. The [guided setup](/docs/en/self-hosted-environments-quickstart#run-the-guided-setup), `doctor`'s signed-in mode, and [CI dispatch](/docs/en/self-hosted-environments-testing#authenticate-from-ci) use it. For a claude.ai account, the browser you sign in with also loads scripts from `assets-proxy.anthropic.com` and browser checks from `hcaptcha.com`, `*.hcaptcha.com`, `captcha.claudeusercontent.com`, and `challenges.cloudflare.com`.

To complete `claude auth login` with single sign-on (SSO), also allow egress to `api.workos.com` and `sso.claude.com` from the machine where your browser runs. If the redirect URI or Assertion Consumer Service (ACS) URL in your identity provider's SSO settings for Claude is on `auth.workos.com`, allow that domain too.

### Default-deny egress

Deploy runner and session containers in a network segment or namespace whose outbound traffic is limited to the hosts in the [network requirements table](#network-requirements), your git host, and the specific internal services sessions need to reach. The product can't verify or enforce this, so apply it at your own network boundary on every environment. Session code is model-directed and can attempt connections to arbitrary hosts; default-deny egress at the network layer bounds where those attempts can land. This applies regardless of permission mode: the default pre-approved tool set already includes `Bash`, so shell egress runs without a prompt even without [auto mode](/docs/en/self-hosted-environments-configuration#permissions-and-tool-approval).

> [!NOTE]
>
> Behind a [self-hosted Agent Proxy](/docs/en/self-hosted-agent-proxy), replace that list of allowed hosts with the [runner egress rule](/docs/en/self-hosted-agent-proxy-setup#apply-the-runner-egress-rule).

For details on which telemetry each session emits and how to turn it off, see [Telemetry](/docs/en/self-hosted-environments-reference#telemetry).
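
Because the product can't verify default-deny egress, a smoke test run from inside a session container can catch a missing rule. This sketch assumes `curl` is in the image and no self-hosted Agent Proxy is in use. The function names are hypothetical, and `example.com` stands in for any host that isn't on your allowlist.

```shell
# Hypothetical helper: succeeds when an HTTPS request to $1 gets any response.
reachable() {
  curl --silent --output /dev/null --max-time 5 "https://$1/"
}

# Hypothetical helper: expects one required host open and one unlisted host closed.
check_default_deny() {
  rc=0
  if ! reachable api.anthropic.com; then
    echo "required host api.anthropic.com is unreachable" >&2
    rc=1
  fi
  # Assumption: example.com is not on your allowlist.
  if reachable example.com; then
    echo "unlisted host example.com is reachable" >&2
    rc=1
  fi
  return "$rc"
}
```

A passing result samples two hosts and doesn't prove the whole policy. A TLS-inspecting proxy that answers blocked requests with its own page would also count as reachable here.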

### Authenticate to an egress proxy

Some corporate egress proxies require a `Proxy-Authorization` header on every connection, and the token in that header often rotates too quickly to embed in the proxy URL you set in `HTTPS_PROXY`. Set `HTTPS_PROXY` or `HTTP_PROXY` to your proxy's URL as usual, then set `--proxy-authorization-command` or `--proxy-authorization-file` to tell the runner where to get the header value. Both flags require Claude Code v2.1.238 or later.

#### Choose where the `Proxy-Authorization` value comes from

Pick the flag that matches how you produce the `Proxy-Authorization` token:

* **[`--proxy-authorization-command <command>`](/docs/en/self-hosted-environments-reference#runner-cli-flags)**: choose this for a token you generate on demand. The runner runs the shell command and uses its trimmed stdout as the header value, for example `Bearer <token>`.
* **[`--proxy-authorization-file <path>`](/docs/en/self-hosted-environments-reference#runner-cli-flags)**: choose this for a token another process rotates in place. The runner reads the file and uses its trimmed contents as the header value.
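
With the file option, the rotating process should replace the file in one step so the runner never reads a half-written value. A minimal sketch, assuming your proxy expects a `Bearer` token and the rotator runs as the same user as the runner; the function name is hypothetical.

```shell
# Hypothetical helper: atomically replace the header file.
# $1: path passed to --proxy-authorization-file. $2: the new token.
write_proxy_header() {
  dest=$1
  token=$2
  # A temp file in the same directory makes mv a rename on one filesystem.
  tmp=$(mktemp "${dest}.XXXXXX") || return 1
  # Assumption: the proxy uses the Bearer scheme.
  if printf 'Bearer %s\n' "$token" > "$tmp" && mv -f "$tmp" "$dest"; then
    return 0
  fi
  rm -f "$tmp"
  return 1
}
```

The trailing newline is harmless because the runner trims the file's contents. `mktemp` creates the file readable only by its owner, so adjust ownership if a different user rotates the token.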

#### Configurations the runner refuses to start with

Each flag also has an environment variable form, listed beside it in the [runner CLI flags reference](/docs/en/self-hosted-environments-reference#runner-cli-flags). Before the runner contacts your proxy or the control plane, it checks the flags and their variables, and refuses to start in these cases:

* **Both flags set**: one flag plus the other flag's environment variable counts as setting both.
* **Either flag with `--nested-model-access`**: remove the proxy-authorization flag or turn off `--nested-model-access`.
* **Either flag with no proxy URL**: neither `HTTPS_PROXY` nor `HTTP_PROXY` holds an `http://` or `https://` URL. The runner reads both variables in upper or lower case, and doesn't consult `ALL_PROXY`.
* **Either flag passed to the orchestrator subcommand**: `self-hosted-runner orchestrator` doesn't accept the flags or their environment variables. Pass the flag to each runner the orchestrator starts instead.
* **Either flag with a self-hosted Agent Proxy URL**: `--agent-proxy-url` or its environment variable is set too. Behind an Agent Proxy, remove the proxy-authorization flag and give the runner a direct path to the Agent Proxy, as [Runner requirements behind the Agent Proxy](/docs/en/self-hosted-agent-proxy-setup#runner-requirements-behind-the-agent-proxy) describes.
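
The cases above can be approximated in a deploy-time check, so a bad combination fails in CI instead of at runner startup. This hypothetical helper is a sketch, not the runner's own validation: it inspects only command-line flags and ignores the flags' environment variable forms.

```shell
# Hypothetical helper: pass it the runner's planned arguments.
# Assumption: flags are written as "--flag value" or "--flag=value".
proxy_auth_preflight() {
  cmd=0
  file=0
  conflict=
  for arg in "$@"; do
    case "$arg" in
      --proxy-authorization-command|--proxy-authorization-command=*) cmd=1 ;;
      --proxy-authorization-file|--proxy-authorization-file=*) file=1 ;;
      --nested-model-access|orchestrator) conflict=$arg ;;
      --agent-proxy-url|--agent-proxy-url=*) conflict=--agent-proxy-url ;;
    esac
  done
  # Neither flag set: nothing to check.
  if [ $((cmd + file)) -eq 0 ]; then return 0; fi
  if [ $((cmd + file)) -eq 2 ]; then
    echo "both proxy-authorization flags are set" >&2
    return 1
  fi
  if [ -n "$conflict" ]; then
    echo "proxy-authorization flag conflicts with $conflict" >&2
    return 1
  fi
  # Accept either case of each variable; ALL_PROXY is deliberately ignored.
  for url in "${HTTPS_PROXY:-}" "${https_proxy:-}" "${HTTP_PROXY:-}" "${http_proxy:-}"; do
    case "$url" in http://*|https://*) return 0 ;; esac
  done
  echo "no http:// or https:// proxy URL is set" >&2
  return 1
}
```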

#### What the runner changes while a proxy-authorization flag is set

With either flag set, the runner starts a listener of its own and sends proxy traffic from itself, its lifecycle hooks, and its sessions through that listener. The listener adds the `Proxy-Authorization` header on the way to your proxy.

* **Listener**: the listener is a forward proxy on `127.0.0.1`. The runner starts the listener before registering with the control plane, and exits at startup if the listener can't start.
* **Proxy variables**: the runner rewrites whichever of `HTTPS_PROXY` and `HTTP_PROXY` you set so that it points at the listener. That rewritten value reaches the runner itself, its lifecycle hooks, and every session it runs.
* **Token rotation**: when you rotate the token, new connections carry the new one without a runner restart. For each connection the listener opens to your proxy, the runner runs your command or reads your file again and adds the result as the header. A connection that's already open stays usable with the old token until your proxy closes it or the runner exits.
* **Session environment**: a session reaches your proxy only through the listener. In each session's environment the runner removes `ALL_PROXY`, removes any spelling of `HTTPS_PROXY` or `HTTP_PROXY` that you didn't set, and pins `NO_PROXY` to the runner's own value.
* **Logs**: the runner never logs the header value.
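
To picture which proxy variables a session ends up with, the rules above can be modeled in a few lines. This is an illustration only, not the runner's code: the function name is hypothetical.

```shell
# Hypothetical model of the proxy variables a session receives.
# $1: the value that points at the runner's listener on 127.0.0.1.
session_proxy_env() {
  listener="$1"
  # Only the spellings exported to the runner survive, pointed at the listener.
  for name in HTTPS_PROXY https_proxy HTTP_PROXY http_proxy; do
    if printenv "$name" >/dev/null; then
      echo "$name=$listener"
    fi
  done
  # NO_PROXY keeps the runner's value. ALL_PROXY is never printed.
  if printenv NO_PROXY >/dev/null; then
    echo "NO_PROXY=$NO_PROXY"
  fi
}
```

With only `HTTPS_PROXY`, `ALL_PROXY`, and `NO_PROXY` exported, the model prints a rewritten `HTTPS_PROXY` and the unchanged `NO_PROXY`.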

## Configure git

The runner manages repository checkouts but doesn't configure git identity or credentials by default. You control the runner's image and process environment, so you control the git config. Choose one of two approaches:

* **Let the runner configure git**: start the runner with `--configure-git` to have it write the same identity and commit-signing config that Anthropic-hosted sessions use
* **Ship git config in your image**: set identity and push credentials yourself, for example to commit under your own bot identity

For repositories on github.com, you can also start the runner with [`--use-anthropic-git-proxy`](#use-the-anthropic-git-proxy), or set `CLAUDE_RUNNER_USE_GIT_PROXY=1`, to ask Anthropic to serve git for the runner's sessions.

Git version floors on the runner host:

* **Git 2.34 or later**: [`--configure-git`](#let-the-runner-configure-git) SSH commit signing
* **Git 2.32 or later**: [`--use-anthropic-git-proxy`](#use-the-anthropic-git-proxy)
* **Git 2.29 or later**: resuming sessions from branches pushed by [`--push-outcome-on-release`](/docs/en/self-hosted-environments-reference#runner-cli-flags)
* **Git 2.24**: sufficient if you omit all three and manage git identity yourself
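
The effective floor is the highest one among the flags you use. A minimal sketch of an image-build check, assuming the features are turned on with flags rather than environment variables; both function names are hypothetical.

```shell
# Hypothetical helper: print the minimum Git version for the given runner flags.
git_floor() {
  floor=24
  for arg in "$@"; do
    case "$arg" in
      --configure-git) need=34 ;;
      --use-anthropic-git-proxy) need=32 ;;
      --push-outcome-on-release) need=29 ;;
      *) need=24 ;;
    esac
    if [ "$need" -gt "$floor" ]; then floor=$need; fi
  done
  echo "2.$floor"
}

# Hypothetical helper: succeed when version $1 (such as 2.39.2) meets floor $2 (such as 2.34).
git_meets_floor() {
  have_major=${1%%.*}
  rest=${1#*.}
  have_minor=${rest%%.*}
  need_major=${2%%.*}
  need_minor=${2#*.}
  [ "$have_major" -gt "$need_major" ] ||
    { [ "$have_major" -eq "$need_major" ] && [ "$have_minor" -ge "$need_minor" ]; }
}
```

For example, `git_meets_floor "$(git --version | awk '{print $3}')" "$(git_floor --configure-git)"` succeeds only on Git 2.34 or later.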

> [!NOTE]
>
> Behind a self-hosted Agent Proxy, see the git version in [Runner requirements behind the Agent Proxy](/docs/en/self-hosted-agent-proxy-setup#runner-requirements-behind-the-agent-proxy). Unless the runner uses Anthropic-managed git or a [`checkout` hook](/docs/en/self-hosted-environments-configuration#checkout), its HTTPS clone goes through the Agent Proxy without the machine's own git sign-in. Save that credential in a [Claude Tag bundle](/docs/en/self-hosted-agent-proxy-setup#hosts-that-sessions-reach-through-the-agent-proxy) instead. For the runner's pushes and its lifecycle hooks' clones and pushes, see [Runner traffic that skips the Agent Proxy](/docs/en/self-hosted-agent-proxy-deploy#runner-traffic-that-skips-the-agent-proxy).

### Let the runner configure git

Start the runner with `--configure-git`, or set `SELF_HOSTED_RUNNER_CONFIGURE_GIT=1`, to have it write global git config at startup:

* `user.name = Claude` and `user.email = noreply@anthropic.com`, matching Anthropic-hosted sessions
* SSH-format commit and tag signing, routed through a runner-managed shim that signs each commit via Anthropic's signing service using the session's own credentials. Signatures are verifiable on GitHub against Anthropic's published SSH signing key.
* `push.negotiate = true`, so git asks your git host which commits it already has before packing a push. Requires Claude Code v2.1.257 or later.
* `core.hooksPath` pointing at a runner-managed hooks directory. Its `commit-msg` and `prepare-commit-msg` hooks add a `Co-authored-by:` trailer for the session's creator to each commit. The trailer is built from the email in [`CCR_SESSION_ACCOUNT_EMAIL`](/docs/en/self-hosted-environments-configuration#wrapper-scripts) and omitted when that variable is unset. If your image already sets `core.hooksPath` and the runner doesn't use [Anthropic-managed git](#use-the-anthropic-git-proxy), the runner keeps your setting, skips installing these hooks, and prints a `[runner:git]` warning.

Commit signing requires Git 2.34 or later; the runner checks at startup and exits with an error if your version is older. `--configure-git` doesn't configure push credentials, which you still provide in the image.
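
To confirm the flag took effect, you can read the global config back as the runner's user after startup. In this sketch the function name is hypothetical; the values come from the list above.

```shell
# Hypothetical helper: compare global git config with the expected values.
check_configure_git() {
  rc=0
  while IFS='=' read -r key want; do
    # git config exits non-zero when the key is unset.
    got=$(git config --global --get "$key") || got=''
    if [ "$got" != "$want" ]; then
      echo "$key: expected '$want', found '$got'" >&2
      rc=1
    fi
  # push.negotiate needs Claude Code v2.1.257 or later.
  done <<'EOF'
user.name=Claude
user.email=noreply@anthropic.com
push.negotiate=true
EOF
  return "$rc"
}
```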

On a runner on v2.1.280 or later, commits you make from a `checkout` or `post-session` lifecycle hook are signed as the session too, without the `Co-authored-by:` trailer. [Git configuration inside lifecycle hooks](/docs/en/self-hosted-environments-configuration#git-configuration-inside-lifecycle-hooks) describes the git settings the runner fixes inside those hooks.

> [!NOTE]
>
> With or without `--configure-git`, Claude Code instructs Claude to end its commit messages with a `Claude-Session: <url>` trailer. To turn off that trailer instruction, set [`attribution.sessionUrl`](/docs/en/settings-reference#attribution-sessionurl) to `false` in the runner host's [`~/.claude/settings.json`](/docs/en/self-hosted-environments-configuration#how-each-session’s-config-is-assembled), then restart the runner.
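
A minimal sketch of that setting for an image with no settings file yet, assuming the dotted name `attribution.sessionUrl` maps to nested JSON keys. The function name is hypothetical.

```shell
# Hypothetical helper: create a settings file that turns off the trailer instruction.
# $1 (optional): settings path, by default ~/.claude/settings.json.
disable_session_trailer() {
  settings=${1:-$HOME/.claude/settings.json}
  # Refuse to overwrite existing settings; merge the key by hand instead.
  if [ -e "$settings" ]; then
    echo "$settings already exists" >&2
    return 1
  fi
  mkdir -p "$(dirname "$settings")" || return 1
  # Assumption: the dotted setting name maps to nested JSON objects.
  cat > "$settings" <<'EOF'
{
  "attribution": {
    "sessionUrl": false
  }
}
EOF
}
```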

### Ship git config in your image

Git identity is required for any commit. Set it system-wide in your Dockerfile so the config applies regardless of which user the runner process runs as:

```dockerfile
# --system applies the identity to every user in the image
RUN git config --system user.name "Claude" && \
    git config --system user.email "noreply@anthropic.com"
```

Without an identity, `git commit` fails with `Please tell me who you are` and sessions can't make progress. You can use your own bot identity instead; the runner doesn't override these values.

Don't bake long-lived or broadly scoped push credentials into a shared runner image: a credential in the image is available to every session the image runs, whoever started it. Instead, have your [wrapper script](/docs/en/self-hosted-environments-configuration#wrapper-scripts) exchange the session JWT with your own token service for a short-lived, least-scoped token [based on the session's creator](/docs/en/self-hosted-environments-configuration#provision-credentials-scoped-to-the-session-creator). Pair it with an [ephemeral per-session container](#harden-your-deployment), which requires `--capacity 1`.
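
The exchange step in a wrapper script could look like the following sketch. The function name and token service URL are hypothetical, and it assumes your service accepts the JWT as a bearer token on a `POST` and returns the new token as plain text. How the wrapper obtains the session JWT isn't shown, and `-H @-` needs curl 7.55 or later.

```shell
# Hypothetical helper: trade the session JWT for a short-lived git token.
# $1: the session JWT. $2: your token service URL (hypothetical endpoint).
exchange_session_jwt() {
  # -H @- reads the header from stdin, keeping the JWT off curl's command line.
  # Assumption: the response body is the token in plain text.
  printf 'Authorization: Bearer %s\n' "$1" |
    curl --fail --silent --show-error --max-time 10 -X POST -H @- "$2"
}
```

A wrapper might then run `GH_TOKEN=$(exchange_session_jwt "$jwt" https://tokens.example.com/git) || exit 1` and export the result. The scoping decision belongs in the token service, which should verify the JWT before minting anything.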

> [!NOTE]
>
> Behind a self-hosted Agent Proxy, a session JWT exchange needs a runner that [registers directly](/docs/en/self-hosted-agent-proxy-deploy#register-a-runner-directly-with-anthropic).

If you must configure push credentials at the image level, for example for a read-only deploy key, scope them as tightly as your git host allows:

* An SSH deploy key limited to one repository with a `url.<base>.insteadOf` rewrite
* A `credential.helper` that returns a minimally scoped token
* `GIT_SSH_COMMAND` pointing at a narrowly scoped key
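
The first and third options work together: the rewrite sends one repository's HTTPS URL over SSH, and `GIT_SSH_COMMAND` selects the deploy key. A minimal sketch, assuming a repository on github.com; the function names, repository, and paths are hypothetical.

```shell
# Hypothetical helper: rewrite one repository's HTTPS URL to SSH.
# $1: git config file (for example /etc/gitconfig). $2: owner/repo.
rewrite_repo_to_ssh() {
  git config --file "$1" \
    "url.git@github.com:$2.insteadOf" "https://github.com/$2"
}

# Hypothetical helper: print a GIT_SSH_COMMAND value that selects one key.
# $1: deploy key path. $2: pre-populated known_hosts path.
deploy_key_ssh_command() {
  echo "ssh -i $1 -o IdentitiesOnly=yes -o UserKnownHostsFile=$2"
}
```

For example, run `rewrite_repo_to_ssh /etc/gitconfig acme/app` at build time and set `GIT_SSH_COMMAND` to the second helper's output. `insteadOf` matches by prefix, so `acme/app-docs` would be rewritten too; the deploy key's own scope is what limits access.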

Whichever mechanism you configure must work without a prompt, because the runner's built-in clone and fetch disable the prompts that git, SSH, and Git Credential Manager would otherwise show:

* The runner sets `GIT_TERMINAL_PROMPT=0`, so git doesn't ask for a username or password.
* The runner runs SSH with `BatchMode=yes`, appended to your `GIT_SSH_COMMAND` if you set one, so SSH doesn't ask for a passphrase or host confirmation.
* The runner sets `GCM_INTERACTIVE=never`, so Git Credential Manager doesn't open a sign-in dialog. Before v2.1.229, repository preparation could hang on a Git Credential Manager prompt.
* The runner clears `core.askPass`, so if you use an askpass helper, set it through the `GIT_ASKPASS` environment variable instead.
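
You can approximate those four settings to test a credential before deploying the image. This hypothetical helper is a sketch based on the list above, not the runner's exact invocation; run it in the image as the runner's user.

```shell
# Hypothetical helper: contact remote $1 with prompts disabled.
# Assumption: this mirrors the runner's settings closely enough for a smoke test.
noninteractive_ls_remote() {
  # An empty core.askPass clears any configured value; GIT_ASKPASS still applies.
  GIT_TERMINAL_PROMPT=0 \
  GCM_INTERACTIVE=never \
  GIT_SSH_COMMAND="${GIT_SSH_COMMAND:-ssh} -o BatchMode=yes" \
    git -c core.askPass= ls-remote --exit-code "$1" HEAD
}
```

A non-zero exit suggests the runner's clone would fail too. The check covers read access only, not pushes.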

The runner doesn't pass these prompt settings into the session's environment.

If your git host rejects the credential, or you didn't configure one, the runner retries a few times. It then fails repository preparation when the repository is the one the session pushes results to. For a repository the session only reads from, [Troubleshooting](#troubleshooting) covers when the runner skips it instead.

Keep any program you name in `GIT_SSH_COMMAND` or `GIT_ASKPASS` where sessions can't write to it, the way the [hardening checklist](#harden-your-deployment) asks for the hooks directory and the wrapper script. The same goes for any key or file on that program's command line. The runner's own git runs that program when it clones or fetches.
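
A minimal sketch of an askpass helper installed at image build time. The function name and paths are hypothetical, and the `x-access-token` username is an assumption that suits GitHub App installation tokens; other hosts may expect a different value.

```shell
# Hypothetical helper: write an askpass program to $1 that reads its token from $2.
install_askpass() {
  dest=$1
  token_file=$2
  # Git passes its prompt text as the program's first argument.
  # Assumption: the git host accepts x-access-token as the username.
  cat > "$dest" <<EOF
#!/bin/sh
case "\$1" in
  Username*) echo "x-access-token" ;;
  Password*) cat "$token_file" ;;
  *) exit 1 ;;
esac
EOF
  # Read and execute only; run this as root so sessions don't own the file.
  chmod 0555 "$dest"
}
```

Point `GIT_ASKPASS` at the installed path in the runner's environment. File mode alone isn't enough if the session's user owns the file or its directory, so keep both owned by another user or mounted read-only.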

If checkout directories are owned by a UID other than the one the runner process runs as, git refuses to operate on them; add `safe.directory`:

```dockerfile
# '*' turns off git's directory ownership check for every repository
RUN git config --system --add safe.directory '*'
```

### Use the Anthropic git proxy

With the Anthropic git proxy, also called Anthropic-managed git, the runner image needs no SSH keys, credential helper, `.netrc`, or other git credentials for the session itself. Instead, the runner asks Anthropic to serve git for its sessions. For a user's session that Anthropic serves, the runner's clone and the session's own fetches and pushes go through Anthropic, which uses the GitHub OAuth token stored for the session's creator. [How Anthropic serves git for a session](#how-anthropic-serves-git-for-a-session) covers bot and agent sessions.

A runner that reaches your git host with its own credentials doesn't need the git proxy, and its git works with any git host.

In exchange for keeping session credentials out of the image, the git proxy limits what the runner supports and changes what it needs:

* **github.com only**: Anthropic serves a session only when all of its repositories are on github.com, and the git proxy doesn't support GitHub Enterprise Server yet. On a runner with the git proxy, a session with a repository on another git host [fails to start](#when-anthropic-doesnt-serve-a-session).
* **Credentials for the session's repositories only**: Anthropic supplies git credentials for the repositories that are part of the session, not for other repositories on the same git host. A private submodule, a dependency that your package manager fetches with git, or a plugin marketplace in another repository gets no credential from Anthropic. Ask the people who create sessions to [add every repository](/docs/en/web-quickstart#start-a-task) a session needs when they create it.

  Each run of a [cloud scheduled task](/docs/en/routines) is a session with the task's repositories, so ask each task's owner to [add every repository its runs need](/docs/en/routines#edit-and-control-routines).
* **Branch pushes only**: a push that deletes a branch fails, and so does a push to any other kind of ref, such as a tag. For which branches a push can update, see [GitHub proxy](/docs/en/cloud-environments#github-proxy).
* **Connected GitHub accounts**: ask each person who creates user sessions with a repository to [connect GitHub](/docs/en/web-quickstart#connect-github). Without their own connection, those sessions [don't start](#creator-has-no-github-connection).
* **`--capacity 1`**: the git proxy requires one session per runner process, so run more replicas for parallelism. [Turn the Anthropic git proxy on](#turn-the-anthropic-git-proxy-on) lists the requirements.
* **Replaced global git config**: the runner [deletes and replaces the global git config](#git-proxy-replaces-global-git-config) of the user it runs as. Run it as a dedicated user or in a container.
* **Host credentials for host pushes**: the runner's [`--push-outcome-on-release`](/docs/en/self-hosted-environments-reference#runner-cli-flags) push and any push your [`post-session` hook](/docs/en/self-hosted-environments-configuration#post-session) makes still use the runner host's own git credentials and its [network path to `github.com`](#github-com-egress-with-the-anthropic-git-proxy). Keep those credentials out of the [global git config](#git-proxy-replaces-global-git-config), and see [Ship git config in your image](#ship-git-config-in-your-image) for ways to supply them.
* **Per-session decision**: Anthropic decides for each session on the runner whether to serve its git, and a session it doesn't serve fails to start. [When sessions fail to start on a runner with the git proxy](#when-anthropic-doesnt-serve-a-session) covers the causes.
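
Submodules are an easy case to audit against the first two limits. This sketch sorts the URLs in a `.gitmodules` file by host. The function name and output labels are hypothetical, it assumes unquoted `url = ...` lines, and it doesn't find git dependencies that a package manager fetches.

```shell
# Hypothetical helper: label each submodule URL in the .gitmodules file $1.
# Assumption: each URL sits on its own unquoted "url = ..." line.
classify_submodules() {
  sed -n 's/^[[:space:]]*url[[:space:]]*=[[:space:]]*//p' "$1" |
    while IFS= read -r url; do
      case "$url" in
        https://github.com/*|git@github.com:*|ssh://git@github.com/*)
          echo "github $url" ;;
        ./*|../*)
          # Git resolves relative URLs against the parent repository's remote.
          echo "relative $url" ;;
        *)
          echo "other $url" ;;
      esac
    done
}
```

Private repositories labeled `github` or `relative` are candidates to add to the session. A repository labeled `other` gets no credential from Anthropic, and adding it to the session keeps the session from starting.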

> [!WARNING]
>
> With `--use-anthropic-git-proxy` set, the runner deletes and replaces the global git config of the user it runs as, and keeps no backup. It does this at startup and before each session. A login or credential helper you kept there is lost. Settings that [`--configure-git`](#let-the-runner-configure-git) writes survive. Run the runner as a dedicated user or in a container, never as your own user.
>
> The global git config covers three locations: `~/.gitconfig`, the file that `GIT_CONFIG_GLOBAL` names if you set it, and the whole `$XDG_CONFIG_HOME/git` directory, by default `~/.config/git`.

Keep git settings that aren't secret, such as identity and `safe.directory`, in the system git configuration.
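
To see what the runner would delete, you can list those locations first. This is a minimal sketch, assuming you run it as the runner's user with the runner's environment. `list_global_git_config` is a hypothetical helper name, not a Claude Code command:

```bash theme={null}
# Hypothetical helper: print each global git config location that exists.
list_global_git_config() {
  for entry in "$HOME/.gitconfig" "${GIT_CONFIG_GLOBAL:-}" "${XDG_CONFIG_HOME:-$HOME/.config}/git"; do
    # Skip GIT_CONFIG_GLOBAL when it's unset, and any path that doesn't exist.
    if [ -n "$entry" ] && [ -e "$entry" ]; then
      printf '%s\n' "$entry"
    fi
  done
}

list_global_git_config
```

Copy anything you still need out of the listed paths before you start the runner with the flag.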

#### Turn the Anthropic git proxy on

Before you start the runner with `--use-anthropic-git-proxy`, confirm that the runner host meets each of these requirements. The runner refuses to start when the capacity or git requirement is unmet:

* **Claude Code v2.1.267 or later**
* **`--capacity 1`, the default**: each runner process handles one session at a time, so run more replicas for parallelism.
* **Git 2.32 or later**: older git ignores the per-session git configuration that the runner sets up for the git proxy.
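
The two version requirements can be checked before startup with a sketch like this one. It assumes a `sort` that supports `-V`, that `git --version` prints the number as its third word, and that `claude --version` prints the number as its first word. Both function names are hypothetical:

```bash theme={null}
# Hypothetical helper: succeed when version $1 is at least version $2.
version_at_least() {
  [ "$(printf '%s\n%s\n' "$2" "$1" | sort -V | head -n 1)" = "$2" ]
}

# Hypothetical helper: report each version requirement the host doesn't meet.
check_git_proxy_versions() {
  git_version=$(git --version | awk '{print $3}')       # assumes "git version X.Y.Z"
  claude_version=$(claude --version | awk '{print $1}') # assumes the number comes first
  rc=0
  version_at_least "$git_version" 2.32 ||
    { echo "git $git_version is older than 2.32" >&2; rc=1; }
  version_at_least "$claude_version" 2.1.267 ||
    { echo "Claude Code $claude_version is older than 2.1.267" >&2; rc=1; }
  return "$rc"
}
```

Run `check_git_proxy_versions` inside the runner image. It doesn't check `--capacity`, which you set on the runner's command.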

> [!WARNING]
>
> The [Kubernetes](#kubernetes) and [Docker Compose](#docker-compose) recipes on this page use `--capacity 4`. If you add `--use-anthropic-git-proxy` or `CLAUDE_RUNNER_USE_GIT_PROXY=1` to one of them without changing the capacity to `1`, the runner exits at startup every time your orchestrator restarts it. Set `--capacity 1` and run more replicas for parallelism. [When the runner exits](#when-the-runner-exits) shows the line the runner prints.

To turn the git proxy on, add `--use-anthropic-git-proxy` to the runner's command, or set `CLAUDE_RUNNER_USE_GIT_PROXY=1` in the runner's environment.

This command, run in a shell on the runner host, starts the [quickstart](/docs/en/self-hosted-environments-quickstart#set-up-manually)'s runner, locked to your account, with the git proxy on:

```bash theme={null}
claude self-hosted-runner --environment-secret-file '/etc/claude/environment-secret' --base-dir '<writable-dir>' --lock-to-account '<your-email>' --use-anthropic-git-proxy
```

At startup, the runner prints `Registering as opted in to Anthropic-managed git (--use-anthropic-git-proxy)`. Anthropic then decides for each session on that runner whether to serve its git. For each session it serves, the runner logs a `[runner:session]` line containing `governed git ACTIVE`. If a session fails to start instead, see [When sessions fail to start on a runner with the git proxy](#when-anthropic-doesnt-serve-a-session).

#### How Anthropic serves git for a session

For a session that Anthropic serves, the runner's clone and the session's own fetches and pushes go through Anthropic, authenticated with the session's own short-lived token:

* **User sessions**: Anthropic uses the GitHub OAuth token stored for the session's creator.
* **Bot and agent sessions**: Anthropic uses your organization's GitHub App installation token.
* **URL rewrites**: `--git-host-rewrite` and `--git-ssh-rewrite` have no effect on a repository that the git proxy serves.

#### When sessions fail to start on a runner with the git proxy

On a runner started with `--use-anthropic-git-proxy`, a session fails to start when Anthropic doesn't serve its git. Look in the runner's log for a git error that names an `api.anthropic.com` address containing `/git_proxy/`.

For each session, a runner on Claude Code v2.1.267 or later also logs one of two lines. When Anthropic serves the session's git, it logs a `[runner:session]` line containing `governed git ACTIVE`. When Anthropic doesn't, it logs one `[runner:warn]` line containing `the server withheld Anthropic-managed git for this session`. Match what you see in the log to one of these cases:

* **Neither `governed git ACTIVE` nor the `withheld` line**: if the runner is older than Claude Code v2.1.267, update the runner by following [Pin the version](#pin-the-version).
* **The `withheld` line**: Anthropic didn't serve the session. A runner that worked with the git proxy before can fail this way with no change on your side.
  * **A repository isn't on github.com**: a session with even one repository on another git host, such as GitHub Enterprise Server, isn't served, including its github.com repositories. [Turn the Anthropic git proxy off](#turn-the-anthropic-git-proxy-off) for that environment's runners.
  * **Every repository is on github.com**: report the failure to [your Anthropic account team](#report-an-issue) with the session ID from the `withheld` line. Anthropic records the reason on its side.
* **A line containing `remote: access denied by the git proxy`**: a session that Anthropic serves can still be refused, for example when organization policy denies git access for the session, or the session isn't authorized for the repository. The rest of that line says why.
* **`GitHub authentication required`**: this appears when the session's creator has no working GitHub connection on claude.ai. The session's clone fails, and the git error contains `GitHub authentication required. Please reconnect your GitHub account.` Ask that person to connect or reconnect GitHub in their claude.ai settings.

After you fix the cause, restart the runners that failed the sessions, then have each creator send a message in their session or an Owner select **Retry**.
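
The cases above can be sketched as a search over a saved runner log. This sketch assumes the file covers one session. The helper name and its summary messages are hypothetical, and only the search strings come from the runner's log:

```bash theme={null}
# Hypothetical helper: summarize which git proxy case a log file matches.
# Refusals are checked first, because a served session also logs "governed git ACTIVE".
diagnose_git_proxy_log() {
  if grep -qF 'GitHub authentication required' "$1"; then
    echo "creator must connect or reconnect GitHub"
  elif grep -qF 'remote: access denied by the git proxy' "$1"; then
    echo "served but refused: read the rest of that line"
  elif grep -qF 'the server withheld Anthropic-managed git for this session' "$1"; then
    echo "withheld: check that every repository is on github.com"
  elif grep -qF 'governed git ACTIVE' "$1"; then
    echo "served"
  else
    echo "no git proxy line: check the Claude Code version"
  fi
}
```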

#### Turn the Anthropic git proxy off

If sessions in an environment use a repository on a git host other than github.com, such as GitHub Enterprise Server, turn `--use-anthropic-git-proxy` off for that environment's runners.

**1. Remove the flag**

Remove `--use-anthropic-git-proxy` from the runner's command. If you set `CLAUDE_RUNNER_USE_GIT_PROXY` in the runner's environment, such as a pod spec or a Compose file, remove it there. In a shell, unset it:

```bash theme={null}
unset CLAUDE_RUNNER_USE_GIT_PROXY
```

**2. Give the runner git credentials**

Provide credentials that work without a prompt for every git host the runners' sessions use, github.com included. Any credential that was in the runner user's global git config is gone, because the runner deleted that config while `--use-anthropic-git-proxy` was set. [Ship credentials in your image](#ship-git-config-in-your-image) or use a [`checkout` lifecycle hook](/docs/en/self-hosted-environments-configuration#checkout).

To keep credentials in the [global git config](#git-proxy-replaces-global-git-config) instead, [stop the runners](#shutdown-timing) first, because a runner started with the flag rewrites it before each session. Then delete `$XDG_CONFIG_HOME/git`, by default `~/.config/git`, and replace `~/.gitconfig`, or the file that `GIT_CONFIG_GLOBAL` names, with your own.
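
A minimal sketch of that replacement, assuming the runners are already stopped, you run it as the runner's user, and your own config file is stored outside the directory being deleted. `restore_global_git_config` is a hypothetical helper name:

```bash theme={null}
# Hypothetical helper: replace the global git config with the file in $1.
restore_global_git_config() {
  [ -r "$1" ] || { echo "can't read $1" >&2; return 1; }
  dest=${GIT_CONFIG_GLOBAL:-$HOME/.gitconfig}
  # Delete the XDG git directory first, then put your file in place.
  rm -rf -- "${XDG_CONFIG_HOME:-$HOME/.config}/git"
  mkdir -p -- "$(dirname -- "$dest")"
  # Mode 600 because the file may hold credentials.
  install -m 600 "$1" "$dest"
}
```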

**3. Open the network path**

Allow the runner to reach each git host the runners' sessions use on port 443 or 22. See the git host row in [Network requirements](#network-requirements).

**4. Restart the runners**

Restart the runners so that they register without the git proxy. Then start each failed session again.

#### GitHub API access without the GitHub CLI

If your runner image doesn't include the GitHub CLI, Claude Code can provide a built-in `gh`, so Claude can still open pull requests, comment, and read CI results. The built-in `gh` is for runners that use Anthropic-managed git. It supports one command, `gh api`, which calls GitHub's REST API, and it requires Claude Code v2.1.287 or later in the runner image.

This command opens a pull request in place of `gh pr create`. The built-in `gh` fills in `{owner}` and `{repo}` for the current repository:

```bash theme={null}
gh api repos/{owner}/{repo}/pulls -f title='Fix' -f head='my-branch' -f base='main'
```

* **Credentials**: the built-in `gh` sends its REST requests through Anthropic-managed git, which supplies the GitHub credential on Anthropic's side, so the image needs no GitHub token for it.
* **Which sessions get it**: Anthropic decides per session whether Anthropic-managed git serves the session's `gh`. When it does, the `[runner:session] governed git ACTIVE` line that the runner logs for the session shows `gh_path_shim=true`. When it doesn't, the session has no `gh`.
* **`jq`**: install `jq` in the image if you want `--jq` to work.
* **[`CLAUDE_CODE_DISABLE_NONESSENTIAL_TRAFFIC`](/docs/en/env-vars)**: if the session environment sets it, Claude Code doesn't provide the built-in `gh`, and the session has no `gh`.
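
Commenting and reading CI results also go through `gh api`. This sketch uses GitHub's issue comments and check runs REST endpoints, and assumes the built-in `gh` forwards both the way it forwards the pull request call. The function names are hypothetical, and the second one needs `jq` in the image:

```bash theme={null}
# Hypothetical helper: comment on pull request number $1 with the text in $2.
# GitHub serves pull request conversation comments under the issues endpoint.
comment_on_pr() {
  gh api "repos/{owner}/{repo}/issues/$1/comments" -f body="$2"
}

# Hypothetical helper: print "name: result" for each check run on commit $1.
# A run that hasn't finished has no conclusion, so print its status instead.
list_check_runs() {
  gh api "repos/{owner}/{repo}/commits/$1/check-runs" \
    --jq '.check_runs[] | "\(.name): \(.conclusion // .status)"'
}
```

For example, `list_check_runs "$(git rev-parse HEAD)"` reads the checks for the current commit once it's pushed.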

#### GitHub API access with the GitHub CLI

If your runner image includes the GitHub CLI for sessions to use, have your [wrapper script](/docs/en/self-hosted-environments-configuration#provision-credentials-scoped-to-the-session-creator) mint a short-lived, least-scoped `GH_TOKEN` per session for the session's creator. When `gh` is on the `PATH` that Claude Code starts with, the session has that `gh` and no [built-in `gh`](#github-api-access-without-the-github-cli). That `gh` reaches GitHub outside Anthropic-managed git, with whatever access the token grants, so allow egress to [`api.github.com`](#network-requirements).

With Anthropic-managed git, leave the GitHub CLI out of the image to use the built-in `gh` instead.

> [!NOTE]
>
> Behind a self-hosted Agent Proxy, a `GH_TOKEN` in the session doesn't give `gh` access to github.com. See [GitHub tokens and saved credentials behind the Agent Proxy](/docs/en/self-hosted-agent-proxy-deploy#github-tokens-and-saved-credentials-behind-the-agent-proxy).

#### Trust a private certificate authority with Anthropic-managed git

This section applies if you set `GIT_SSL_CAINFO` or `GIT_SSL_NO_VERIFY` in the environment of a runner whose sessions use Anthropic-managed git. The handling it describes requires the runner to run Claude Code v2.1.283 or later.

When git on the runner must trust a private certificate authority (CA), such as the one a TLS-inspecting proxy signs with, the usual approaches behave as follows:

* **System certificate store**: install your CA in the runner host's system certificate store, and git trusts it without either variable.
* **`GIT_SSL_CAINFO`**: set it to a PEM file of your CAs, for example `GIT_SSL_CAINFO=/etc/ssl/corp-ca.pem`.
* **`GIT_SSL_NO_VERIFY`**: doesn't help behind a re-signing proxy. The runner's own clone through Anthropic-managed git checks certificates even when the variable is set, so that clone fails until git trusts your CA through one of the other two approaches.
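
A minimal sketch of the system certificate store approach, assuming a Debian-based host or image with the `ca-certificates` package, root access, and a PEM file that holds one CA. The helper name and the `corp-ca.crt` file name are hypothetical:

```bash theme={null}
# Hypothetical helper: add the CA in $1 to a Debian-style system store.
trust_private_ca() {
  # update-ca-certificates picks up files with a .crt extension in this directory.
  install -m 644 "$1" /usr/local/share/ca-certificates/corp-ca.crt &&
    update-ca-certificates
}
```

Run `trust_private_ca /etc/ssl/corp-ca.pem` while you build the image, so every runner starts with the CA in its system bundle.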

For git connections that carry a session's token to Anthropic-managed git, the runner applies the two variables as follows. A [`command` hook](/docs/en/self-hosted-environments-configuration#command) starts with the session's environment, so it gets what git inside the session gets:

* **`GIT_SSL_CAINFO`**: what git checks Anthropic-managed git against depends on where git runs:
  * **Runner's own clone and fetches**: run without the variable and check Anthropic-managed git against a per-session certificate file the runner writes. The runner builds that file from the runner host's system CA bundle and the certificates in your file.
  * **Git inside the session**: gets `http.sslCAInfo` configuration naming your file in place of the variable, plus `http.<url>.sslCAInfo` entries that check Anthropic-managed git against the per-session file.
  * **`checkout` and `post-session` hooks**: inherit the variable unchanged.
* **`GIT_SSL_NO_VERIFY`**: which certificate checks stay off depends on where git runs:
  * **Runner's own clone and fetches**: run without the variable and check the certificate they're presented.
  * **Git inside the session**: gets `http.sslVerify=false` configuration in place of the variable, so checks stay off for other hosts. It also gets `http.<url>.sslVerify=true` entries that keep checks on for Anthropic-managed git.
  * **`checkout` and `post-session` hooks**: when the session has a repository on Anthropic-managed git, get `http.sslVerify=false` configuration in place of the variable. They also get `http.<url>.sslVerify=true` entries that keep checks on for Anthropic-managed git.

The per-session certificate file needs a system CA bundle at `/etc/ssl/certs/ca-certificates.crt` or `/etc/pki/tls/certs/ca-bundle.crt` on the runner host. It also needs a `GIT_SSL_CAINFO` file that the runner's user can read, that holds PEM `CERTIFICATE` blocks, and that is at most 1 MiB. When the runner can't build the per-session file, it logs a `[runner:warn]` line containing `did not build the certificate file` and the reason. Git then checks Anthropic-managed git against your file unchanged. Fix the problem that the line names.
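
You can check those inputs before the first session with a sketch like this one, run as the runner's user. Both function names are hypothetical, and the checks approximate the stated requirements rather than reproducing the runner's own validation:

```bash theme={null}
# Hypothetical helper: succeed when either system CA bundle exists.
has_system_ca_bundle() {
  [ -f /etc/ssl/certs/ca-certificates.crt ] || [ -f /etc/pki/tls/certs/ca-bundle.crt ]
}

# Hypothetical helper: check the file that GIT_SSL_CAINFO names, passed as $1.
check_ca_file() {
  [ -r "$1" ] || { echo "not readable: $1" >&2; return 1; }
  grep -q -e '-----BEGIN CERTIFICATE-----' "$1" ||
    { echo "no PEM CERTIFICATE block: $1" >&2; return 1; }
  # 1 MiB is 1048576 bytes.
  [ "$(wc -c < "$1")" -le 1048576 ] ||
    { echo "larger than 1 MiB: $1" >&2; return 1; }
}
```

For example, run `has_system_ca_bundle && check_ca_file "$GIT_SSL_CAINFO"`.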

For each session that uses Anthropic-managed git, the runner also logs a `[runner:warn]` line that begins `governed git: GIT_SSL_CAINFO is set` or `governed git: GIT_SSL_NO_VERIFY is set`. The line says what the runner did with that variable for its own git, for git inside the session, and for your lifecycle hooks. It ends with whether you need to change anything.

> [!NOTE]
>
> Behind a self-hosted Agent Proxy, the runner also needs to trust the proxy's CAs. See [Trust the CAs of a self-hosted Agent Proxy](/docs/en/self-hosted-agent-proxy-setup#trust-the-cas-of-a-self-hosted-agent-proxy).

### Add github.com repositories to Claude Tag channel sessions

If Claude can't add a github.com repository to a Claude Tag channel session, make sure the channel has access to it, even when your runner can clone it. That access comes from settings on GitHub and in your Claude organization, not from your runner's git credentials.

To give the channel access to the repository, follow these steps:

1. Install the [Claude GitHub App](https://github.com/apps/claude) on the GitHub organization or account that owns the repository, and include that repository in the installation.
2. Have an Owner of your Claude organization who also owns the GitHub organization [link it to your Claude organization](https://claude.com/docs/claude-tag/admins/configure-github#link-your-github-organization).
3. Have an Owner of your Claude organization or someone with the Claude Tag Admin permission [grant the repository](https://claude.com/docs/claude-tag/admins/configure-github#grant-repository-access) to the channel.

Then start a new thread in the channel and [name the repository](https://claude.com/docs/claude-tag/admins/configure-github#how-granted-repositories-reach-a-session) in your first message.

If Claude still can't add the repository, see [If Claude can't reach a repository](https://claude.com/docs/claude-tag/admins/configure-github#if-claude-can%E2%80%99t-reach-a-repository) for where to check the GitHub link and the repository grant.

### Rewrite git URLs for private networks

Repository URLs arrive from the control plane as HTTPS, with the hostname of your git host; for GitHub Enterprise, that's the hostname you configured for the [GitHub Enterprise integration](/docs/en/github-enterprise-server) on claude.ai. Two repeatable flags rewrite those URLs before clone:

* `--git-host-rewrite <from>=<to>`: for split-horizon DNS, where Anthropic reaches your git host through an external hostname but runners must use an internal one.
* `--git-ssh-rewrite <host>`: for git hosts that only accept SSH, or a runner host that has only an SSH key. For example, to clone github.com repositories over SSH, add `--git-ssh-rewrite github.com` to the runner command. The runner then rewrites `https://github.com/owner/repo` to `git@github.com:owner/repo`. SSH must [connect without a prompt](#git-must-work-without-a-prompt).

Host rewriting runs first, so list the internal hostname in `--git-ssh-rewrite` if you need both. For full control over checkout, use a [`checkout` lifecycle hook](/docs/en/self-hosted-environments-configuration#checkout).
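
This sketch models that ordering for one pair of flags. It illustrates the described behavior and isn't the runner's code. The function name and both hostnames are hypothetical:

```bash theme={null}
# Hypothetical model: $1 = URL, $2=$3 = --git-host-rewrite, $4 = --git-ssh-rewrite.
rewrite_clone_url() {
  rest=${1#https://}
  host=${rest%%/*}
  repo_path=${rest#*/}
  # The host rewrite runs first.
  if [ "$host" = "$2" ]; then host=$3; fi
  # The SSH rewrite then matches against the rewritten host.
  if [ "$host" = "$4" ]; then
    printf 'git@%s:%s\n' "$host" "$repo_path"
  else
    printf 'https://%s/%s\n' "$host" "$repo_path"
  fi
}

rewrite_clone_url https://git.example.com/owner/repo \
  git.example.com git.internal.example git.internal.example
# git@git.internal.example:owner/repo
```

The matching flags would be `--git-host-rewrite git.example.com=git.internal.example --git-ssh-rewrite git.internal.example`. Naming the external host in `--git-ssh-rewrite` instead leaves the URL on HTTPS.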

To clone Bitbucket Cloud repositories over SSH, update the runner to v2.1.335 or later, then point it at `ssh.bitbucket.org`:

1. Add `--git-ssh-rewrite ssh.bitbucket.org` to the runner command. If you already pass `--git-ssh-rewrite bitbucket.org`, remove that flag.
2. Allow egress to `ssh.bitbucket.org` on port 22, and add its host key to the runner's `known_hosts` file.
3. If the runner's SSH config has a `Host bitbucket.org` block, copy its settings other than `HostName bitbucket.org` to a `Host ssh.bitbucket.org` block.
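
Step 3 can be sketched as a filter that prints the new block. It assumes the config uses the `Keyword value` form and that the `Host` line names only `bitbucket.org`. The helper name is hypothetical:

```bash theme={null}
# Hypothetical helper: print a Host ssh.bitbucket.org block copied from SSH config $1.
bitbucket_ssh_block() {
  awk '
    # A Host or Match line ends the previous block.
    tolower($1) == "host" || tolower($1) == "match" {
      copying = (tolower($1) == "host" && NF == 2 && $2 == "bitbucket.org")
      if (copying) print "Host ssh.bitbucket.org"
      next
    }
    # Copy every setting except HostName bitbucket.org.
    copying && !(tolower($1) == "hostname" && $2 == "bitbucket.org")
  ' "$1"
}
```

Review the output before you add it to the SSH config. For step 2, `ssh-keyscan ssh.bitbucket.org` prints the host keys; verify them against the fingerprints Bitbucket publishes before you add them to `known_hosts`.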

If you already pass `ssh.bitbucket.org` or `altssh.bitbucket.org`, but not `bitbucket.org`, to a runner's `--git-ssh-rewrite` flag, update the runner and keep the flag as it is.

### Start a session on a repository outside GitHub

To run a session on a repository from a git host other than GitHub, start the session from your terminal, in a checkout of that repository. First check the runner's git credentials, network and git proxy, the repository's address, and your branch:

* **Git credentials and network**: [supply credentials](#ship-git-config-in-your-image) that [work without a prompt](#git-must-work-without-a-prompt) for `https://<host>/<owner>/<name>`, the address the runner clones, and let the runner reach your git host, as [Network requirements](#network-requirements) lists. For a git host that only accepts SSH, see [`--git-ssh-rewrite`](#rewrite-git-urls-for-private-networks).
* **Git proxy**: if the environment's runners use the Anthropic git proxy, [turn it off](#turn-the-anthropic-git-proxy-off).
* **Repository address**: check the checkout's `origin` remote. Its host must be a domain name such as `git.example.com` or an SSH alias for one, and its path must have the form `<owner>/<name>`. A nested path such as `group/subgroup/name` doesn't pass. An SSH alias requires Claude Code v2.1.329 or later.
* **Branch**: push the branch you're on to your git host, because the runner clones that branch.
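
The address and branch checks can be sketched as follows. Both function names are hypothetical, the first checks only the shape of the path and not the host, and the second assumes git 2.22 or later for `git branch --show-current`:

```bash theme={null}
# Hypothetical helper: succeed when remote URL $1 has an <owner>/<name> path.
remote_path_fits() {
  case $1 in
    *://*) rest=${1#*://}; repo_path=${rest#*/} ;; # https://host/owner/name
    *:*) repo_path=${1#*:} ;;                      # git@host:owner/name
    *) return 1 ;;
  esac
  case ${repo_path%.git} in
    */*/* | /* | */) return 1 ;; # nested path or an empty segment
    ?*/?*) return 0 ;;
    *) return 1 ;;
  esac
}

# Hypothetical helper: succeed when origin has the current branch at HEAD.
branch_is_pushed() {
  remote_sha=$(git ls-remote origin "refs/heads/$(git branch --show-current)" | cut -f1)
  [ "$remote_sha" = "$(git rev-parse HEAD)" ]
}
```

In the checkout, run `remote_path_fits "$(git remote get-url origin)" && branch_is_pushed`.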

In the checkout, signed in to claude.ai as [Authenticate from CI](/docs/en/self-hosted-environments-testing#authenticate-from-ci) describes, run `claude -p` with [`--environment`](/docs/en/self-hosted-environments-testing#run-the-test-loop) and your environment's `ccpool_...` ID:

```bash theme={null}
claude -p "Fix the login bug" --environment ccpool_abc123 --output-format json
```

When the session is created, the command prints one line of JSON that starts with `{"ok":true`. If the `origin` remote doesn't fit, the command fails with `requires a git source, but no GitHub remote was detected`.
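
In a script, you can treat that prefix as the success signal. This is a minimal sketch that assumes the JSON line is written to standard output. `start_session` is a hypothetical helper name:

```bash theme={null}
# Hypothetical helper: start a session with prompt $1 in environment $2.
start_session() {
  out=$(claude -p "$1" --environment "$2" --output-format json) ||
    out="claude exited with an error: $out"
  case $out in
    '{"ok":true'*) printf '%s\n' "$out" ;;
    *) printf '%s\n' "$out" >&2; return 1 ;;
  esac
}
```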

Review and merge the branches that sessions [push](/docs/en/self-hosted-environments-configuration#prompt-sessions-to-push-their-work) on your git host.

## Build the runner image

Anthropic doesn't publish a pre-built runner image. Build your own around the `claude` binary, layering in whatever toolchain your repositories need: language runtimes, compilers, package managers, and [MCP](/docs/en/mcp) sidecars.

The recipes below use `--capacity 4`, so one container serves up to four concurrent sessions from the same locked owner. That doesn't provide the per-session container isolation in the [hardening section](#harden-your-deployment): before connecting an environment to production systems, either run the recipes at `--capacity 1` with one container per session, or use [on-demand runners](/docs/en/self-hosted-environments-configuration#on-demand-runners), which also keep the environment secret off session-running hosts. If you add the [Anthropic git proxy](#use-the-anthropic-git-proxy) to one of these recipes, also change `--capacity` to `1`.

This Dockerfile is a minimal starting point. It installs `python3` because the [hooks Anthropic's control plane supplies](/docs/en/self-hosted-environments-configuration#how-each-session’s-config-is-assembled) to Claude Tag sessions, including the one that has Claude post its reply in Slack, run `python3`. Keep `python3` on `PATH` in any image that serves Claude Tag sessions:

```dockerfile theme={null}
FROM debian:bookworm-slim
ARG CLAUDE_CODE_VERSION
RUN apt-get update && apt-get install -y --no-install-recommends git curl ca-certificates openssh-client jq python3 \
 && rm -rf /var/lib/apt/lists/*
RUN curl -fsSL "https://downloads.claude.ai/claude-code-releases/${CLAUDE_CODE_VERSION:?set with --build-arg CLAUDE_CODE_VERSION}/linux-x64/claude" \
      -o /usr/local/bin/claude && chmod +x /usr/local/bin/claude
RUN git config --system user.name "Claude" \
 && git config --system user.email "noreply@anthropic.com" \
 && git config --system --add safe.directory '*'
ENTRYPOINT ["claude"]
```

Swap `linux-x64` for `linux-arm64` if your nodes are ARM, or for `linux-x64-musl` or `linux-arm64-musl` on a musl-based image such as Alpine; see [Alpine Linux setup](/docs/en/setup#alpine-linux-and-musl-based-distributions) for the extra packages musl images need. The URL is the standard Claude Code release location, so you can verify the downloaded binary against the release's signed manifest as described in [Binary integrity and code signing](/docs/en/setup#binary-integrity-and-code-signing).

The runner requires Claude Code version 2.1.224 or later, or 2.1.229 or later to serve Claude Tag sessions. Build the image, then push it to your registry and reference it in the recipes below:

```bash theme={null}
# If your model needs a newer release, change stable to latest in the URL
docker build \
  --build-arg CLAUDE_CODE_VERSION="$(curl -fsSL https://downloads.claude.ai/claude-code-releases/stable)" \
  -t <your-registry>/claude-runner:latest .
```

The command substitution looks up the current `stable` release number and passes it as the build argument, so running the same command after a new stable release rebuilds the download layer with the newer binary. To pin a specific release for reproducible builds, pass the version number directly as `CLAUDE_CODE_VERSION`. Replace `stable` with `latest` in the lookup URL when you need a release newer than the stable channel, such as one a [newly launched model requires](/docs/en/model-config).
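
A minimal sketch of a pinned build, assuming you're already logged in to the registry. The helper name is hypothetical, and tagging the image with the version instead of `latest` is a convention assumed here:

```bash theme={null}
# Hypothetical helper: build and push an image pinned to Claude Code version $1
# in registry $2. The version doubles as the image tag (an assumed convention).
build_pinned_runner() {
  image="$2/claude-runner:$1"
  docker build --build-arg CLAUDE_CODE_VERSION="$1" -t "$image" . &&
    docker push "$image"
}
```

With a version tag, each manifest records which release its runners use. Change the `image` value in the recipes to match.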

With a [self-hosted Agent Proxy](/docs/en/self-hosted-agent-proxy), build with Claude Code v2.1.352 or later. For the [egress check script](/docs/en/self-hosted-agent-proxy-setup#save-the-egress-check-script), also add the `iputils-ping` package.

## Size CPU and memory for sessions

Size a runner's container or host for the sessions it runs rather than for the runner process. The runner itself polls for work, prepares each session's checkout, runs your [lifecycle hooks](/docs/en/self-hosted-environments-configuration#lifecycle-hooks), and starts and supervises the session processes. The load comes from the sessions: each one is a Claude Code process plus whatever it starts, such as builds, test suites, package installs, and [MCP servers](/docs/en/mcp).

For one session, use the following values as a starting point rather than a requirement. They're stated as Kubernetes requests and limits, so translate them to your platform's equivalent if needed:

* **Memory**: a request and a limit of 4 GiB each, which meets the 4 GB minimum in Claude Code's [system requirements](/docs/en/setup#system-requirements). Keep the two equal so the scheduler accounts for the container's full memory. When the container reaches its memory limit, the kernel kills processes inside it, which can end a session mid-task.
* **CPU**: a request of 2 CPUs and a limit of 4 CPUs, so a session can burst above the request during builds. The kernel throttles a container at its CPU limit rather than killing processes in it, so sessions at the limit run slower but keep running.

In a Kubernetes container spec, set those starting values with the following `resources` block:

```yaml theme={null}
resources:
  requests:
    cpu: "2"
    memory: 4Gi
  limits:
    cpu: "4"
    memory: 4Gi
```

Builds and tests are usually the largest and most variable part of a session's load, so run a representative build of your repository, measure its peak CPU and memory, and raise any starting value that leaves no room for the Claude Code process on top of that peak.

The runner uses `--capacity` to cap how many sessions it runs at once. It doesn't divide CPU or memory between them, so the sessions on a runner share the container's CPU and memory. To keep one session's memory use from ending the others, run one session per runner with [its own memory limit](#give-each-session-its-own-memory-limit). Size the container or host for the layout you run:

* **One session per runner**: give each container one session's values. Use this sizing at `--capacity 1`, which the [hardening section](#harden-your-deployment) recommends, and for [on-demand runners](/docs/en/self-hosted-environments-configuration#on-demand-runners), where you set the values on the workload your [`spawn-runner` hook](/docs/en/self-hosted-environments-configuration#the-spawn-runner-hook) submits, such as a Kubernetes Job's pod template.
* **Several sessions per runner**: at a `--capacity` above one, multiply one session's values by the capacity, because up to that many sessions can run in the container at the same time, [idle ones included](#release-idle-sessions-on-a-fixed-fleet). The [Kubernetes](#kubernetes) and [Docker Compose](#docker-compose) recipes run `--capacity 4` with no CPU or memory limits, so add limits sized for the capacity you run.
* **Several runner containers on one host**: size the host for the sum of the runners' capacities, because each runner counts only its own sessions against `--capacity`:

  * **Memory**: multiply one session's memory by the sum, then add what the host's own processes use
  * **CPU**: multiply one session's CPU request by the sum. To let every session burst at once, multiply its CPU limit instead.

  Give each runner its own container. Use the [same `--base-dir` path](#keep-the-base-directory-and-capacity-identical-across-runners) in each, on storage that no other runner's container mounts, so that each runner has [its own working directory](#harden-your-deployment).
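
The host arithmetic above can be sketched as follows, using the starting values of 4 GiB, a 2-CPU request, and a 4-CPU limit per session. The helper name, the 2 GiB of host overhead, and the runner capacities are hypothetical:

```bash theme={null}
# Hypothetical helper: $1 = GiB the host's own processes use, then one capacity per runner.
size_host() {
  overhead_gib=$1
  shift
  sessions=0
  for capacity in "$@"; do
    sessions=$((sessions + capacity))
  done
  # Per session: 4 GiB of memory, a 2-CPU request, and a 4-CPU limit.
  echo "memory_gib=$((sessions * 4 + overhead_gib)) cpus=$((sessions * 2)) burst_cpus=$((sessions * 4))"
}

# Three runners with capacities 4, 4, and 1, and 2 GiB of assumed host overhead.
size_host 2 4 4 1
# memory_gib=38 cpus=18 burst_cpus=36
```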

### Give each session its own memory limit

To stop one session from ending the others when memory runs out, run each runner at `--capacity 1` under its own memory limit, set to one session's memory:

* **In a container**: run one runner per container, and set the container's memory limit, such as `limits.memory` on Kubernetes, `--memory` on Docker, or `mem_limit` in a Compose file. Keep the sum of the containers' limits below the host's memory, because when the host itself runs out, the kernel can kill processes anywhere on the host.
* **Under systemd without a container**: set `MemoryMax` on the runner's unit, and run one runner per host, because runners that [use the same `--base-dir`](#keep-the-base-directory-and-capacity-identical-across-runners) on one filesystem share the repositories cloned there. For example, at `--capacity 1` with no `checkout` hook, their sessions on one repository can work in the same checkout at once. To run several runners on one host, give each a container.

When a container or unit reaches its memory limit, the kernel kills processes only inside it. If you set `--capacity` above one, the sessions share one limit. When they reach it, the kernel doesn't choose by session which processes to kill, so one session's memory use can end the others.
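
A minimal sketch of both setups with a 4 GiB limit, assuming an image built from the Dockerfile above and an existing systemd unit for the runner. The function names are hypothetical, and turning swap off for the container is an assumption:

```bash theme={null}
# Hypothetical helper: run one runner from image $1 with one session's memory.
run_limited_runner() {
  # Setting --memory-swap equal to --memory keeps the container from using swap.
  docker run --rm --memory 4g --memory-swap 4g \
    -v /etc/claude/environment-secret:/etc/claude/environment-secret:ro \
    "$1" self-hosted-runner \
    --environment-secret-file /etc/claude/environment-secret \
    --capacity 1 --base-dir /workspace
}

# Hypothetical helper: cap the memory of systemd unit $1. Needs root.
limit_runner_unit() {
  systemctl set-property "$1" MemoryMax=4G
}
```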

On Kubernetes, neither value of the kubelet's `singleProcessOOMKill` setting separates sessions that share a container. A memory `ulimit` in your [wrapper script](/docs/en/self-hosted-environments-configuration#wrapper-scripts) can't cap a session's total memory either, because the kernel applies a value such as `ulimit -v` to each process separately.

### Leave room under process and thread limits

To size a process and thread limit, measure what one session needs and multiply it by the number of sessions that share the limit. When those sessions reach the limit, the kernel refuses new processes and threads, so commands, builds, and tests in any of them can fail. The refused call returns `EAGAIN`, whose standard message is `Resource temporarily unavailable`.

Suppose one session peaks at 300 processes and threads, and four sessions share the limit. Together they need 1,200. A limit of 2,400 leaves room for builds that need twice as much.

#### Where to set each limit

Each limit in this table counts threads as well as processes, and `pids.max` is the file that holds a cgroup's limit:

| Limit | Where you set it | What shares it |
| :- | :- | :- |
| `pids.max` on Kubernetes | `podPidsLimit` in the kubelet configuration of the nodes that run runners. You can't set it in a Pod spec. | The containers of one Pod |
| `pids.max` on Docker | `--pids-limit`, or `pids_limit` in a Compose file | One container |
| `pids.max` under systemd | `TasksMax` on the runner's unit | One unit |
| `ulimit -u` | The shell or service that starts the runner | Everything on the host that runs as the runner's user ID. Not enforced for root. |

When you don't set `TasksMax`, systemd applies `DefaultTasksMax`, which defaults to 15% of the lowest of `kernel.pid_max`, `kernel.threads-max`, and the root cgroup's `pids.max`.
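
This sketch estimates that default from the three values. The helper name and the sample inputs are hypothetical, and rounding down is an assumption:

```bash theme={null}
# Hypothetical helper: $1 = kernel.pid_max, $2 = kernel.threads-max,
# $3 = the root cgroup's pids.max, or "max" when there's no limit there.
estimate_default_tasks_max() {
  lowest=$1
  for value in "$2" "$3"; do
    if [ "$value" != max ] && [ "$value" -lt "$lowest" ]; then
      lowest=$value
    fi
  done
  echo $((lowest * 15 / 100)) # integer division rounds down
}

estimate_default_tasks_max 32768 126000 max
# 4915
```

On a host, read the first two values from `/proc/sys/kernel/pid_max` and `/proc/sys/kernel/threads-max`. To see the value systemd applies, run `systemctl show --property=DefaultTasksMax`.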

#### Measure one session's peak

To get the numbers for your own runners, measure one session on its host, which on Kubernetes is the node:

**1. Start one runner alone**

Start one runner at `--capacity 1` with nothing else in its container or systemd unit, alone on its host and in its environment:

* **Its host**: use one that runs no other runner. You can then pick out its process in the next step.
* **Its environment**: make it the only runner there, for example in an environment you [create for the test](/docs/en/self-hosted-environments-quickstart#set-up-manually). Sessions are routed to an environment and not to a runner.

Don't start a session yet, because you need the directory from the next step before the build starts.

**2. Find the runner's cgroup directory**

On the host, not inside the container, find the runner's process ID, for example with `ps`. Read `/proc/<pid>/cgroup` for that ID:

* **A line contains `:pids:`**: the host uses cgroup v1, and the directory is `/sys/fs/cgroup/pids` followed by the text after `:pids:`
* **The only line starts with `0::`**: the host uses cgroup v2, and the directory is `/sys/fs/cgroup` followed by the text after `0::`
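
These two rules can be sketched as a function that reads the `cgroup` file and prints the directory. The helper name is hypothetical:

```bash theme={null}
# Hypothetical helper: $1 = a /proc/<pid>/cgroup file.
runner_cgroup_dir() {
  # cgroup v1: use the text after ":pids:".
  v1=$(sed -n 's/^[0-9]*:pids://p' "$1")
  if [ -n "$v1" ]; then
    printf '/sys/fs/cgroup/pids%s\n' "$v1"
    return 0
  fi
  # cgroup v2: the only line starts with "0::".
  v2=$(sed -n 's/^0:://p' "$1")
  if [ -n "$v2" ] && [ "$(wc -l < "$1")" -eq 1 ]; then
    printf '/sys/fs/cgroup%s\n' "$v2"
    return 0
  fi
  echo "no pids cgroup found in $1" >&2
  return 1
}
```

Run `runner_cgroup_dir /proc/<pid>/cgroup` on the host with the runner's process ID.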

**3. Run a representative build and record the peak**

Run one session through a representative build, and take the peak from the runner's cgroup directory:

* **The directory has `pids.peak`**: read the file after the build finishes
* **The directory has no `pids.peak`**: read `pids.current` once a second while the build runs, and keep the highest value. A peak between two reads goes unseen, so treat that value as a low estimate.
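
A minimal sketch that covers both cases, assuming you start it when the build starts and pass a duration long enough to cover the build. The helper name is hypothetical:

```bash theme={null}
# Hypothetical helper: $1 = cgroup directory, $2 = seconds to sample.
measure_pids_peak() {
  peak=0
  remaining=$2
  while [ "$remaining" -gt 0 ]; do
    # Stop early if the cgroup disappears.
    current=$(cat "$1/pids.current" 2>/dev/null) || break
    if [ "$current" -gt "$peak" ]; then peak=$current; fi
    remaining=$((remaining - 1))
    sleep 1
  done
  # Prefer the kernel's own record, which includes peaks between samples.
  if [ -r "$1/pids.peak" ]; then peak=$(cat "$1/pids.peak"); fi
  echo "$peak"
}
```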

**4. Multiply by the sessions that share the limit**

* **One runner's Pod, container, or unit**: multiply the peak by the runner's `--capacity`
* **A limit that several runners share**: multiply the peak by the sum of their capacities

Then add the peak of anything else that shares the limit, such as another container in the Pod.

**5. Set the limit above the result**

A higher limit leaves room for heavier builds, and a lower one stops a fork bomb sooner.
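
Steps 4 and 5 can be sketched as one calculation, shown here with the earlier example of a 300 peak and four sessions. The helper name is hypothetical, and the headroom multiplier is your choice:

```bash theme={null}
# Hypothetical helper: $1 = one session's peak, $2 = sessions sharing the limit,
# $3 = peak of anything else sharing it, $4 = headroom multiplier.
suggest_pids_limit() {
  echo $((($1 * $2 + $3) * $4))
}

suggest_pids_limit 300 4 0 2
# 2400
```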

#### Check a `pids.max` limit

* **Check whether `pids.max` was reached**: search the host's kernel log, for example with `dmesg`, for a line that contains `cgroup: fork rejected by pids controller in` and a cgroup's path. The kernel logs it only the first time it refuses a process or thread in that cgroup, so search the whole log.
* **See the limit in force**: read `pids.max` in the runner's cgroup directory and in each directory above it. The lowest value is the limit in force, and `max` means no limit at that level.
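
The second check can be sketched as a walk up the directory tree, assuming you pass the runner's cgroup directory as an absolute path. The helper name is hypothetical:

```bash theme={null}
# Hypothetical helper: print the lowest pids.max from $1 upward, or "max" if none is set.
effective_pids_max() {
  dir=$1
  lowest=max
  while [ "$dir" != / ] && [ "$dir" != . ]; do
    if [ -r "$dir/pids.max" ]; then
      value=$(cat "$dir/pids.max")
      # "max" means no limit at this level.
      if [ "$value" != max ] && { [ "$lowest" = max ] || [ "$value" -lt "$lowest" ]; }; then
        lowest=$value
      fi
    fi
    dir=$(dirname -- "$dir")
  done
  echo "$lowest"
}
```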

## Kubernetes

The runner serves `GET /healthz` on port 8080 by default, configurable with `--health-port`. After startup, the endpoint returns `200` whenever the process is alive, so the probes below detect a dead process, not a stuck one. To catch a runner that stopped polling, alert on the `last_poll_age_seconds` series from [`/metrics`](/docs/en/self-hosted-environments-reference#prometheus-metrics).
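
For a quick manual check of that series, this sketch reads Prometheus text on standard input. It assumes the sample's name contains `last_poll_age_seconds` and that the value is the last field on the line. The helper name is hypothetical:

```bash theme={null}
# Hypothetical helper: succeed when the last poll is at most $1 seconds old.
# A missing series counts as a failure.
poll_is_fresh() {
  awk -v limit="$1" '
    !/^#/ && /last_poll_age_seconds/ {
      seen = 1
      if ($NF + 0 > limit + 0) stale = 1 # assumes no trailing timestamp
    }
    END { if (seen && !stale) exit 0; exit 1 }
  '
}
```

For example, `curl -fsS http://localhost:8080/metrics | poll_is_fresh 120` assumes `/metrics` is served on the health port and uses an arbitrary 120-second threshold.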

The Deployment below mounts the environment secret from a Kubernetes Secret, points the liveness and readiness probes at `/healthz`, and sets a 90-second termination grace period. See [Shutdown timing](#shutdown-timing) for why the grace period matters.

The manifest sets no CPU or memory `resources` on the runner container. Add a block sized for the capacity you run, as [Size CPU and memory for sessions](#size-cpu-and-memory-for-sessions) describes.

```yaml theme={null}
apiVersion: apps/v1
kind: Deployment
metadata:
  name: claude-runner
  namespace: claude-runners
spec:
  replicas: 3
  selector:
    matchLabels:
      app: claude-runner
  template:
    metadata:
      labels:
        app: claude-runner
        app.kubernetes.io/part-of: claude-code-self-hosted-runner
    spec:
      terminationGracePeriodSeconds: 90
      containers:
        - name: runner
          image: <your-registry>/claude-runner:latest
          args:
            - self-hosted-runner
            - --environment-secret-file
            - /etc/claude/environment-secret
            - --capacity
            - "4"
            - --base-dir
            - /workspace
          volumeMounts:
            - name: environment-secret
              mountPath: /etc/claude
              readOnly: true
          ports:
            - name: health
              containerPort: 8080
          readinessProbe:
            httpGet:
              path: /healthz
              port: 8080
            initialDelaySeconds: 5
            periodSeconds: 10
          livenessProbe:
            httpGet:
              path: /healthz
              port: 8080
            initialDelaySeconds: 30
            periodSeconds: 30
      volumes:
        - name: environment-secret
          secret:
            secretName: claude-runner-environment-secret
```

> [!NOTE]
>
> If the pod's events show the liveness probe failing during startup, raise its `initialDelaySeconds` or add a `startupProbe`. Nothing answers on the health port until the runner has registered and finished its startup checks. With the settings above, Kubernetes restarts a runner that isn't serving within about 90 seconds.
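
One possible way to add the `startupProbe` is to patch the running Deployment. Kubernetes holds off the liveness and readiness probes until the startup probe succeeds. In this sketch, the function name, the 10-second period, and the 300-second budget are assumptions; the container name, path, and port come from the manifest above.

```bash theme={null}
# Hypothetical helper: print a strategic merge patch that allows about
# $1 seconds for startup.
startup_probe_patch() {
  local period=10   # assumed probe interval
  # Round up so that period * failureThreshold covers the whole budget.
  local threshold=$((($1 + period - 1) / period))
  cat <<EOF
spec:
  template:
    spec:
      containers:
        - name: runner
          startupProbe:
            httpGet:
              path: /healthz
              port: 8080
            periodSeconds: $period
            failureThreshold: $threshold
EOF
}

# Example, once the Deployment exists:
#   kubectl patch deployment claude-runner -n claude-runners \
#     --patch "$(startup_probe_patch 300)"
```

Changing the Pod template rolls the replicas, so treat the patch as a restart, and add the same block to your manifest to keep it.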

The Deployment above lives in a `claude-runners` namespace. Create the namespace first:

```bash theme={null}
kubectl create namespace claude-runners
```

Create the backing Secret from a local file, so the secret never appears in your shell history. The file holds the value you copied in the admin UI's [**Copy environment key** step](/docs/en/self-hosted-environments-quickstart#set-up-manually). Run `(umask 077 && cat > ./environment-secret)`, paste the secret, press Enter, and press Ctrl-D. Then create the Secret and delete the file:

```bash theme={null}
# Delete the local file only after the Secret is created
kubectl create secret generic claude-runner-environment-secret -n claude-runners --from-file=environment-secret=./environment-secret \
  && rm ./environment-secret
```

## Docker Compose

The Compose service below restarts the runner whenever it exits, which covers both crashes and the normal exit after draining. A Docker restart policy restarts the same container with its writable layer intact, so the runner comes back on a reused filesystem rather than the fresh one the [hardening posture](#harden-your-deployment) recommends. Use this recipe for evaluation. For production, recreate the container for each run or use an orchestrator that does.

Docker waits longer before each restart of a container that keeps exiting, up to a ceiling, so a runner that can't start doesn't keep restarting in a tight loop under this recipe. [When the runner exits](#when-the-runner-exits) describes what to check when that happens.

```yaml theme={null}
services:
  claude-runner:
    image: <your-registry>/claude-runner:latest
    command:
      - self-hosted-runner
      - --environment-secret-file
      - /run/secrets/environment-secret
      - --capacity
      - "4"
      - --base-dir
      - /workspace
    secrets:
      - environment-secret
    restart: always
    stop_grace_period: 90s

secrets:
  environment-secret:
    file: ./environment-secret
```

## Shutdown timing

> [!NOTE]
>
> These timings apply to runners. The `claude self-hosted-runner orchestrator` process has its own: see [Size `--shutdown-drain-sec` and the orchestrator's stop timeout](/docs/en/self-hosted-environments-configuration#size-shutdown-drain-sec-and-the-supervisors-stop-timeout-for-the-orchestrator).

At startup, each runner logs how long it can need after `SIGTERM` to shut its sessions down cleanly, such as `This runner needs up to 80s` at default settings. Your stop timeout is how long your process supervisor waits after `SIGTERM` before it kills the runner. Set it to at least the logged time:

* **Kubernetes**: `terminationGracePeriodSeconds`. Kubernetes defaults to 30 seconds, so without this setting it can stop the pod before the runner finishes.
* **Docker Compose**: `stop_grace_period`

On `SIGTERM`, the runner stops accepting new sessions. It then begins a graceful shutdown, called a drain, unless you set [`--defer-shutdown-max-min`](#defer-the-drain-past-the-first-signal) to delay it. The drain has three steps:

1. The runner waits up to [`--drain-wait-sec`](/docs/en/self-hosted-environments-reference#runner-cli-flags) seconds, `0` by default, for turns still running to finish.
2. It terminates each session's process tree, including any command Claude was still running, but not [a process still running after its shell command exited](#processes-a-stopped-session-leaves).
3. It runs the [`post-session` lifecycle hook](/docs/en/self-hosted-environments-configuration#post-session).

The logged time is the sum of these values:

* `--drain-wait-sec` for step 1, 0 seconds by default
* [`--session-stop-grace-sec`](/docs/en/self-hosted-environments-reference#runner-cli-flags) for step 2, 5 seconds by default
* [`--post-session-hook-timeout-sec`](/docs/en/self-hosted-environments-reference#runner-cli-flags) for step 3, 60 seconds by default
* A fixed 15 seconds of headroom
* 30 more seconds when [`--push-outcome-on-release`](/docs/en/self-hosted-environments-reference#runner-cli-flags) is set
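
The sum can be sketched as follows, which helps when you plan flag changes before a rollout. The function name and argument order are hypothetical, and the runner's own log line remains the number to trust.

```bash theme={null}
# Hypothetical helper: estimate the time the runner logs at startup.
# $1: --drain-wait-sec   $2: --session-stop-grace-sec
# $3: --post-session-hook-timeout-sec
# $4: 1 if --push-outcome-on-release is set, otherwise 0
drain_budget() {
  # 15 is the fixed headroom; 30 applies only with the push flag.
  echo $(($1 + $2 + $3 + 15 + $4 * 30))
}

drain_budget 0 5 60 0     # defaults: prints 80
drain_budget 120 5 60 1   # longer wait plus the push flag: prints 230
```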

Allow more time if you set either of these flags:

* **With [`--retire-at`](/docs/en/self-hosted-environments-reference#runner-cli-flags)**: the gap between the retire time and the time the host stops must cover three things: the time typical turns need to finish, the wait for background tasks that [Runner lifecycle](/docs/en/self-hosted-environments#runner-lifecycle) describes, and the logged time. Compute the retire time at each launch, for example as `date +%s` plus the runner's intended lifetime.
* **With [`--defer-shutdown-max-min`](#defer-the-drain-past-the-first-signal)**: the stop timeout must also cover the time before the drain starts. See [Size the stop timeout](#size-the-stop-timeout).
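
For `--retire-at`, a launch script might work backward from the time the host stops. This sketch assumes the flag takes Unix epoch seconds, as the `date +%s` example suggests. The function name and every duration in the example are placeholders.

```bash theme={null}
# Hypothetical helper: print a retire time in epoch seconds.
# $1: current time          $2: seconds until the host stops
# $3: typical turn length   $4: wait for background tasks
# $5: time from "This runner needs up to"
retire_time() {
  # Retire early enough that all three waits fit before the host stops.
  echo $(($1 + $2 - $3 - $4 - $5))
}

# Example with assumed values for a host that stops in 8 hours:
#   --retire-at "$(retire_time "$(date +%s)" 28800 900 60 80)"
```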

### Let running turns finish before a restart

To let running turns finish before a rolling restart, set `--drain-wait-sec` and raise your stop timeout. With the default wait of `0`, a restart cuts off any turn that's still running, and the session resumes on another runner without its [unpushed work](#resumed-sessions-lose-unpushed-work).

Choose the wait first, because the stop timeout has to cover it:

* **`--drain-wait-sec`**: about as long as the turns and background tasks you want to let finish. The wait ends early if they finish first.
* **Your stop timeout**: at least that wait plus 80 seconds at default settings. For example, with `--drain-wait-sec 120`, replace the `90` in the [Kubernetes](#kubernetes) or [Docker Compose](#docker-compose) recipe with `200`.

If you changed other [shutdown settings](#shutdown-timing), start one runner with your flags and set the stop timeout to at least the number in its `This runner needs up to` startup line, which already includes the wait. With `--defer-shutdown-max-min` set, use the [larger number](#size-the-stop-timeout) that the runner prints next.
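
A small sketch can compare that number with your stop timeout. It assumes the line keeps the `This runner needs up to 80s` form and that `--defer-shutdown-max-min` isn't set. The function name is hypothetical.

```bash theme={null}
# Hypothetical helper: succeed if the stop timeout in $1 (seconds) covers
# the time in the runner log on stdin.
timeout_covers_drain() {
  local needed
  # Use the most recent startup line if the log has several.
  needed=$(sed -n 's/.*This runner needs up to \([0-9][0-9]*\)s.*/\1/p' | tail -n 1)
  [ -n "$needed" ] && [ "$1" -ge "$needed" ]
}

# Example, with the names from the Kubernetes recipe:
#   kubectl logs -n claude-runners deploy/claude-runner | timeout_covers_drain 200
```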

> [!WARNING]
>
> If the stop timeout runs out during the wait, your host kills the runner with work still running, and its sessions get no `post-session` hook. The runner also doesn't deregister, so the control plane can take a few minutes, sometimes longer, to requeue those sessions.

### Post a status message before a restart

Before a restart that will interrupt sessions, have an [Owner](/docs/en/cloud-environments#organization-shared-environments) post a status message on the environment from the [**Cloud environments** admin page](https://claude.ai/admin-settings/cloud-environments). At [claude.ai/code](https://claude.ai/code), members see the message in their sessions in that environment. Have the Owner set an expiry with the post, or remove the message once the runners are back.

### Defer the drain past the first signal

Set [`--defer-shutdown-max-min <n>`](/docs/en/self-hosted-environments-reference#runner-cli-flags) to let a runner you're restarting keep serving its sessions for up to `n` minutes instead of draining them on the first signal. On the first `SIGTERM` or `SIGINT`, the runner stops taking new work but keeps polling, so the control plane doesn't requeue the sessions it holds. Requires Claude Code v2.1.238 or later.

#### What happens to the sessions the runner holds after the first signal

Counting from the first signal, the runner moves through three stages. In the first two it releases sessions, and a released session resumes on a fresh runner when its user sends the next message:

* **For the first `n` minutes**: the runner serves its sessions normally and keeps enforcing `--startup-timeout-min` and `--kill-session-after-min`. If you also set [`--release-idle-session-min`](/docs/en/self-hosted-environments-reference#runner-cli-flags), the runner releases any session whose user has been idle that long, unless you [hold that session](#keep-an-idle-session-while-its-processes-run). Without the flag, idle sessions stay on the runner.
* **When the `n` minutes run out**: the runner releases every session it still holds, idle or not. The runner waits for a mid-turn session's turn to end, and up to 60 seconds more for a turn's background tasks, before releasing that session.
* **When the post-release grace runs out**: the runner drains whatever sessions it still holds, and the control plane requeues each drained session to another runner right away. The post-release grace starts when the `n` minutes run out and is 75 seconds at defaults. If you set `--drain-wait-sec` above 60 seconds, the post-release grace is `--drain-wait-sec` plus 15 seconds instead.

At any stage, the runner exits 0 as soon as no sessions remain on it. To [drain](#shutdown-timing) immediately, send a second signal during the first two stages. Once a drain is under way, the next signal force-exits the runner.

#### Size the stop timeout

With `--defer-shutdown-max-min <n>` set, give your host's stop timeout at least the sum of the `n` minutes, the post-release grace, and the [drain](#shutdown-timing). With default settings the post-release grace is 75 seconds and the drain takes up to 80 seconds, so allow `n` minutes plus 155 seconds. The runner prints this sum at startup, after `Size the stop timeout to at least`.
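
As a planning aid, the sum can be sketched from the rules above. The function name is hypothetical, and it assumes every shutdown flag other than `--drain-wait-sec` is at its default.

```bash theme={null}
# Hypothetical helper: estimate the stop timeout in seconds.
# $1: --defer-shutdown-max-min   $2: --drain-wait-sec
deferred_stop_timeout() {
  local minutes="$1" wait="$2" grace=75
  # Above 60 seconds, the post-release grace follows the drain wait.
  if [ "$wait" -gt 60 ]; then grace=$((wait + 15)); fi
  # Assumption: the drain is the wait plus 80 seconds (other flags at defaults).
  echo $((minutes * 60 + grace + wait + 80))
}

deferred_stop_timeout 10 0     # 600 + 75 + 80: prints 755
deferred_stop_timeout 10 120   # 600 + 135 + 200: prints 935
```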

If the stop timeout runs out before the runner finishes, the sessions it still holds miss their `post-session` hook. If you can't give the stop timeout that sum, leave `--defer-shutdown-max-min` unset so the runner drains on the first signal instead.

### What reaches a running post-session hook

The `post-session` hook and the Claude session child each run in their own POSIX process group, separate from the runner's, so stop mechanisms reach them differently:

* **A `SIGTERM` while the runner is already draining**: force-exits the runner immediately, skipping whatever remains of the drain. Without [`--defer-shutdown-max-min`](#defer-the-drain-past-the-first-signal), that is the second `SIGTERM` the runner receives. Nothing signals a mid-run `post-session` hook, so on a bare host where an init process adopts orphans, the hook finishes on its own, but unsupervised. Its timeout budget no longer applies, and a write to the closed log pipe can kill it with `SIGPIPE`, so a hook that must survive a forced exit there should redirect its own output to a file. In the container recipes on this page, the runner is the container's PID 1, so its exit ends the container. Under systemd's default `KillMode=control-group`, the cgroup-wide kill reaches the hook too, as the **Cgroup-wide kills** entry describes. In both cases, treat a forced exit as fatal to the hook and rely on the grace period instead.
* **Process-group-wide signals**, such as `kill -- -<pid>` in a wrapper script, shell job control, or a group-wide watchdog: reach the runner and a mid-`checkout`-hook subprocess, which stays group-attached deliberately, but not a mid-run `post-session` hook or the session child.
* **Cgroup-wide kills**, such as systemd's default `KillMode=control-group` or the `SIGKILL` Kubernetes delivers to the whole container when `terminationGracePeriodSeconds` expires: reach everything, including the hook. Process-group isolation doesn't protect against these, which is why the grace period must cover the whole drain.
* **The hook's own timeout**: when a hook exceeds `--post-session-hook-timeout-sec`, the runner sends `SIGTERM` to the hook's whole process group, then `SIGKILL` two seconds later, so a worker the hook forked, such as tar, rsync, or git, terminates with the wrapper shell instead of surviving as an orphan. The runner's supervision ends once the hook's stdio closes: a worker that redirected its own output to a file and outlives the `SIGTERM` stage is past the runner's reach.

When the drain starts, and again on a forced exit, the runner logs how many `post-session` hooks are still running, so you can tell a quiet drain from one that's mid-snapshot.
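
On a bare host, the redirection might look like this sketch of a snapshot step inside a `post-session` hook. The function name, its arguments, and the use of `tar` are assumptions; take the real paths from your own hook's setup.

```bash theme={null}
# Hypothetical hook step: archive a directory without writing to the log pipe.
# $1: directory to save   $2: archive path   $3: log file
snapshot_dir() {
  local src="$1" dest="$2" log="$3"
  {
    echo "snapshot started"
    # Write to a temporary name so a killed hook leaves no partial file at $dest.
    tar -czf "$dest.tmp" -C "$src" . &&
      mv "$dest.tmp" "$dest" &&
      echo "snapshot finished"
  } >>"$log" 2>&1
}
```

Because all output goes to the file, a closed pipe shouldn't raise `SIGPIPE` during the snapshot. This doesn't protect the hook from a cgroup-wide kill.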

## Keep the base directory and capacity identical across runners

If a runner dies mid-session, the server requeues the session and another runner in the environment picks it up. That runner derives the checkout path from its own `--base-dir` and `--capacity`: `--capacity 1` checks out directly under `--base-dir`, and a `--capacity` above `1` uses per-session worktrees instead. When runners in the same environment use different values for either flag, the resumed session's working directory changes, and absolute paths the agent recorded earlier, in edits, tool calls, or its own notes, point at a location that no longer exists.

Use the same `--base-dir` and `--capacity` on every runner in an environment, and don't use a per-host value such as an instance ID or hostname. Pass both flags explicitly, as the [Kubernetes](#kubernetes) and [Docker Compose](#docker-compose) recipes do, so that neither value depends on a default.

The base directory defaults to `/workspace`, with the exception the [`--base-dir` reference row](/docs/en/self-hosted-environments-reference#runner-cli-flags) records. The runner needs write access to it. At startup, before registering, the runner creates the directory and confirms it can write to it, and exits with `cannot create or write to base directory` when it can't. A runner started as root creates the default `/workspace` itself. For a non-root runner, create the directory and give the runner's user ownership before starting the runner, or point `--base-dir` at a directory that user already owns.
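
For a non-root runner, the preparation could be as small as this sketch, run as root during host or image setup. The function name and the `claude-runner` user are hypothetical.

```bash theme={null}
# Hypothetical helper: create the base directory and hand it to the runner's user.
# $1: the path you pass to --base-dir   $2: the user the runner runs as
prepare_base_dir() {
  mkdir -p "$1" && chown "$2" "$1" && chmod u+rwx "$1"
}

# Example, with an assumed user name:
#   prepare_base_dir /workspace claude-runner
```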

## Reuse a pre-warmed checkout

For large repositories, the clone can dominate session startup. To skip the cold clone, supply a clone yourself at the path where the runner keeps its own. With no [`checkout` hook](/docs/en/self-hosted-environments-configuration#checkout), the runner keeps one canonical clone per repository at `<base-dir>/<repo-owner>/<repo>` and reuses it across sessions:

* **At `--capacity 1`**: the runner fetches the requested ref, detaches `HEAD`, and resets hard to it, which is near-instant when little has changed.
* **At a `--capacity` above `1`**: the runner fetches into that clone, then checks out a separate worktree from it for each session. A pre-warmed clone saves the download but not the checkout.

Supply the clone in the image or on a persistent volume:

* **Clone in the image**: build the clone into your runner image at that path. Every fresh container then starts with the warm clone without reusing a disk.
* **Clone on a persistent volume**: on runners you pre-lock to one user's account with [`--lock-to-account`](/docs/en/self-hosted-environments-reference#runner-cli-flags), point `--base-dir` at a persistent volume, so the disk only ever serves that account. A pre-locked runner never picks up Claude Tag channel sessions, so this option doesn't apply to runners that serve them.

To use a clone outside `--base-dir`, pass its real path to [`--repository-folder`](/docs/en/self-hosted-environments-reference#runner-cli-flags) at `--capacity 1`, such as `--repository-folder acme/api=/volumes/warm/api`. The runner resets the clone's tracked files for each session. Give each runner its own copy, at the same path on every runner. Start each runner on a fresh copy, or pre-lock a fixed-fleet runner with `--lock-to-account`.

What the reuse path does and doesn't guarantee:

* **Clone depth**: build the clone without `--depth`, with or without `--single-branch`. The runner never passes `--depth` when it fetches into a clone with an `origin` remote, even if you set [`CLAUDE_RUNNER_FETCH_DEPTH`](/docs/en/self-hosted-environments-reference#environment-variable-only-settings). With a full clone, each session downloads only the commits the clone lacks. With a shallow clone, a session on a branch that forked before the clone's oldest commit downloads that branch's whole history.
* **Untracked files persist**: at `--capacity 1`, when the runner keeps the clone, untracked files from the locked owner's earlier sessions remain in it after the reset.
* **Per-session directories persist too**: alongside the checkout, the runner creates entries such as these under `<base-dir>/_sessions/` for each session:

  * The session's Claude config directory, with a local copy of the conversation transcript
  * The session's uploaded files, when it has any
  * The session directory, with whatever Claude wrote in it and any leftover worktree or `checkout` hook checkout

  By default the runner leaves these in place when the session ends, so on a disk that outlives the runner process they accumulate. Every session runs as the runner's own user, so any later session that disk serves can read them. If you keep a persistent `--base-dir`, size the volume for that growth. The same applies to any setup that restarts the runner on the same filesystem, including the [Docker Compose recipe](#docker-compose).
* **With `--remove-session-state`, per-session directories don't persist**: start the runner with [`--remove-session-state`](/docs/en/self-hosted-environments-reference#runner-cli-flags) to have it delete each session's per-session directories as the session ends. The deletion is best-effort: the directories stay when the runner is killed before its cleanup runs. The canonical clone and files a session wrote elsewhere on the host, such as the temporary directory, stay regardless.
* **With the git proxy, the reset becomes a checkout**: with [`--use-anthropic-git-proxy`](#use-the-anthropic-git-proxy), the runner sanitizes the clone's `.git/` before each session. It keeps the object store and shallow state, and deletes the index. Without the index, each session starts with a full working-tree checkout instead of a near-instant reset. The runner still fetches into the existing clone rather than cloning the repository again. Submodule pre-warms aren't supported under the proxy.
* **With the git proxy, a `reftable` pre-warm loses its refs**: when the runner sanitizes `.git/` before each session, it keeps `.git/refs/` and removes the `.git/reftable/` directory. A clone pre-warmed in git's `reftable` ref format loses its refs that way, so pre-warm the clone in git's `files` ref format instead.
* **Behind a self-hosted Agent Proxy, a runner that takes another session clones again**: this applies without `--use-anthropic-git-proxy`, at `--capacity 1` with `--drain-grace-sec` above its default of `0`. When the next session starts, the runner deletes an HTTPS clone in `--base-dir`, including untracked files and a clone that you supplied. It then clones again through the [self-hosted Agent Proxy](/docs/en/self-hosted-agent-proxy).
  * Have sessions push their work before they end.
  * To keep your clone, move it outside `--base-dir` and pass its path to the runner's [`--repository-folder` flag](/docs/en/self-hosted-environments-reference#runner-cli-flags).
* **Long clones time out**: if a clone or fetch takes over 30 minutes, the session fails to start.
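
A minimal sketch of a pre-warm that follows the depth and ref-format points above. The function name and the example URL are hypothetical. Run it as the runner's user so that user owns the clone.

```bash theme={null}
# Hypothetical helper: clone to <base-dir>/<repo-owner>/<repo>.
# $1: remote URL   $2: base directory   $3: repo owner   $4: repo name
prewarm_clone() {
  # No --depth, so the clone is full. git clone names the remote "origin" by default.
  # The variable asks for the "files" ref format; git versions without
  # reftable support ignore it and use "files" anyway.
  GIT_DEFAULT_REF_FORMAT=files git clone --quiet "$1" "$2/$3/$4"
}

# Example, with an assumed URL:
#   prewarm_clone https://git.example.com/acme/api.git /workspace acme api
```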

### Confirm that the runner uses your clone

To confirm that the runner uses your clone, start it with [`--log-level debug`](/docs/en/self-hosted-environments-reference#runner-cli-flags) and start a session on the repository. The runner logs `Prefetched repo found at` and the clone's path. If it logs `No prefetched repo, fresh init at` instead, it found no usable clone at the path in that line. Check that your clone is at that path, owned by the runner's user, with a remote named `origin`.

If the runner finds your clone and sessions still start slowly, check whether the clone is shallow.
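
These checks can be sketched as one hypothetical function. It assumes you run it as the runner's user, and it covers only the conditions listed here, so it may not match every check the runner makes.

```bash theme={null}
# Hypothetical helper: report the first problem with the clone at $1, or "ok".
check_clone() {
  local dir="$1"
  if [ ! -d "$dir/.git" ]; then
    echo "no clone at this path"
  elif [ ! -O "$dir" ]; then
    # -O tests ownership by the current user, assumed to be the runner's user.
    echo "not owned by this user"
  elif ! git -C "$dir" remote get-url origin >/dev/null 2>&1; then
    echo "no remote named origin"
  elif [ "$(git -C "$dir" rev-parse --is-shallow-repository)" = true ]; then
    echo "clone is shallow"
  else
    echo "ok"
  fi
}
```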

## Prepare your runners for a Claude Code update

Before you update runners to Claude Code v2.1.345 or later, update one runner in a [test environment](/docs/en/self-hosted-environments-quickstart#set-up-an-environment-and-runner), and check that a session can commit, push, and resume. Make the changes that match your setup before you update the rest:

* **Company root certificates**: v2.1.347 checks them more strictly. If your test runner can't register, get the certificate reissued and replace the old copy.
* **Unsaved work**: save it in your `post-session` hook for [every exit reason](/docs/en/self-hosted-environments-configuration#post-session). If you use [`--push-outcome-on-release`](/docs/en/self-hosted-environments-reference#runner-cli-flags), give each session a new disk.
* **Amazon Bedrock or Google Cloud settings**: delete them from the runner image's managed settings file unless you want sessions to bill your cloud account.
* **Hooks that block tool calls**: [`--trust-workspace false`](/docs/en/self-hosted-environments-reference#runner-cli-flags) ignores a repository's hooks. If you use it, add those hooks to [managed settings](/docs/en/managed-settings#choose-a-delivery-mechanism): the runner image's file, and server-managed settings if you have them.
* **Wrapper scripts, for Claude Code or `git`**: pass on every argument you don't block on purpose, and every environment variable except your own secrets. If sessions use your own API key or an LLM gateway, keep your Claude Code wrapper's list of variables. Add `CLAUDE_CODE_IGNORE_PERSISTED_TRUST` and the variables that [v2.1.339](/docs/en/changelog#2-1-339) and [v2.1.341](/docs/en/changelog#2-1-341) name. Update any copy of Claude Code that the wrapper starts.
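
For the general wrapper case, a minimal sketch forwards all arguments and drops only named secrets. The function name and the two secret names are hypothetical. Replace `<path-to-claude>` with the path of the Claude Code binary your wrapper starts. It doesn't cover the case where you keep a list of variables for your own API key or an LLM gateway.

```bash theme={null}
# The binary this wrapper starts.
REAL_CLAUDE='<path-to-claude>'

# Hypothetical helper: replace this shell with the real binary.
run_claude() {
  # env -u removes only these hypothetical secrets; "$@" keeps arguments intact.
  exec env -u DEPLOY_TOKEN -u REGISTRY_PASSWORD "$REAL_CLAUDE" "$@"
}
```

End the wrapper script with `run_claude "$@"`. Removing secrets by name means that variables added by a later release pass through without a wrapper change.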

For other changes, such as to the sandbox, plugins, and permission rules, see the [changelog](/docs/en/changelog).

## Pin the version

Each session's child process runs the runner's own binary by default, and the runner turns off auto-update inside the sessions it spawns. With that default, every session runs the version you installed on the host or built into the image. A host-level update takes effect the next time the runner starts.

Choose which version your sessions run and when it changes:

* **Before you pin a version**: check that it supports every model that your sessions use, such as [v2.1.354 or later for the 5.6 models](/docs/en/model-config#model-aliases). If a model requires a newer version, the server rejects requests for it with [Claude Code does not support this model](/docs/en/errors#claude-code-does-not-support-this-model), which names the minimum version.
* **To hold a fleet on one version**: build the image with a pinned version, or on a bare host [install a specific version](/docs/en/setup#install-a-specific-version) and [disable auto-updates](/docs/en/setup#disable-auto-updates)
* **To upgrade a fixed fleet**: read the [changelog](/docs/en/changelog) entries between your version and the one you're installing, then install the newer version or rebuild the image and restart the runners
* **To upgrade on-demand runners**: read the [changelog](/docs/en/changelog) entries between your version and the one you're installing, then change the image your [`spawn-runner` hook](/docs/en/self-hosted-environments-configuration#the-spawn-runner-hook) starts. Each new runner gets the new version. A runner that's already up, including a standby runner that [`--min-idle`](/docs/en/self-hosted-environments-reference#orchestrator-cli-flags) started, keeps its version until it exits. Don't restart it, because its work order is single-use.
* **If sessions start a different binary**: if you use [`--exec-path`](/docs/en/self-hosted-environments-reference#runner-cli-flags) or a [`command` hook](/docs/en/self-hosted-environments-configuration#command) to start a Claude Code binary other than the runner's own, sessions run that binary's version. Update that binary when you update the runner.
* **Plugins**: plugin marketplaces don't auto-update either; set `FORCE_AUTOUPDATE_PLUGINS=1` in the runner's environment to let plugins auto-update while the binary stays pinned
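
To catch a version that's too old before rollout, an image build could compare versions with a sketch like this one. The function name is hypothetical. It assumes a `sort` that supports `-V` and that `claude --version` prints the version number as its first field.

```bash theme={null}
# Hypothetical helper: succeed if version $1 is at least version $2.
version_at_least() {
  # After a version sort, the minimum comes first when $1 >= $2.
  [ "$(printf '%s\n%s\n' "$2" "$1" | sort -V | head -n 1)" = "$2" ]
}

# Example, under the assumed output format:
#   version_at_least "$(claude --version | cut -d ' ' -f 1)" 2.1.354 || echo "too old"
```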

### Update runners for auto mode

Auto mode's checks are moving from Claude Code to the server. Update runners before [February 16, 2027](/docs/en/auto-mode-classifier-billing#when-the-fallback-ends). First try these steps on one runner in its own [test environment](/docs/en/self-hosted-environments-quickstart#set-up-an-environment-and-runner).

If you use [on-demand runners](/docs/en/self-hosted-environments-configuration#on-demand-runners), make these changes in the image and environment variables that your `spawn-runner` hook uses. Don't restart these runners. Wherever these steps say to restart, start a new session on a newly started runner instead.

1. **Check your gateway.** If you use a proxy or gateway, make sure it [passes auto mode's checks through](/docs/en/auto-mode-classifier-billing#make-the-session-eligible).
2. **Update Claude Code** to the [latest version](#pin-the-version) (v2.1.345 at minimum), including on runners with server-side checks on.
3. **Remove settings that turn the checks off:**
   * `CLAUDE_CODE_AUTO_MODE_SERVER=0`
   * `CLAUDE_CODE_DISABLE_EXPERIMENTAL_BETAS=1`. If your gateway or cloud provider needs this, keep it and set `CLAUDE_CODE_AUTO_MODE_SERVER=1` in the runner's environment, or in managed settings if you set it there.

     If sessions call the Anthropic API directly or through `HTTPS_PROXY`, remove `CLAUDE_CODE_DISABLE_EXPERIMENTAL_BETAS` once any proxy accepts [beta features](/docs/en/llm-gateway-protocol#disable-pre-release-capabilities), because `CLAUDE_CODE_AUTO_MODE_SERVER=1` doesn't override it there.
4. **Copy connection settings from your repositories to your runners.** After the checks move to the server, auto mode can't use connection settings that come only from a repository's [Claude Code settings](/docs/en/settings#settings-files-and-who-they-affect). If yours set any of these and you trust them, set them on the runner too, where they apply to every repository:

   * **Amazon Bedrock or Google Cloud:** [follow this guide](/docs/en/self-hosted-environments-configuration#send-model-requests-to-bedrock-or-agent-platform).
   * **A proxy or certificates** (such as `HTTPS_PROXY` or `NODE_EXTRA_CA_CERTS`): add them to the runner's environment variables.

   Don't set a gateway address (`ANTHROPIC_BASE_URL`) on the runner, because the runner overwrites it.
5. **Check your [wrapper script](/docs/en/self-hosted-environments-configuration#wrapper-scripts).** If it passes only certain environment variables to Claude Code, add `CLAUDE_CODE_AUTO_MODE_SERVER` and any you set in step 4.
6. **Restart the runner when it's idle,** and [confirm that server-side checks are on](#check-auto-mode-server-review). This test won't tell you if you missed step 4. If the runner logs `Claude Code started without`, follow its advice.
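
To spot the variables from steps 3 and 4 in a runner's environment, a rough filter like this hypothetical one may help. It assumes a Linux host and sees only environment variables, so check managed settings separately.

```bash theme={null}
# Hypothetical helper: print the NAME=value lines on stdin that need review.
auto_mode_vars_to_review() {
  # "|| true" keeps the exit status at 0 when nothing matches.
  grep -E '^(CLAUDE_CODE_AUTO_MODE_SERVER=0|CLAUDE_CODE_DISABLE_EXPERIMENTAL_BETAS=1)$|^ANTHROPIC_BASE_URL=' || true
}

# Example, where <pid> is the runner's process ID:
#   tr '\0' '\n' < /proc/<pid>/environ | auto_mode_vars_to_review
```

A match on `CLAUDE_CODE_DISABLE_EXPERIMENTAL_BETAS=1` can be intentional, as step 3 describes.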

**Update your other runners** the same way. Before you restart them, have sessions [push their work](#resumed-sessions-lose-unpushed-work).

**If sessions break,** have them push their work, undo these changes, and restart the runner when it's idle. This rollback works only until February 16, 2027.

## Scale the fleet

Your orchestrator decides when to add or remove runners. Because of the [one-owner-per-runner lock](/docs/en/self-hosted-environments#runner-lifecycle), the minimum replica count is the number of users and Claude Tag agents you expect to be active concurrently; `--capacity` controls parallelism within one owner's sessions, not across owners.

Two scaling approaches are available:

* **Fixed fleet**: run a static set of runner replicas and scale on the [Prometheus metrics](/docs/en/self-hosted-environments-reference#prometheus-metrics) each runner serves
* **On-demand runners**: run the `claude self-hosted-runner orchestrator` subcommand, which polls Anthropic for sessions that are queued with no runner available and invokes your `spawn-runner` hook to boot one per session. See [On-demand runners](/docs/en/self-hosted-environments-configuration#on-demand-runners).

### Release idle sessions on a fixed fleet

If sessions stay queued on a fixed fleet while every runner is online, idle sessions may be the cause. By default, a session keeps its slot after its turn finishes, and its runner stays locked to that session's [owner](/docs/en/self-hosted-environments#key-concepts). Other owners' sessions can't use that runner's free slots. If your team's [cloud scheduled task](/docs/en/routines) starts a new session at each run, its idle sessions can fill every slot.

To check, read `claude_code_self_hosted_runner_session_idle_seconds` in each runner's [Prometheus metrics](/docs/en/self-hosted-environments-reference#prometheus-metrics). Each session a runner holds has its own series: `0` while the session is busy, otherwise the seconds since it went idle. Choose the idle time you'd allow: longer than the pauses people take mid-task, and short enough that each run is released before the scheduled task's next one starts. Then compare each series with that time:

* **Series above that time, such as `1800` for 30 minutes**: idle sessions hold those slots, so set `--release-idle-session-min`
* **Every series below it**: no session has been idle that long. Add runners, or set [`--kill-session-after-min`](/docs/en/self-hosted-environments-reference#runner-cli-flags) for [sessions that never go idle](#some-sessions-don’t-count-as-idle).
* **A runner with no series**: no session holds it. See **Sessions stay queued** under [Troubleshooting](#troubleshooting).
* **A runner whose metrics don't answer**: its process may have exited. See **An environment that looks healthy** under [When the runner exits](#when-the-runner-exits).
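
The comparison can be sketched for one runner's metrics text. The function name and messages are hypothetical. It assumes that samples carry no trailing timestamp and that `/metrics` is served on the health port.

```bash theme={null}
# Hypothetical helper: summarize idle sessions from metrics text on stdin.
# $1: the idle time you'd allow, in seconds
idle_summary() {
  awk -v limit="$1" '
    /^claude_code_self_hosted_runner_session_idle_seconds[ {]/ {
      total++
      # Assumption: the last field is the value.
      if ($NF + 0 > limit + 0) idle++
    }
    END {
      if (total == 0) print "no sessions"
      else print idle + 0 " of " total " sessions idle past the limit"
    }
  '
}

# Example, for 30 minutes on the default port:
#   curl -s http://localhost:8080/metrics | idle_summary 1800
```

Empty input also prints `no sessions`, so confirm that the endpoint answered before you read that result as a runner with no series.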

To release idle sessions, start every runner with [`--release-idle-session-min`](/docs/en/self-hosted-environments-reference#runner-cli-flags) and that time in minutes, such as `--release-idle-session-min 30`. The runner then releases any session that stays idle that long, whether a scheduled task or a person started it, unless you [hold it for processes it left running](#keep-an-idle-session-while-its-processes-run).

* **Unpushed work**: a released session resumes at its next message, without the work it hadn't pushed. To keep its commits, see [Resumed sessions lose unpushed work](#resumed-sessions-lose-unpushed-work).
* **Runner exits**: a runner that releases its last session starts a [normal exit](#when-the-runner-exits). Have your supervisor restart it on a fresh filesystem, as [Harden your deployment](#harden-your-deployment) describes.
* **Sessions that never go idle**: also set [`--kill-session-after-min`](/docs/en/self-hosted-environments-reference#runner-cli-flags), because [some sessions don't count as idle](#some-sessions-don’t-count-as-idle).

### Keep an idle session while its processes run

To keep an idle session until processes it left on your host finish, such as `nohup` jobs, start the runner with [`--hold-idle-file`](/docs/en/self-hosted-environments-reference#runner-cli-flags) and keep touching that file from the host. Requires Claude Code v2.1.311 or later.

These steps assume a non-root runner on a host. If your runner runs as `root`, its sessions can touch the file themselves, so run it as a dedicated user first.

**1. Create a directory for the file**

Create a local directory, such as `/var/lib/claude-hold`, with mode `755`, owned by a user other than the runner's, such as `root`. The runner and its sessions share one OS user, so check that this user can't write to the directory or its parent directories.
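One way to run that check is to walk from the directory up to `/` and print every level the current user can write to. This is a minimal sketch, and the `writable_dirs` name is hypothetical.

```bash theme={null}
# As root, create the directory with mode 755:
#   install -d -m 755 -o root -g root /var/lib/claude-hold

# Hypothetical helper: print each directory, from $1 up to the top of the
# path, that the current user can write to. No output means none.
writable_dirs() {
  dir=$1
  while :; do
    if [ -w "$dir" ]; then
      echo "$dir"
    fi
    parent=$(dirname "$dir")
    # dirname returns its input unchanged at the top of the path.
    if [ "$parent" = "$dir" ]; then
      break
    fi
    dir=$parent
  done
}
```

Run `writable_dirs /var/lib/claude-hold` as the runner's user and expect no output. A writable parent matters because that user could rename the directory and put its own in its place.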

**2. Start the runner**

From your shell, start the runner with `--hold-idle-file`, `--release-idle-session-min`, and `--max-hold-min`. Point `--hold-idle-file` at a regular file in that directory. Replace `<writable-dir>` as the [quickstart](/docs/en/self-hosted-environments-quickstart#set-up-manually) describes.

This example releases idle sessions after 30 minutes and releases a held session at most 4 hours after it went idle:

```bash theme={null}
claude self-hosted-runner \
  --environment-secret-file /etc/claude/environment-secret \
  --base-dir '<writable-dir>' \
  --release-idle-session-min 30 \
  --hold-idle-file /var/lib/claude-hold/hold-idle \
  --max-hold-min 240
```

Set [`--max-hold-min`](/docs/en/self-hosted-environments-reference#runner-cli-flags), the cap on a hold, above `--release-idle-session-min`, or nothing is held.

**3. Touch the file while the processes run**

While the processes run, `touch` the file from the host as the directory's owner, more often than every three minutes. The first `touch` creates the file. For example, add this line to `root`'s crontab:

```text theme={null}
* * * * * pgrep -x nightly-build > /dev/null && touch /var/lib/claude-hold/hold-idle
```

The line runs once a minute and touches the file while any process named `nightly-build` runs, so a session that starts one stays held up to the cap. Replace the `pgrep` check with however your host finds what sessions left running.

The check must stop matching when those processes finish. Otherwise, every idle session on that runner stays held until the cap.

**4. Confirm the hold**

While the processes run, check that the file's modification time stays under three minutes old.

When a session's idle time runs out, look for `idle release held` in the runner's log. If you don't see it, read `leftover-hold=` in the `watchdog config` line that the runner logs at startup, which shows the file and cap, or why nothing is held.

Three minutes after the last `touch`, the hold ends. Within about a minute more, the log shows `idle release no longer held` and the runner releases the session.
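Both checks can be scripted. This minimal sketch assumes GNU `find`, where `-mmin -3` matches a file modified less than three minutes ago, and a runner log saved to a file. The function names are hypothetical.

```bash theme={null}
# Hypothetical helper: report whether the hold file was touched recently.
hold_status() {
  if [ ! -f "$1" ]; then
    echo "missing"
  elif [ -n "$(find "$1" -mmin -3)" ]; then
    echo "fresh"
  else
    echo "stale"
  fi
}

# Hypothetical helper: print the last five hold-related lines in the log.
hold_log_lines() {
  grep -E 'idle release (no longer )?held|leftover-hold=' "$1" | tail -n 5
}
```

For example, run `hold_status /var/lib/claude-hold/hold-idle` while the processes run, then pass your runner's log path to `hold_log_lines`.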

Even while the file keeps changing, a hold can end, in cases such as these:

* **Past the cap**: `--max-hold-min` runs out. To hold longer, raise it
* **Forced releases**: you set [`--retire-at`](/docs/en/self-hosted-environments-reference#runner-cli-flags), [`--defer-shutdown-max-min`](/docs/en/self-hosted-environments-reference#runner-cli-flags), or [`--kill-session-after-min`](/docs/en/self-hosted-environments-reference#runner-cli-flags), and that limit arrives. To hold longer, set a later limit

## Known issues and limitations

This release has the following limitations. Each entry includes a workaround where one exists.

### Connector traffic leaves your network

Anthropic calls connector tools from its own infrastructure rather than from your runner. Connector tools are the claude.ai connectors, such as GitHub, Slack, and Linear. When Claude uses a connector in a self-hosted session, that traffic goes through `api.anthropic.com` rather than originating inside your network boundary.

To keep a connector out of self-hosted sessions, filter it with the [`allowedMcpServers` and `deniedMcpServers` policy settings](/docs/en/managed-mcp#policy-based-control-with-allowlists-and-denylists). Claude Code applies these settings to the connectors Anthropic delivers as well as to the servers you seed from the runner host and the servers users add, so if you deploy an allowlist for other servers, Claude Code blocks delivered connectors too. To keep connectors available alongside a URL-based allowlist, add entries that match the Anthropic proxy paths for delivered connectors:

* `https://api.anthropic.com/v2/ccr-sessions/*`
* `https://api.anthropic.com/v1/code/sessions/*`
* `https://api.anthropic.com/v1/code/mcp/*`
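As a minimal sketch, the snippet below prints a settings fragment that allows one of your own servers alongside those three paths. It assumes URL entries use a `serverUrl` key, so confirm the entry format against the policy settings page. The `mcp.example.com` host and the function name are placeholders.

```bash theme={null}
# Hypothetical helper: print an allowlist fragment to merge into your policy.
# Assumption: URL entries use the "serverUrl" key.
# mcp.example.com stands in for one of your own servers.
print_allowlist() {
  cat <<'EOF'
{
  "allowedMcpServers": [
    { "serverUrl": "https://mcp.example.com/*" },
    { "serverUrl": "https://api.anthropic.com/v2/ccr-sessions/*" },
    { "serverUrl": "https://api.anthropic.com/v1/code/sessions/*" },
    { "serverUrl": "https://api.anthropic.com/v1/code/mcp/*" }
  ]
}
EOF
}

print_allowlist
```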

If tool traffic must stay inside your network, run the equivalent tools as local MCP servers on the runner image instead. See [MCP servers](/docs/en/self-hosted-environments-configuration#mcp-servers).

### Some sessions don't count as idle

While a session doesn't count as idle, it keeps its slot past the `--release-idle-session-min` limit, so also set `--kill-session-after-min`.

A session counts as idle after its turn ends or while its turn waits on its user, but not in cases such as these:

* Its turn has ended and it isn't waiting on its user, but a background task keeps running
* Its turn waits on an approval that a non-MCP tool requests while that tool runs
* Its turn waits on an MCP server's [`elicitation/create` request](/docs/en/mcp#respond-to-mcp-elicitation-requests)

`--kill-session-after-min` is a backstop for runaway sessions. On a runner on v2.1.260 or later, a session that reaches the limit isn't terminated outright. The runner gives it a grace window, 15 minutes by default, which you can change with [`SELF_HOSTED_RUNNER_MAX_LIFETIME_GRACE_MS`](/docs/en/self-hosted-environments-reference#environment-variable-only-settings):

* If the session is waiting on its user, the runner releases it. If its turn has ended and it holds only background tasks, the runner waits up to 60 seconds for those tasks to finish and then releases it. The session resumes when its user sends their next message.
* If a turn is still running, the runner waits for the turn to finish, or for the session to next wait on its user, and then releases it.
* If the session is still on the runner when the grace window ends, the runner terminates it, and any running turn's work is lost. For example, a session can stay on the runner until then if its turn waits on an approval that a non-MCP tool requests while that tool runs. A session can also stay there while its turn waits on an MCP server's `elicitation/create` request.

A released session resumes from a fresh clone, so work it hadn't pushed is gone either way; see [Resumed sessions lose unpushed work](#resumed-sessions-lose-unpushed-work). Before v2.1.260, the runner terminated every session at the limit, after waiting at most the grace window for a running turn to finish.

Set the flag above your longest expected session, such as `--kill-session-after-min 480` for 8 hours. To free slots from conversations that go idle, use `--release-idle-session-min` instead.
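The two flags cover different cases, so a runner can set both. This minimal sketch releases idle sessions after 30 minutes, caps any session at 8 hours, and widens the grace window to 30 minutes. It assumes the grace variable takes milliseconds, as its `_MS` suffix suggests, and the `start_runner` name is hypothetical.

```bash theme={null}
# Hypothetical wrapper: $1 is a base directory the runner can write to.
start_runner() {
  # Assumption: the grace window is in milliseconds (30 min x 60 s x 1000).
  SELF_HOSTED_RUNNER_MAX_LIFETIME_GRACE_MS=$((30 * 60 * 1000)) \
    claude self-hosted-runner \
      --environment-secret-file /etc/claude/environment-secret \
      --base-dir "$1" \
      --release-idle-session-min 30 \
      --kill-session-after-min 480
}
```

With these values, a session that never goes idle stays on the runner for at most about 510 minutes: the 480-minute limit plus the 30-minute grace window.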

### Resumed sessions lose unpushed work

A session that resumes on a fresh runner loses the work it hadn't pushed, because that runner clones the repository again from its starting branch.

To keep committed work, set [`--push-outcome-on-release`](/docs/en/self-hosted-environments-reference#runner-cli-flags) on every runner in the environment. A runner with the flag makes a best-effort push of the session's outcome branches before it releases, and the resumed session starts from those commits. A runner without it resumes the session from its starting branch. The push uses the runner host's own git credentials, including on a runner that uses [Anthropic-managed git](#use-the-anthropic-git-proxy).

> [!WARNING]
>
> Before you set the flag, restrict who can push to `claude/*` refs on the source remote. On resume, the runner fetches the previously pushed branch without verifying who pushed it.
>
> Behind a self-hosted Agent Proxy, see [Git and GitHub limits behind a self-hosted Agent Proxy](/docs/en/self-hosted-agent-proxy-deploy#git-and-github-limits-behind-a-self-hosted-agent-proxy) first.

Even with the flag set, save this work another way:

* **Uncommitted changes**: these are still lost. See [Prompt sessions to push their work](/docs/en/self-hosted-environments-configuration#prompt-sessions-to-push-their-work).
* **Repositories checked out via a [`checkout` lifecycle hook](/docs/en/self-hosted-environments-configuration#checkout)**: these aren't pushed. Snapshot them from the [`post-session` hook](/docs/en/self-hosted-environments-configuration#post-session).
* **Commits in a session that someone archives or deletes, or whose runner they release from the session's menu**: don't count on the flag's push. To save them, push `HEAD` to a rescue branch from a [`post-session` hook](/docs/en/self-hosted-environments-configuration#post-session). The example there pushes only after a snapshot commit, so make yours push even when nothing is uncommitted.
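The rescue push can be sketched as a function your `post-session` hook calls once per repository. It commits only when the tree is dirty, but pushes every time. The function name, the commit identity, the `origin` remote name, and the way your hook finds the repository path and session ID are all assumptions.

```bash theme={null}
# Hypothetical helper: $1 is the repository path, $2 the rescue branch name.
rescue_push() {
  repo=$1
  branch=$2

  # Snapshot uncommitted changes, if any. The identity is a placeholder.
  if [ -n "$(git -C "$repo" status --porcelain)" ]; then
    git -C "$repo" add -A &&
      git -C "$repo" -c user.name='Runner rescue' -c user.email='rescue@example.com' \
        commit -q --no-verify -m 'Snapshot uncommitted work' ||
      echo "snapshot failed for $repo" >&2
  fi

  # Push outside the "if", so commits are saved even when the tree is clean.
  # Assumption: the source remote is named origin.
  git -C "$repo" push -q --no-verify origin "HEAD:refs/heads/$branch"
}
```

Give each session its own branch name, such as `rescue/<session-id>`, so pushes from different sessions don't collide. `git add -A` stages every file that `.gitignore` doesn't exclude, so check that this can't publish secrets.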

### Additional limitations

* **A command cut off by a lost runner can run again**: when the session resumes on another runner, Claude sees the interrupted tool call with a result saying its outcome is unknown, so it can choose to repeat the command.
* **A repository added mid-session can fail to clone**: Claude clones it with `git clone` over HTTPS. On a runner without [`--use-anthropic-git-proxy`](#use-the-anthropic-git-proxy), the clone fails with a git authentication error if nothing on the host can read the repository.
  * **When you create a session**: select every repository it needs, so the runner or your `checkout` hook clones them instead of Claude.
  * **If the clone fails**: see [Configure git](#configure-git) for ways to give sessions access to the repository.
  * **When the session resumes**: a [`checkout` hook](/docs/en/self-hosted-environments-configuration#checkout) runs for the added repository too, with [`CLAUDE_RUNNER_REPO_REF`](/docs/en/self-hosted-environments-configuration#checkout) empty, so make your hook handle that.
* **Some connectors don't appear in self-hosted sessions**: a connector you haven't yet connected in claude.ai Settings isn't listed in a self-hosted session. Connect it in Settings first. Start a fresh session to pick up a newly added connector.
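For the empty `CLAUDE_RUNNER_REPO_REF` case above, one option is to fall back to the remote's default branch. This is a minimal sketch rather than a complete `checkout` hook: the function name is hypothetical, it assumes your hook already knows the repository URL and target directory, and it leaves the checkout on a detached `HEAD`.

```bash theme={null}
# Hypothetical helper: $1 is the repository URL, $2 the target directory.
checkout_ref() {
  # ":-" covers both unset and empty. Fetching HEAD from the remote
  # gets the commit its default branch points to.
  ref=${CLAUDE_RUNNER_REPO_REF:-HEAD}

  git init -q "$2" || return 1
  # Add origin, or update its URL if the directory already has one.
  git -C "$2" remote add origin "$1" 2>/dev/null ||
    git -C "$2" remote set-url origin "$1" || return 1
  git -C "$2" fetch -q origin "$ref" &&
    git -C "$2" checkout -q --detach FETCH_HEAD
}
```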

### Report an issue

For issues with self-hosted environments, contact your Anthropic account team.

## Troubleshooting

For guided diagnosis, run the `doctor` subcommand on the runner host. It starts an interactive Claude Code session with the runner's logs and state attached. Sign in with `claude auth login` on that host first so the session can query your environment, its runners, and its queued sessions. Without that sign-in, for example when the host authenticates with an API key, the session is limited to the local health endpoint, metrics, and the runner's log, and it reads the log only if you started the runner with `--log-file`.

```bash theme={null}
claude self-hosted-runner doctor
```

Common issues:

* **Runner doesn't appear in the environment**: confirm the host can reach `api.anthropic.com` over HTTPS and the environment secret is current. The runner logs `[runner:fatal]` with the rejection reason on auth failure.
* **Runner exits at startup with `cannot create or write to base directory`**: the runner can't create or write to `--base-dir`, which defaults to `/workspace`. Fix the directory's ownership or point `--base-dir` at a writable path, as described in [Keep the base directory and capacity identical across runners](#keep-the-base-directory-and-capacity-identical-across-runners). If the runner instead logs `[runner:fatal]` saying the base directory check timed out, the directory is on a hung NFS or CSI mount. Check mount health rather than permissions. The runner prints both of these startup failures to stderr before it opens `--log-file`, so look for them in the terminal or your platform's container logs rather than the log file. Before v2.1.225, the runner didn't check the base directory at startup, and this misconfiguration failed sessions after pickup instead.
* **Runner exits at startup with `RegisterRunner failed:` and a TLS certificate error**: the error can be `self signed certificate in certificate chain`, for example. The runner doesn't trust the certificate authority (CA) behind the certificate it received, as happens behind a TLS-inspecting proxy. Set [`NODE_EXTRA_CA_CERTS`](/docs/en/network-config#custom-ca-certificates) in the runner's environment to a PEM file with the proxy's root CA.

  Sessions inherit the variable, so you don't need to set it again for them. Git doesn't read it: for clones through that proxy, set [`GIT_SSL_CAINFO`](#trust-a-private-certificate-authority-with-anthropic-managed-git) too.
* **Your start script prints a write error containing `Resource temporarily unavailable` and exits**: your script shares its stdout or stderr with the `claude self-hosted-runner` or [orchestrator](/docs/en/self-hosted-environments-configuration#on-demand-runners) process it starts, which has switched that shared pipe or socket to non-blocking mode. When the pipe is full, a write from your script fails with this operating-system error instead of waiting, and under `set -e` the script exits.

  To stop the error, send the runner's or orchestrator's output to a file that your script's user can create. Append `>> "$HOME/claude-runner.log" 2>&1` to the command that starts it, ahead of any `&` that backgrounds it, and replace `<writable-dir>` as the [quickstart](/docs/en/self-hosted-environments-quickstart#set-up-manually) describes:

  ```bash theme={null}
  claude self-hosted-runner --environment-secret-file /etc/claude/environment-secret --base-dir '<writable-dir>' >> "$HOME/claude-runner.log" 2>&1
  ```

  Your script's own output still goes where it went before, while what the runner writes to stdout and stderr, its startup errors included, goes to that file. Use this shell redirect rather than [`--log-file`](/docs/en/self-hosted-environments-reference#runner-cli-flags) alone, which mirrors the log to a file while the runner keeps writing to stdout and stderr. If you already pass `--log-file`, keep it as well, because the redirect doesn't change what that file receives.
* **Orchestrator logs `poll failed:` with a TLS certificate error and keeps retrying**: the orchestrator doesn't trust the CA behind the certificate it received, as happens behind a TLS-inspecting proxy. Set [`NODE_EXTRA_CA_CERTS`](/docs/en/network-config#custom-ca-certificates) in the orchestrator's environment to a PEM file with the proxy's root CA. Set it for the runners your `spawn-runner` hook starts too.

  For example, a line can end `poll failed: self signed certificate in certificate chain — retrying in 1s`, with the TLS library's words between the colon and the dash. To confirm the fix, check that `connected` is `true` in the orchestrator's [`/healthz`](/docs/en/self-hosted-environments-reference#health-endpoint) body.
* **Sessions stay queued**: every online runner may be locked to a different owner. Check each runner's `claude_code_self_hosted_runner_locked_account` [metric](/docs/en/self-hosted-environments-reference#prometheus-metrics) or the `locked_account` field of its `[runner:health]` log line to see who holds it. Both show the owner's email only after the runner has been issued a session token carrying an `act.email` claim, which a Claude Tag agent's sessions never do. Without the claim, the runner emits no `locked_account` series and logs `locked_account=yes`, which tells you the runner is locked but not to which owner. Add replicas, or wait for an existing runner to drain and restart. If the environment uses on-demand runners, check the orchestrator instead; see [On-demand runners](/docs/en/self-hosted-environments-configuration#on-demand-runners).
* **Sessions fail immediately after pickup**: open the session in claude.ai/code to see the error. If the error shows that git couldn't authenticate, check the runner's [git credentials](#configure-git). On a runner started with `--use-anthropic-git-proxy`, see [When sessions fail to start on a runner with the git proxy](#when-anthropic-doesnt-serve-a-session).

  An unwritable base directory stops the runner at startup instead of failing sessions. See the **Runner exits at startup with `cannot create or write to base directory`** entry in this list.
* **A session is picked up, but Claude never answers its first message**: if your runners reach `api.anthropic.com` through a proxy, configure it to pass the session's `/worker/events/stream` response through as it arrives. Raising the runner's timeouts doesn't help. To confirm the cause in the runner's log, see [A session is picked up, but Claude never answers its first message](#when-a-sessions-first-message-is-never-answered).
* **Sessions fail to start on a runner that set `--use-anthropic-git-proxy`**: look in the runner's log for `access denied by the git proxy`, or for a git error that names an `api.anthropic.com` address containing `/git_proxy/`. To tell whether Anthropic served the session and fix the cause, see [When sessions fail to start on a runner with the git proxy](#when-anthropic-doesnt-serve-a-session).
* **Sessions can't reach the network through an authenticating egress proxy**: when the source you set with [`--proxy-authorization-command` or `--proxy-authorization-file`](#authenticate-to-an-egress-proxy) fails, times out after 30 seconds, or yields an empty value, the runner answers that connection `502 Bad Gateway` and logs why. The runner redacts the command's stderr in that log and never logs the header value. With `--proxy-authorization-command`, run the command yourself on the host to confirm it prints the whole header value on stdout. If the runner instead exits at startup with `could not start the proxy-authorization listener`, it couldn't open its loopback listener.
* **Runner logs `Poll failed` lines containing `rejecting the malformed poll response`**: the runner received a work-poll response whose body isn't the queue's expected JSON. One cause is an intercepting proxy or a captive portal answering with its own page. If the runner connects through a proxy, configure the proxy to pass responses from `api.anthropic.com` through unaltered.

  The runner rejects the malformed response, counts it under the `transport` kind of the `claude_code_self_hosted_runner_poll_errors_total` [metric](/docs/en/self-hosted-environments-reference#prometheus-metrics), and retries on the failed-poll schedule described in [Session lifecycle](/docs/en/self-hosted-environments#session-lifecycle). The runner keeps serving its live sessions. Before v2.1.246, the runner read such a response as an empty work queue, which could end its live sessions or make it exit.
* **A session fails with `couldn't be found in the remote repository` or `couldn't find remote ref`**: look for the branch on your git host. Search for exactly the name in the message.

  The session's error includes `Retrying will fail the same way until you fix the missing branch described below.` When the error names the branch, the text under `Last output before exit:` reads:

  ```text theme={null}
  The branch '<ref>' couldn't be found in the remote repository <repo>. If it was never pushed, push it. If it was deleted after a merge, restore it from its pull request. Then send a new message, or start a new session from a branch that has been pushed. (couldn't find remote ref)
  ```

  * **The branch isn't on the host**: push it if it was never pushed, or restore it from its pull request if it was deleted after a merge.
  * **The branch exists and you don't administer the runner**: send the runner's administrator the full message and tell them the branch exists.
  * **The branch exists and the runner has a `checkout` hook**: a git command in your hook can print `couldn't find remote ref` to stderr before the hook exits non-zero. Find that command, and correct the ref it asks for or the remote it fetches from. The runner passes your hook the revision the session asked for as [`CLAUDE_RUNNER_REPO_REF`](/docs/en/self-hosted-environments-configuration#checkout).
  * **The branch exists and the runner has no `checkout` hook**: the runner fetches the branch itself. If a [`--git-host-rewrite`](#rewrite-git-urls-for-private-networks) applies to the repository, confirm that the host it rewrites to has the branch under the same name, and push the branch there if it doesn't.
  * **The branch exists and the runner is older than v2.1.301**: upgrade the runner as described in [Pin the version](#pin-the-version), so that a different failure shows its own error. Before v2.1.301, other failures with `couldn't find remote ref` in their error output were also reported as a deleted branch.

  Once the runner is upgraded or the cause is fixed, send the session a new message, or start a new session from a branch that has been pushed. If none of these checks finds the cause, [report an issue](#report-an-issue). Before v2.1.314, the message said the branch `no longer exists on the remote`. Follow the same checks for that message.

  For the source the session pushes results to, a deleted branch fails the session. For a git source the session only reads from, the runner skips that source and continues on the remaining ones. The runner fails the session when skipping would leave it with no repository at all. Before v2.1.228, such a session started in an empty directory.
* **Claude Tag sometimes doesn't post its reply in Slack**: the reply reminder is a [hook the control plane supplies](/docs/en/self-hosted-environments-configuration#how-each-session’s-config-is-assembled). Confirm each of these:
  * **Runner version**: `claude --version` shows Claude Code v2.1.229 or later, since older runners ignore supplied hooks.
  * **Python**: `python3 --version` succeeds inside the runner image, since the hooks run `python3`.
  * **Settings**: no settings file turns hooks off. Look for `disableAllHooks` in `managed-settings.json`, the runner user's `~/.claude/settings.json`, and the repository's `.claude/settings.json` and `.claude/settings.local.json`. In managed settings, also look for `allowManagedHooksOnly`, or a [`strictPluginOnlyCustomization`](/docs/en/settings-reference#strictpluginonlycustomization) that covers hooks.
* **A session starts without one of its repositories**: on a runner with no [`checkout` hook](/docs/en/self-hosted-environments-configuration#checkout), the git host can refuse the runner's access check for a repository the session only reads from. The runner then skips that repository, logs a `[runner:warn] could not access context source` line naming the refusal, and starts the session on the remaining ones.

  With its own git credentials, the runner can skip a repository when the host answers that the repository wasn't found, git finds no credentials for the host, or authentication fails.

  With [`--use-anthropic-git-proxy`](#use-the-anthropic-git-proxy), when the git proxy refuses a repository with `access denied by the git proxy`, the runner skips it. The log line then says `blocked by the git proxy`. For the causes to check, see the `remote: access denied by the git proxy` case in [When sessions fail to start on a runner with the git proxy](#when-anthropic-doesnt-serve-a-session).

  A network failure, a timeout, or any other HTTP `403` still fails the session start, as does a refusal for a repository the session pushes results to. The runner still fails a session that skipping would leave with no repository at all.

  The access check runs again each time the session starts on a runner, so once the runner's git identity has read access, the next start clones the repository. Before v2.1.274, each of these refusals failed the session start.
* **The log shows `could not read context source`**: this line, unlike `could not access context source`, means the git host kept answering HTTP `429`, or a wrapper you installed as `git` kept exiting `75`. The runner skipped that repository. To retry, start a new session. The runner also tries the repository again each time this session starts on a runner.

  With no `checkout` hook, the runner can skip a repository the session only reads from, unless it's first among the session's repositories. Before v2.1.311, the session start failed.
* **A session fails to start with `This runner couldn't read`**: the runner asked the git host for a repository with its [git credentials](#configure-git) and got a not-found answer. The repository doesn't exist, or those credentials can't reach the repository.
  * **If you administer the runner**: give its git credentials read access to the repository, then start a new session.
  * **If you started the session**: if the repository doesn't exist, start a new session with the right repository. If the runner can't reach the repository, ask the runner's administrator to grant access, then start a new session.
* **A session fails to start with `This runner couldn’t use a folder on its machine`**: check the `[runner:error]` lines in the runner's log. If the folder is a link to your clone, name the clone with [`--repository-folder`](#reuse-a-pre-warmed-checkout).
* **Sessions take minutes to start or resume**: one cause is a fresh clone. On a fleet that starts each runner on an empty disk, with no [`checkout` hook](/docs/en/self-hosted-environments-configuration#checkout), the runner clones the session's repositories afresh before it starts Claude Code. A session that resumes on an empty disk waits for the same clone again.

  You can skip or shorten the clone:

  * **You don't supply a pre-warmed checkout yet**: supply a [pre-warmed checkout](#reuse-a-pre-warmed-checkout) to skip the fresh clone.
  * **You already supply a pre-warmed checkout**: [confirm that the runner uses it](#confirm-that-the-runner-uses-your-clone).
  * **The runner clones, then exits after one session**: lower [`CLAUDE_RUNNER_FETCH_DEPTH`](/docs/en/self-hosted-environments-reference#environment-variable-only-settings) from its default of 50 commits to fetch less history.

  If you use a `checkout` hook, it runs in place of the runner's clone, so look at what your hook does instead. Watch the `claude_code_self_hosted_runner_session_init_duration_seconds` [metric](/docs/en/self-hosted-environments-reference#prometheus-metrics) to see how long starts take.
* **Turns fail with a 401**: when a turn ends with a 401 or 403 from the Anthropic API, the runner fetches a fresh [`CLAUDE_CODE_OAUTH_TOKEN`](/docs/en/self-hosted-environments-configuration#wrapper-scripts) from Anthropic and passes it to the session. The failed turn isn't retried. This token is short-lived, and the runner rotates it over the session's stdin.

  When a fetch fails, the runner logs an `inference_token refresh failed` line that says when it will retry, and it keeps retrying for as long as the session runs.

  If every call starts failing about 30 minutes into a session, a wrapper script has likely severed the session's stdin, so token rotations can't reach it. To check for severed stdin, search the runner's log for `WARNING:` lines that contain `NOT delivered` or `reports that its stdin has closed`. Requires Claude Code v2.1.352 or later on the runner and in the session. See [Keep stdin and file descriptor 3 attached](/docs/en/self-hosted-environments-configuration#keep-stdin-and-file-descriptor-3-attached).

  Before v2.1.274, the runner stopped retrying a failed fetch after a few attempts and waited for the next scheduled one. A failed turn didn't trigger a fetch, so every turn failed with a 401 until the next scheduled fetch.
* **A session shows `The server has refused to renew this session's access to the model`**: the session's [`CLAUDE_CODE_OAUTH_TOKEN`](/docs/en/self-hosted-environments-configuration#wrapper-scripts) has expired, and the runner has received HTTP 400 in answer to its requests for a new token. The runner logs `the server has refused to renew the inference_token`. Turns in that session fail. The runner keeps requesting a new token for as long as the session's process runs:

  * **A request succeeds**: a session that showed the warning then shows `The server renewed this session's access to the model`
  * **Turns keep failing**: the process eventually exits, and the session shows a failure such as `The session process exited with code 1`

  To keep working without waiting for a new token, start a new session. If a new session fails too, check whether a proxy or gateway of yours gave the HTTP 400 answer. If none did, [contact your Anthropic account team](#report-an-issue) with the first session's ID.
* **A turn fails in claude.ai/code with `This model needs a newer version of Claude Code`**: the Claude Code version that your runners start sessions with is older than the session's model requires, so the API [rejects the request](/docs/en/errors#claude-code-does-not-support-this-model). Upgrade the runners to the version that the message asks for, or a later one, as described in [Pin the version](#pin-the-version). Until then, developers can pick a different model in the session.
* **Pod is killed mid-drain**: raise `terminationGracePeriodSeconds` to at least the value the runner logs at startup. See [Shutdown timing](#shutdown-timing).
* **A session fails with `Out of memory. The kernel killed`**: give the runner more memory. See [Size CPU and memory for sessions](#size-cpu-and-memory-for-sessions).
* **A session fails with `No error output reached the runner`**: if the runner's log shows `child debug log preserved at` for that session, read the file at the path on that line. If you use a wrapper script or [`command` hook](/docs/en/self-hosted-environments-configuration#command), [keep its stderr attached](/docs/en/self-hosted-environments-configuration#keep-stdin-and-file-descriptor-3-attached) so you see the error output the next time a session fails.
* **Runner logs a `[runner:log]` line ending `was paused or too slow`**: the runner kept running and needs no restart. Until the stdout or stderr stream named in the line was read again, the runner discarded all but that stream's newest 256 KiB of lines. If you passed [`--log-file`](/docs/en/self-hosted-environments-reference#runner-cli-flags), look there for the discarded lines.
* **Runner logs `Nobody can read this process's stdout anymore`**: whatever read the runner's stdout is gone, so the runner stops writing there for the rest of its run and keeps running. While stderr is still open, this line and the runner's later status lines, `[runner:fatal]` lines included, go to stderr, so read them there.
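Several of the checks above can run on the host before you read any logs. This is a minimal sketch, and the `preflight` name and its output format are hypothetical. It matches settings files as text instead of parsing JSON, and it doesn't check `strictPluginOnlyCustomization`.

```bash theme={null}
# Hypothetical helper: $1 is the base directory, and any further arguments
# are settings files to scan. Run it as the runner's user.
preflight() {
  base_dir=$1
  shift

  # Without -f, curl succeeds on any HTTP response, so this tests reachability.
  if curl -sS -o /dev/null --max-time 10 https://api.anthropic.com; then
    echo "ok: api.anthropic.com reachable"
  else
    echo "FAIL: api.anthropic.com unreachable"
  fi

  # Creates the directory if it's missing.
  if mkdir -p "$base_dir" 2>/dev/null && [ -w "$base_dir" ]; then
    echo "ok: base directory writable"
  else
    echo "FAIL: base directory not writable"
  fi

  if python3 --version >/dev/null 2>&1; then
    echo "ok: python3 present"
  else
    echo "FAIL: python3 missing"
  fi

  # Text match only: flags files that set either key to true.
  for file in "$@"; do
    if grep -Eqs '"(disableAllHooks|allowManagedHooksOnly)"[[:space:]]*:[[:space:]]*true' "$file"; then
      echo "FAIL: hooks restricted in $file"
    fi
  done
}
```

For example, run `preflight /workspace ~/.claude/settings.json`. `curl` doesn't read `NODE_EXTRA_CA_CERTS`, so behind a TLS-inspecting proxy its result can differ from the runner's.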

Once logging is initialized, the runner writes its lifecycle log, including `[runner:fatal]` lines, to stdout, and debug output to stderr, all as plain-text lines rather than JSON. The base directory failures described in the troubleshooting entries above print to stderr before that point. Capture both streams with `--log-file`, which also lets `self-hosted-runner doctor` tail them, or with your platform's log collection.
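Because the log is plain text, a fixed-string search can point you to the right entry. This minimal sketch counts a subset of the messages quoted on this page. The `triage_log` name and the short hints are illustrative, so read the matching entry before you act on one.

```bash theme={null}
# Hypothetical helper: count known messages in the log file at $1.
# Each line below is "message|hint". The list isn't exhaustive.
triage_log() {
  while IFS='|' read -r message hint; do
    # -F matches literally. grep -c exits 1 when the count is 0.
    count=$(grep -cF -- "$message" "$1" || true)
    if [ "${count:-0}" -gt 0 ]; then
      echo "$count x $message: $hint"
    fi
  done <<'EOF'
RegisterRunner failed:|if it's a TLS error, set NODE_EXTRA_CA_CERTS
access denied by the git proxy|see the git proxy entry
rejecting the malformed poll response|check for an intercepting proxy
could not access context source|check the runner's git read access
could not read context source|check for HTTP 429 from the git host
inference_token refresh failed|the runner keeps retrying
reports that its stdin has closed|check wrapper scripts
runner record gone server-side|restart the runner
EOF
}
```

Pass it the path you gave to `--log-file`, or a file exported from your platform's log collection.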

Each session's child process writes a separate debug log. On failure the runner surfaces the log's tail alongside the session in claude.ai/code. Unless you started the runner with [`--remove-session-state`](/docs/en/self-hosted-environments-reference#runner-cli-flags), it also keeps a failed session's log on disk and prints its path in the runner log.

### When the runner exits

Don't restart an [on-demand runner](/docs/en/self-hosted-environments-configuration#on-demand-runners), because its work order is single-use. A runner that exits right after it starts needs different handling from one that exits for any other reason.

* **A normal exit**: the runner finished its sessions and drained, reached its retire time, or was told to stop. Restart it so the environment has capacity again. [Runner lifecycle](/docs/en/self-hosted-environments#runner-lifecycle) describes these exits.
* **A failed start**: the runner can't start with the configuration or host it was given, so it exits seconds after it starts, and it exits the same way every time you restart it. Restarting it faster doesn't help. Someone needs to read its output and fix the cause.
* **Lost contact**: a runner that can't reach Anthropic for longer than its [lease](/docs/en/self-hosted-environments#session-lifecycle), for example while its host sleeps, can be removed from the environment. When a removed runner reconnects, it exits. Its log can show a `[runner:fatal]` line that contains `runner record gone server-side` or, after a longer outage, [`poll auth failed`](/docs/en/self-hosted-environments-quickstart#set-up-an-environment-and-runner). The runner doesn't register again by itself, so restart it.

Configure your supervisor to restart the runner whenever it exits, to wait longer between restarts when the runner keeps exiting right after it starts, and to tell someone when that keeps happening.

For production, have your supervisor restart the runner on a fresh disk, in a new container or VM, as [Harden your deployment](#harden-your-deployment) recommends.
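
As a minimal sketch of a fresh disk per run with Docker, the supervisor can start a new container each time and let Docker remove it on exit. The function name `run_fresh_runner` is hypothetical. Like the [Compose recipe](#docker-compose), the sketch passes `self-hosted-runner` as the container's command and reads the environment secret from a file.

```bash theme={null}
# Hypothetical helper: start one runner in a new, disposable container.
# Usage: run_fresh_runner <image> <absolute-path-to-secret-file> [extra runner flags...]
run_fresh_runner() {
  image=$1
  secret_file=$2
  shift 2
  # --rm deletes the container and its writable layer when the runner exits.
  docker run --rm -v "$secret_file":/run/secrets/environment-secret:ro "$image" \
    self-hosted-runner \
    --environment-secret-file /run/secrets/environment-secret \
    --capacity 1 --drain-grace-sec 0 "$@"
}
```

The sketch mounts only the secret file, read-only, so nothing a session writes to disk carries over to the next run.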

#### Recognize a failed start

When the runner can't start, it prints a line that says why, and then it exits. For most causes the line contains `[runner:fatal]`. For some causes the line begins with `error:` instead, including when the runner can't parse its flags, can't read the environment secret, or can't create or write to the base directory. The next line then points to `--help`.

Most log lines start with a timestamp and `[self-hosted-runner]`, which the sample below leaves out. For example, a runner started with the Anthropic git proxy and a capacity above one prints a line like this one:

```text theme={null}
[runner:fatal] --use-anthropic-git-proxy requires --capacity 1 (the proxy URL is per-session and linked worktrees share origin). Omit --use-anthropic-git-proxy or set --capacity 1.
```

Look for the line in the runner's standard output and standard error, in your platform's container logs, or in the file you set with [`--log-file`](/docs/en/self-hosted-environments-reference#runner-cli-flags). The runner prints an `error:` line before it opens the log file, so look for it in the terminal or your container logs, as [Troubleshooting](#troubleshooting) notes.

These points also help when you diagnose a failed start:

* **No line at all**: a runner that the host kills prints neither kind of line. If the output ends with no `[runner:fatal]` line and no `error:` line, check whether the host or your orchestrator stopped the process, for example for exceeding a memory limit.
* **The exit code**: the runner doesn't reserve an exit code for errors that repeat on every start. It exits with the same code for a configuration error, such as an unsupported combination of flags, and for a failure that can clear by itself, such as the API staying unreachable through the runner's own retries. Base the decision to wait longer on how soon the runner exited, and read the runner's output to learn why.
* **An environment that looks healthy**: some startup steps run after the runner registers with your environment, such as [`--configure-git`](#let-the-runner-configure-git) and the Anthropic git proxy's credential setup. If one of those steps fails, the environment can go on listing that runner for a few minutes after the process has exited, and the **Cloud environments** page can read **Healthy** while no runner is picking up work. If sessions stay queued in an environment that looks healthy, check whether your supervisor is restarting the runner.
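
To pull the reason out of a long log, a small filter can print the last line of either kind and flag the case where there's none. This is a sketch: the name `last_start_error` and its fallback message are hypothetical, and it assumes the input holds both stdout and stderr from one run.

```bash theme={null}
# Hypothetical helper: read one run's output on stdin and print why it stopped.
last_start_error() {
  # Match lines that contain [runner:fatal] or begin with error:, and keep the last.
  line=$(grep -E '\[runner:fatal\]|^error:' | tail -n 1 || true)
  if [ -n "$line" ]; then
    printf '%s\n' "$line"
  else
    # No line at all: the host or orchestrator may have killed the process.
    echo "no failure line found: check whether the host stopped the runner"
  fi
}
```

For example, run `docker logs <container> 2>&1 | last_start_error`. If your log collector adds a prefix to each line, drop the `^` anchor from the pattern.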

#### Restart with a wait that grows

When a runner keeps exiting right after it starts, have your supervisor wait longer before each restart:

* **Kubernetes**: the kubelet does this by default for the [Deployment](#kubernetes) on this page, and the wait grows on each restart up to a ceiling.

  A runner that drains often can show the `CrashLoopBackOff` status, so read the output before you conclude that the runner can't start.

  This command reads the last run's output from one pod of the Deployment:

  ```bash theme={null}
  kubectl logs --previous -n claude-runners deploy/claude-runner
  ```

  When the last run was a failed start, the `[runner:fatal]` or `error:` line is among the last lines of the output. To read another pod's last run, name that pod in place of `deploy/claude-runner`.
* **Docker and Docker Compose**: with `restart: always`, as in the [Compose recipe](#docker-compose) on this page, Docker waits longer before each restart of a container that keeps exiting, up to a ceiling.

  Replace `<container>` with the container's name in the command below, which reads how many times Docker has restarted the container:

  ```bash theme={null}
  docker inspect --format '{{.RestartCount}}' <container>
  ```

  A number that keeps climbing means Docker keeps restarting the runner.
* **A systemd unit**: with `Restart=always`, systemd by default waits the same `RestartSec` before every restart, whether after a failed start or a normal exit. Choose a value that suits both, and alert on the unit's restart count.

  If the unit reaches its start rate limit, five starts in 10 seconds by default, systemd stops restarting it. Start it again once the rate limit's interval has passed or after you run `systemctl reset-failed`.
* **A shell loop or your own supervisor**: start with a wait of five seconds. After each run that ended within a minute, double the wait for the next restart, up to five minutes. After a run that lasted a minute or more, go back to five seconds.
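
The shell loop rule can be sketched as follows. The function names and the alert threshold of five quick exits in a row are assumptions, and `notify` is a placeholder for your own alerting. The sketch doubles the wait before it sleeps, so repeated quick exits wait 10, 20, 40, 80, 160, and then 300 seconds.

```bash theme={null}
# Print the next wait in seconds, given the previous wait and how long the run lasted.
next_wait() {
  if [ "$2" -ge 60 ]; then
    echo 5                      # The run lasted a minute or more: go back to five seconds.
  elif [ $(($1 * 2)) -gt 300 ]; then
    echo 300                    # Cap the wait at five minutes.
  else
    echo $(($1 * 2))            # Quick exit: double the wait.
  fi
}

# Placeholder: replace with your own paging or chat alert.
notify() {
  echo "ALERT: $*" >&2
}

# Usage: supervise <runner-command> [flags...]
supervise() {
  delay=5
  quick_exits=0
  while :; do
    started=$(date +%s)
    "$@" || true                # The exit code doesn't identify a failed start.
    ran=$(($(date +%s) - started))
    if [ "$ran" -lt 60 ]; then
      quick_exits=$((quick_exits + 1))
    else
      quick_exits=0
    fi
    # Assumed threshold: alert once after five quick exits in a row.
    if [ "$quick_exits" -eq 5 ]; then
      notify "runner exited within a minute five times in a row"
    fi
    delay=$(next_wait "$delay" "$ran")
    sleep "$delay"
  done
}
```

The loop leaves out signal handling, and it gives each run a fresh disk only if the command you pass starts a new container or VM.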

#### Check why the runner keeps exiting

When the runner has exited right after starting several times in a row, stop and check the following before you restart it again:

* **The last `[runner:fatal]` or `error:` line**: it says why the runner stopped. [Troubleshooting](#troubleshooting) lists the common causes.
* **What the service's environment can reach**: if the runner starts by hand and fails under your supervisor, compare the user, the home directory, the `PATH`, and the memory limit. `--configure-git` and the Anthropic git proxy need git on the `PATH` and a writable `~/.gitconfig`.
* **The environment secret**: if you revoked the secret or mistyped it, the runner prints a line that contains `RegisterRunner auth failed`.
* **The environment's Activity tab**: open the environment on the [**Cloud environments** page](https://claude.ai/admin-settings/cloud-environments), select **Activity**, then select the **Runners** view. If new runners keep appearing there and none picks up work, your supervisor is restarting the runner.
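
One way to compare the service's environment with your terminal's is to print the same report in both places and diff the results. In this sketch, `runner_env_report` and its output keys are hypothetical, and the memory check assumes a Linux host with cgroup v2.

```bash theme={null}
# Hypothetical helper: print the settings that often differ under a supervisor.
runner_env_report() {
  home=${HOME:-}
  printf 'uid=%s\n' "$(id -u)"
  printf 'home=%s\n' "${home:-unset}"
  printf 'path=%s\n' "$PATH"
  printf 'git=%s\n' "$(command -v git || echo missing)"

  # Writable means the file can be changed, or created if it doesn't exist yet.
  writable=no
  if [ -n "$home" ]; then
    if [ -w "$home/.gitconfig" ]; then
      writable=yes
    elif [ ! -e "$home/.gitconfig" ] && [ -w "$home" ]; then
      writable=yes
    fi
  fi
  printf 'gitconfig_writable=%s\n' "$writable"

  # Assumption: cgroup v2. Reads the limit set on this process's own cgroup.
  cgroup=$(sed -n 's/^0:://p' /proc/self/cgroup 2>/dev/null || true)
  printf 'memory_max=%s\n' \
    "$(cat "/sys/fs/cgroup${cgroup}/memory.max" 2>/dev/null || echo unknown)"
}
```

Save the output once from your terminal and once from the supervisor, in place of the runner command, then compare the two files with `diff`.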

For guided diagnosis on the runner host, run the [doctor subcommand](#troubleshooting).

### A session is picked up, but Claude never answers its first message

If a runner picks up a session but Claude never answers the first message, and your runners reach `api.anthropic.com` through a proxy, the proxy may be the cause. Anthropic sends a session its messages over one streaming response that stays open. If your proxy buffers it, or ends it before passing anything on, the first message never arrives. Other requests from the session still succeed.

To fix it, change how the proxy handles this request:

```text theme={null}
GET https://api.anthropic.com/v1/code/sessions/<session-id>/worker/events/stream
```

* **Don't buffer the response**: pass it through as it arrives. Its content type is `text/event-stream`.
* **Let the response stay open**: it can stay open for up to an hour. If the proxy has an idle timeout, keep it well above 15 seconds, because Anthropic sends a keep-alive at least that often by default.

Then start a new session and check that Claude answers. Raising the runner's timeouts doesn't help: you only wait longer before the runner stops the session.
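
To get a rough view of whether the proxy buffers streams, you can time the lines of a test stream as they come through it. This sketch assumes you run your own `text/event-stream` endpoint that sends a line every few seconds. The function names are hypothetical.

```bash theme={null}
# Prefix each line on stdin with the seconds elapsed since the function started.
stamp_lines() {
  start=$(date +%s)
  while IFS= read -r line; do
    printf '%ss %s\n' "$(($(date +%s) - start))" "$line"
  done
}

# Usage: probe_stream <proxy-url> <test-stream-url>
# Assumption: the test URL is a streaming endpoint that you control.
probe_stream() {
  # -N turns off curl's own output buffering, and --max-time bounds the test.
  curl -sS -N --max-time 120 --proxy "$1" "$2" | stamp_lines
}
```

Steadily rising timestamps suggest the proxy passes data through as it arrives, while lines that arrive late and together suggest buffering. Proxy rules can differ by host, so a clean result here doesn't prove that `api.anthropic.com` gets the same handling.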

#### Confirm the cause in the runner's log

These steps are for runners on Claude Code v2.1.287 or later, at the default `--log-level info`. Older runners log these lines later, or not at all.

1. Wait for [`--startup-timeout-min`](/docs/en/self-hosted-environments-reference#runner-cli-flags) to pass, 15 minutes by default. The runner then stops the session and logs a line that contains `no child output for` and ends `— releasing`.
2. Search the runner's log for `SDKStartup: SSE`. These lines follow a `finished: interrupted` line, a few lines after the one in step 1. Most have no timestamp, so a log collector may show them elsewhere.
3. Find the line in this table:

| Log line contains | What to do |
| :- | :- |
| `SSE connect failed (no response in 30s)` or `SSE liveness timeout` | Check that the proxy forwards the request, passes the response's headers and data through as they arrive, and doesn't drop the connection. |
| `SSE connect failed (HTTP` and a status code | Check the proxy's own log. If the proxy answered the request itself, let the request through it. |
| `SSE connect failed (` and any other text | The text in the parentheses is the error. Look for the same connection in the proxy's own log. |
| `SSE stream ended by server`, again and again | Check the proxy's time limit for long-lived responses. A single such line is normal. |
| `SSE reconnected after` | Look for one of the other lines after it. This one doesn't mean that anything reached the session. |

If the log has none of these lines, or the proxy's log shows nothing wrong, [report an issue](#report-an-issue).
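
When the log holds many of these lines, counting them by table row shows which case repeats. The sketch below uses only the text from the table. The name `sse_summary` and its output labels are hypothetical.

```bash theme={null}
# Hypothetical helper: count SDKStartup: SSE lines by the table's rows.
# Usage: sse_summary <runner-log>
sse_summary() {
  stalled=0 http=0 other=0 ended=0 reconnected=0
  while IFS= read -r line || [ -n "$line" ]; do
    case $line in
      *'SDKStartup: SSE'*) ;;   # Keep only the startup stream lines.
      *) continue ;;
    esac
    # The specific "connect failed" patterns come before the general one.
    case $line in
      *'SSE connect failed (no response in 30s)'* | *'SSE liveness timeout'*)
        stalled=$((stalled + 1)) ;;
      *'SSE connect failed (HTTP'*) http=$((http + 1)) ;;
      *'SSE connect failed ('*) other=$((other + 1)) ;;
      *'SSE stream ended by server'*) ended=$((ended + 1)) ;;
      *'SSE reconnected after'*) reconnected=$((reconnected + 1)) ;;
    esac
  done <"$1"
  echo "stalled=$stalled http=$http other=$other ended=$ended reconnected=$reconnected"
}
```

An `ended` count of one for a session is normal. The counts cover every session in the file, so trim the log to the session you're checking first.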

#### Stop the session from trying again

The session keeps the message pending, and a runner that can serve the session's owner picks the session up again. Until you change the proxy, the session waits the same way each time. To stop that, archive the session in claude.ai/code.

### Check whether auto mode's server-side review reaches your sessions

To see whether [server-side classifier review](/docs/en/permission-modes#server-side-classifier-review) reaches the sessions on your runners, run a test session and read the runner's log. The check requires Claude Code v2.1.341 or later on the runner and in the session.

Without the review, a session in auto mode can stop to ask for approval, have actions denied, or fall back to classifier requests that [some accounts are billed for](/docs/en/auto-mode-classifier-billing).

**1. Start a test runner**

Start one runner yourself as the only runner in a [test environment](/docs/en/self-hosted-environments-quickstart#set-up-an-environment-and-runner). Set it up like the runners in your fleet.

**2. Start a session in auto mode**

At claude.ai/code, start a session in that test environment and select **Auto** in the mode dropdown.

**3. Run a command that writes a file**

Ask Claude to run a shell command that writes a file, such as `touch /tmp/auto-mode-check`.

**4. Search the runner's log**

Search the runner's stdout or [`--log-file`](/docs/en/self-hosted-environments-reference#runner-cli-flags) file for `auto mode server check`. To find your session's lines, take the ID from the session's claude.ai/code URL and replace its `session_` prefix with `cse_`.

If each matching line for the session ends in `on`, as this example does, the session reports that the review reached it:

```text theme={null}
[runner:session] <session-id> auto mode server check, as the session reports it: on
```

If Anthropic hasn't turned the review on for your [Claude Tag](https://claude.com/docs/claude-tag/overview) sessions, they can go without it and show `off reason=anthropic` or `off reason=set_by_server`.

The wording of the `auto mode server check` line can change in any release.
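
The search in step 4 can be sketched as a one-off helper for a manual test. The name `auto_mode_check` is hypothetical, and the sketch assumes the current wording, with the `cse_` ID directly before `auto mode server check`.

```bash theme={null}
# Hypothetical helper: summarize the check for one session.
# Usage: auto_mode_check <id-from-url> <runner-log>
auto_mode_check() {
  id="cse_${1#session_}"        # Swap the session_ prefix for cse_.
  # Assumption: the line's wording matches the sample, which can change in any release.
  lines=$(grep -F " $id auto mode server check" "$2" || true)
  if [ -z "$lines" ]; then
    echo "inconclusive"         # No matching line for this session.
    return 0
  fi
  not_on=$(printf '%s\n' "$lines" | grep -v ': on$' || true)
  if [ -z "$not_on" ]; then
    echo "on"                   # Every matching line ends in on.
  else
    printf '%s\n' "$not_on"     # Print the other lines so you can read the reason.
  fi
}
```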

#### If the `auto mode server check` line says `off`

A line that ends `off reason=<reason>` means that at least one model request in the session went without the review.

When the fix is to remove a variable, remove it on the test runner first. Then restart that runner and test again in a new session.

This table lists what to do for each reason:

| Reason | What to do |
| :- | :- |
| `network_or_provider` | Have your proxy or gateway [pass the review request and results through](/docs/en/auto-mode-classifier-billing#make-the-session-eligible). With no proxy or gateway in the path, [report an issue](#report-an-issue) to confirm whether your provider and region have the review. |
| `variable_off` | If you turned off [`CLAUDE_CODE_AUTO_MODE_SERVER`](/docs/en/env-vars) because of a proxy or gateway, first have the proxy or gateway [pass the review through](/docs/en/auto-mode-classifier-billing#make-the-session-eligible). Then remove the variable where it's set, such as your [wrapper script](/docs/en/self-hosted-environments-configuration#wrapper-scripts), the runner's environment variables, or the [`env` setting](/docs/en/settings-reference#env). |
| `betas_off` | Once your proxy or gateway accepts beta features, remove [`CLAUDE_CODE_DISABLE_EXPERIMENTAL_BETAS`](/docs/en/llm-gateway-protocol#disable-pre-release-capabilities) where it's set. If the variable isn't set, [report an issue](#report-an-issue). |
| `anthropic`, `set_by_server`, `rules_too_large`, or any other reason | If Anthropic hasn't turned the review on for your Claude Tag sessions and one shows `anthropic` or `set_by_server`, leave your setup as it is. Otherwise, test again later, and report an issue with the session's ID if the reason repeats. |
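
For `variable_off` and `betas_off`, you first need to find where the variable is set. This sketch looks in the runner process's starting environment and in any files you name, such as your wrapper script and settings files. The name `find_review_vars` is hypothetical, and the process check assumes a Linux host with `/proc`.

```bash theme={null}
# Hypothetical helper: show where either variable is set.
# Usage: find_review_vars <runner-pid> [file...]
find_review_vars() {
  pid=$1
  shift
  names='CLAUDE_CODE_AUTO_MODE_SERVER|CLAUDE_CODE_DISABLE_EXPERIMENTAL_BETAS'
  # Assumption: Linux, where /proc/<pid>/environ holds NUL-separated variables.
  if [ -r "/proc/$pid/environ" ]; then
    tr '\000' '\n' <"/proc/$pid/environ" | grep -E "^($names)=" | sed 's/^/process: /' || true
  fi
  # Print the file name and line number for each mention in the files you passed.
  if [ "$#" -gt 0 ]; then
    grep -HnE "$names" "$@" || true
  fi
}
```

Run it as the runner's user or as root, because other users usually can't read the process's environment.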

#### If the runner's log has no `auto mode server check` line

If the runner's log has no `auto mode server check` line for the session, the test is inconclusive. To find the cause, check the session, your proxy or gateway, your wrapper script, and the runner's warnings:

1. Confirm that the session ran the command in auto mode on Claude Code v2.1.341 or later.

2. If the turn failed before the command ran, check whether your proxy or gateway rejects model requests that ask for the review. If it does, have it [pass the review request and results through](/docs/en/auto-mode-classifier-billing#make-the-session-eligible). A rejection can fail the turn without a warning in the runner's log.

3. Confirm that any wrapper script [keeps file descriptor 3 attached](/docs/en/self-hosted-environments-configuration#keep-stdin-and-file-descriptor-3-attached).

4. Search the log since the runner last started for these `[runner:warn]` lines, and follow the advice they print:

   * **`auto mode's server-side safety check`**: a model request that asked for the review failed or came back without it
   * **`Claude Code started without`**: your wrapper script or [`command` hook](/docs/en/self-hosted-environments-configuration#command) dropped a variable or file descriptor that the runner passes, or started an older Claude Code. This line can appear under an earlier session's ID.

5. If none of these checks finds the cause, [report an issue](#report-an-issue) and include the session's ID.
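
The warning search in step 4 might look like the sketch below. The name `review_warnings` is hypothetical, and the sketch assumes the file holds only output from the runner's current run.

```bash theme={null}
# Hypothetical helper: print the two [runner:warn] lines that explain a missing check.
# Usage: review_warnings <runner-log>
# Assumption: the log starts at the runner's last start.
review_warnings() {
  # Don't filter by session ID: one warning can appear under an earlier session's ID.
  grep -F '[runner:warn]' "$1" |
    grep -F -e "auto mode's server-side safety check" -e 'Claude Code started without' ||
    echo "no matching warnings"
}
```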

## What's next

* [Customize sessions](/docs/en/self-hosted-environments-configuration): wrapper scripts, lifecycle hooks, on-demand runners, MCP servers, and permissions
* [Test end to end](/docs/en/self-hosted-environments-testing): verify a new runner image from CI before promoting it
* [Reference](/docs/en/self-hosted-environments-reference): every CLI flag, environment variable, and metric