# Self-hosted environments quickstart
Source: https://code.claude.com/docs/en/self-hosted-environments-quickstart

Set up your first self-hosted environment: install Claude Code, create the environment, start a runner, and route a session to it.

> [!NOTE]
>
> Self-hosted environments are in public beta on Team and Enterprise plans; [Availability and limitations](/docs/en/self-hosted-environments#availability-and-limitations) covers the enablement path. This page gets your first session running; see [Self-hosted environments](/docs/en/self-hosted-environments) for what they are and [Deploy to production](/docs/en/self-hosted-environments-deploy) for hardening and fleet recipes.

A [self-hosted environment](/docs/en/self-hosted-environments) runs Claude Code [cloud sessions](/docs/en/claude-code-on-the-web) on infrastructure your organization operates, using runner processes you deploy. This quickstart sets up the smallest environment that works: one runner on a single host, running one test session. There are two steps: [create the environment, start a runner, and route a session to it](#set-up-an-environment-and-runner), then [message that session from your terminal](#send-a-follow-up-message-to-a-running-session). You'll work in two places: claude.ai, to create the environment, check its status, and route a session; and a terminal on the host, for everything the runner does.

By the end you'll have an environment on the [**Cloud environments** admin page](https://claude.ai/admin-settings/cloud-environments), a runner polling for work, and a session running on your host. Before you connect real repositories or internal systems, work through [Deploy to production](/docs/en/self-hosted-environments-deploy), which covers the security posture, egress control, git credentials, and orchestration.

## Prerequisites

### Organization and roles

The claude.ai side needs:

* **Allow self-hosted environments** turned on by an [Owner](/docs/en/cloud-environments#organization-shared-environments) on the [**Cloud environments** admin page](https://claude.ai/admin-settings/cloud-environments); the **New** button doesn't appear until this setting is on. If you aren't an Owner, someone who is can create the environment and hand you its secret. The runner and terminal steps on this page need no claude.ai role, and where a step checks status in the admin UI, the runner's own log lines give you the same signal.
* The [GitHub connector](https://claude.ai/admin-settings/connectors) turned on by an Owner, and each developer's own [GitHub connection](/docs/en/web-quickstart#connect-github), so developers can pick github.com repositories when they start sessions.

### Host and network

The runner host needs:

* A Linux or macOS host or container with outbound HTTPS to `api.anthropic.com`, to `claude.ai` and the download hosts it redirects to (for installing Claude Code), and to your git host (for the clone). The [network requirements table](/docs/en/self-hosted-environments-deploy#network-requirements) has the full list. Windows isn't supported as a runner host; run the runner in a Linux container instead. This restriction doesn't affect developer workstations, since sessions start from claude.ai in a browser.
* A repository for the test session: a public one, or one this host can already clone by its HTTPS URL without being asked for credentials. An SSH key alone isn't enough, because the runner clones the repository's `https://` URL. To clone over SSH instead, see [Rewrite git URLs for private networks](/docs/en/self-hosted-environments-deploy#rewrite-git-urls-for-private-networks).
* A clock synchronized to real time, for example with NTP.
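
You can spot-check these requirements from the host before installing anything. The following is a minimal sketch: the three function names are hypothetical, it assumes `curl` is installed, and the clock check assumes a Linux host running systemd. It doesn't replace the full network requirements table.

```bash
# Hypothetical helper: succeeds if the host answers over HTTPS.
# Without -f, curl accepts any HTTP status, so this tests reachability only.
can_reach() {
  curl -sS -o /dev/null --max-time 10 "https://$1/"
}

# Hypothetical helper: succeeds if git can list the repository's HEAD.
# GIT_TERMINAL_PROMPT=0 makes git fail instead of prompting on the terminal.
can_clone() {
  GIT_TERMINAL_PROMPT=0 git ls-remote "$1" HEAD > /dev/null
}

# Hypothetical helper: assumes systemd; reports whether the clock is synced.
clock_synced() {
  [ "$(timedatectl show --property=NTPSynchronized --value)" = "yes" ]
}
```

For example, run `can_reach api.anthropic.com`, then `can_clone` with your test repository's `https://` URL. Run them as the user the runner will run as, since git credentials are usually configured per user.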

### Software on the runner host

Install on the host before you start:

* **Claude Code v2.1.224 or later**, with any of the [standard install methods](/docs/en/setup). The runner is part of the standard `claude` binary, and earlier versions don't recognize the `self-hosted-runner` subcommand. A runner that serves Claude Tag sessions needs v2.1.229 or later and `python3` on its `PATH`, since the [hooks the control plane supplies](/docs/en/self-hosted-environments-configuration#how-each-session’s-config-is-assembled) for those sessions run `python3`.

  To pin the exact version your fleet runs, see [Pin the version](/docs/en/self-hosted-environments-deploy#pin-the-version). For container images, see the Dockerfile in [Deploy to production](/docs/en/self-hosted-environments-deploy#build-the-runner-image).
* **Git 2.24 or newer**. Some git options on the deploy page need newer versions; [Configure git](/docs/en/self-hosted-environments-deploy#configure-git) states each floor.
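
To check these version floors in a provisioning script, compare the dotted numbers field by field, since a plain string comparison ranks `2.9` above `2.24`. This is a sketch with hypothetical helper names, and it assumes the first dotted number in each tool's `--version` output is its version.

```bash
# Hypothetical helper: prints the first dotted number found on stdin.
# Assumption: that number is the tool's version.
first_version() {
  grep -oE '[0-9]+(\.[0-9]+)+' | head -n 1
}

# Hypothetical helper: succeeds if version $1 is at least version $2.
# Sorts both numerically per field; the floor must sort first or tie.
version_at_least() {
  local lowest
  lowest=$(printf '%s\n%s\n' "$2" "$1" |
    sort -t . -k1,1n -k2,2n -k3,3n | head -n 1)
  [ "$lowest" = "$2" ]
}
```

For example, `version_at_least "$(git --version | first_version)" 2.24` checks git, and `version_at_least "$(claude --version | first_version)" 2.1.224` checks Claude Code.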

Confirm the host is ready:

```bash
claude self-hosted-runner --help
```

A ready host prints the runner's usage text, listing flags such as `--environment-secret-file`. On versions older than 2.1.224, the command prints the general `claude --help` output instead. If you see that output, [update Claude Code](/docs/en/setup#update-claude-code). If you run `claude` from a container image, [rebuild the image](/docs/en/self-hosted-environments-deploy#build-the-runner-image) with version 2.1.224 or later.
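
To run the same check unattended, for example while building an image, search the usage text for the runner-specific flag. A minimal sketch, assuming the general `claude --help` output doesn't mention that flag; `runner_supported` is a hypothetical name.

```bash
# Hypothetical helper: succeeds if this claude binary includes the runner.
# Assumption: only the runner's usage text lists --environment-secret-file.
runner_supported() {
  claude self-hosted-runner --help 2>&1 | grep -q -e '--environment-secret-file'
}
```

A script can then stop early with `runner_supported || echo "update Claude Code to 2.1.224 or later" >&2`.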

## Set up an environment and runner

Use either the [guided setup](#run-the-guided-setup) or the [manual steps](#set-up-manually). The guided setup is a single command that starts an interactive Claude Code session and walks you through the rest; it needs an Owner sign-in. Use the manual steps instead on a host where an interactive session isn't possible, or when an Owner created the environment and handed you its secret.

### Run the guided setup

The guided setup walks you through creating the environment in the admin UI, starts a local runner, confirms that the runner registers, and writes a cheat sheet to `./runner-setup/CHEAT-SHEET.md`. Before you run it, confirm your sign-in and version:

* **Sign-in**: run it on a machine where you've signed in with `claude auth login` using an account that holds an Owner role. With only an API key or a third-party model provider, the session starts but its organization checks fail.
* **Version**: confirm the [version check](#software-on-the-runner-host) passed. On versions older than 2.1.224, the setup command doesn't start the guided setup; it starts an ordinary Claude session with the subcommand's words as the prompt.

To start the guided setup, run the setup subcommand in your shell and follow the prompts:

```bash
claude self-hosted-runner setup
```

The setup's last step can stop the runner it started; if you leave the setup before that step, the runner keeps running. If the runner has stopped when the setup ends, accept the setup's offer to start it again. The offer requires Claude Code v2.1.341 or later; on earlier versions, follow `./runner-setup/CHEAT-SHEET.md` to start the runner. Once the runner is running, route a session to the environment as described in step 4 of the [manual steps](#set-up-manually).

### Set up manually

Create the environment on claude.ai, start the runner from a terminal on the host, then return to claude.ai to confirm the runner appears and route a session to it. If someone who holds the Owner role already created the environment and handed you its secret, start at step 2.

**1. Create an environment**

Go to the [**Cloud environments** page](https://claude.ai/admin-settings/cloud-environments) in admin settings. Under **Self-hosted environments**, select **New**, name the environment, and select **Create**.

On the wizard's second step, select **Copy environment key** to copy the environment secret, which the admin UI labels an environment key. claude.ai shows the secret once, and it expires 365 days after creation. If you lose it, [replace the secret](#replace-the-environment-secret).
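
Once the secret is stored in a file in step 2, that file's age can serve as a rough expiry reminder. This sketch assumes the file was last written on the day the secret was issued; the function name and the 30-day warning margin are hypothetical choices.

```bash
# Hypothetical helper: succeeds once the file is about 335 days old,
# which leaves roughly 30 of the secret's 365 days (365 - 335 = 30).
# Assumption: the file's modification time matches the secret's issue date.
secret_due_for_rotation() {
  [ -n "$(find "$1" -mtime +334)" ]
}
```

Copying or rewriting the file usually resets its modification time, so treat the result as a hint rather than the actual expiry date.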

**2. Start a runner**

Create the secret directory. This command and the next use `/etc/claude`, which needs root, and the secret file they create is readable only by the user who runs them. A runner started as a different user exits with `error: Failed to read environment secret file <path> (EACCES: permission denied, open '<path>')`. To avoid that, run both commands as the runner's user, replace `/etc/claude` with a directory that user can write to, and pass the resulting file path to `--environment-secret-file`. Any path the runner process can read works.

```bash
mkdir -p /etc/claude
```

Write the environment secret to a file. The command below reads from your terminal so the secret stays out of shell history: paste the value you copied, press Enter, then press Ctrl-D. The subshell's `umask` makes the file readable only by its owner.

```bash
(umask 077 && cat > /etc/claude/environment-secret)
```
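
The shell creates files with mode `666` and `umask 077` clears the group and other bits, leaving `600`. A `umask` only affects new files, so a file that already existed keeps its old mode. The following sketch, with a hypothetical `check_secret_file` helper, confirms the result without printing the secret.

```bash
# Hypothetical helper: succeeds if the current user can read the file,
# the file is non-empty, and its mode is 600 (shown by ls as -rw-------).
check_secret_file() {
  [ -r "$1" ] && [ -s "$1" ] &&
    [ "$(ls -l "$1" | cut -c 1-10)" = "-rw-------" ]
}
```

Run `check_secret_file /etc/claude/environment-secret` as the runner's user, so a permission problem shows up before the runner starts.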

Choose a base directory, replacing `<writable-dir>` in the runner command below with an absolute path that the runner can write to or create. The runner creates the directory at startup, then checks repositories out and creates per-session directories under it. Without `--base-dir` it uses `/workspace`, which only works if that directory already exists and is writable or you start the runner as root.

> [!WARNING]
>
> Use a directory dedicated to the runner, not your home directory or a directory of your own clones. The runner treats whatever it finds at `<writable-dir>/<repo-owner>/<repo>` as its own clone, and can reset it and overwrite or delete files in it.

If the runner can't create or write to the base directory, it exits at startup with an error naming the directory instead of registering. See [Troubleshooting](/docs/en/self-hosted-environments-deploy#troubleshooting).
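
These rules can be checked before the first start. A minimal sketch with a hypothetical `check_base_dir` helper; it only detects existing git checkouts at the `<repo-owner>/<repo>` depth, so it isn't a complete safety check.

```bash
# Hypothetical helper: rejects base directories that look unsafe or unusable.
check_base_dir() {
  local dir="$1"
  case $dir in
    /*) ;;
    *) echo "not an absolute path: $dir" >&2; return 1 ;;
  esac
  if [ "${dir%/}" = "${HOME%/}" ]; then
    echo "refusing to use your home directory" >&2
    return 1
  fi
  # Creates the directory if needed, then confirms this user can write to it.
  if ! mkdir -p "$dir" || [ ! -w "$dir" ]; then
    echo "cannot create or write to: $dir" >&2
    return 1
  fi
  # <dir>/<repo-owner>/<repo>/.git sits three levels below the base directory.
  if [ -n "$(find "$dir" -mindepth 3 -maxdepth 3 -name .git)" ]; then
    echo "existing clones found under: $dir" >&2
    return 1
  fi
}
```

Run it as the runner's user and only before the first start; afterward, the runner's own clones would likely trip the last check.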

To have the runner take only your own sessions, start it with the email address you use at claude.ai:

```bash
claude self-hosted-runner --environment-secret-file '/etc/claude/environment-secret' --base-dir '<writable-dir>' --lock-to-account '<your-email>'
```

Without `--lock-to-account`, the runner can take sessions that other people start, and run them with your access to this machine. To serve those sessions, first [harden your deployment](/docs/en/self-hosted-environments-deploy#harden-your-deployment).

The runner logs `Registered: runner_id=<runner-id>` once it has registered with your environment, then begins polling for work. Started with this command, it stays up between turns and exits after serving one session. To serve more sessions, start the runner again each time it exits. See [If the runner exits](#if-the-runner-exits) for when that happens and what the runner logs.

**3. Verify the runner appears**

Return to the [**Cloud environments** page](https://claude.ai/admin-settings/cloud-environments). Your environment's status changes from **No runners deployed** to **Healthy** within a few seconds of the runner starting. To see the runner itself, open the environment's **Activity** tab and select the **Runners** view. If you don't have access to the admin page, the `Registered: runner_id=<runner-id>` line in the runner's log from the previous step gives you the same signal.
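
To wait for that log line from a script, poll the runner's output. This sketch assumes you started the runner with its output redirected to a fresh file, for example by appending `> runner.log 2>&1 &` to the command; the file name, the function name, and the 30-attempt default are hypothetical.

```bash
# Hypothetical helper: checks the log once per second until the runner
# registers. Prints the matching line, or fails after $2 attempts.
# Assumption: the runner writes its log lines to stdout or stderr.
wait_for_registration() {
  local log="$1" tries="${2:-30}"
  while [ "$tries" -gt 0 ]; do
    if grep -m 1 'Registered: runner_id=' "$log" 2>/dev/null; then
      return 0
    fi
    sleep 1
    tries=$((tries - 1))
  done
  return 1
}
```

Truncate the log on each start; a `Registered` line left over from an earlier run would otherwise match immediately.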

**4. Route a session to the environment**

Start a session at [claude.ai/code](https://claude.ai/code) and select your environment from the environment picker, where self-hosted environments appear alongside Anthropic-hosted ones. Pick the repository you chose in the [prerequisites](#host-and-network): a public repository, or one this host can already clone by its HTTPS URL without being asked for credentials.

The next available runner picks up the queued session and logs `Picked up session <session-id>` along with its active count and capacity, so you can confirm from the runner's own output which host took the session. Watch the session work and read Claude's replies at [claude.ai/code](https://claude.ai/code).
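
If the runner's output goes to a file, you can read the most recent session ID from it. A minimal sketch with a hypothetical `last_session_id` helper, assuming the ID follows `Picked up session` directly and contains only letters, digits, underscores, and hyphens.

```bash
# Hypothetical helper: prints the ID from the last "Picked up session" line.
# Assumption: the ID uses only letters, digits, underscores, and hyphens.
last_session_id() {
  sed -n 's/.*Picked up session \([A-Za-z0-9_-]*\).*/\1/p' "$1" | tail -n 1
}
```

Empty output means the log has no pickup line yet.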

If the session doesn't start working, match what you see:

* **The session sits queued**: see [Troubleshooting](/docs/en/self-hosted-environments-deploy#troubleshooting).
* **The session fails to start with a git error**: if the error includes git's `could not read Username for` followed by your git host's URL, the runner had no HTTPS credentials for that host.
  * **Supply HTTPS credentials**: see [Configure git](/docs/en/self-hosted-environments-deploy#configure-git).
  * **Clone over SSH instead**: if the runner host already has an SSH key, see [Rewrite git URLs for private networks](/docs/en/self-hosted-environments-deploy#rewrite-git-urls-for-private-networks).
  * **After either fix**: start the runner again and watch the failed session instead of starting a new one. If it has failed several times, wait several minutes for the runner to log `Picked up session`.
  * **To use a different repository instead**: [archive](/docs/en/claude-code-on-the-web#archive-sessions) or [delete](/docs/en/claude-code-on-the-web#delete-sessions) the failed session, then start the runner again and start a new session. Otherwise, the runner can pick up the failed session instead of the new one.

### Replace the environment secret

Replace the environment secret if you suspect it leaked, after you lose it, or to rotate it:

* **The secret may have leaked**: follow [the deploy page's steps for a suspected compromise](/docs/en/self-hosted-environments-deploy#after-a-suspected-compromise).
* **You lost the secret or plan to rotate it**: have an [Owner](/docs/en/cloud-environments#organization-shared-environments) go to the [**Cloud environments** page](https://claude.ai/admin-settings/cloud-environments), open the environment's **Configuration** tab, and select **Issue new key**. Roll the new secret out to your runners, then have the Owner revoke the old one on the same tab.

After the old secret is revoked, runners that started with it fail their next authenticated poll and exit, logging `poll auth failed`. Start them again with the new secret, or let your orchestrator restart them.
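
On a single host, one way to roll the new secret out is to write it to a temporary file and rename that over the old one, so a restarting runner never reads a half-written file. This is a sketch with a hypothetical `replace_secret` helper, not a documented rotation procedure.

```bash
# Hypothetical helper: reads the new secret from stdin and swaps it in.
replace_secret() {
  local tmp
  # mktemp creates the file with mode 600. Keeping it in the same directory
  # lets mv perform an atomic rename.
  tmp=$(mktemp "$1.XXXXXX") || return 1
  if cat > "$tmp" && [ -s "$tmp" ]; then
    mv -f "$tmp" "$1"
  else
    # Empty or failed input: keep the existing secret file untouched.
    rm -f "$tmp"
    return 1
  fi
}
```

Run `replace_secret /etc/claude/environment-secret` as the user who owns the current file, paste the new value, press Enter, then press Ctrl-D. The new file belongs to whoever runs the function.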

### If the runner exits

If the runner exits during this quickstart, start it again. It can exit on its own in these cases:

* **Nothing left running**: the log shows `[runner:exit] account workload drained — exiting`. The runner [exits by design](/docs/en/self-hosted-environments#runner-lifecycle) once it's no longer running any session, for example:
  * **You archived or deleted the session**: start the runner again
  * **The session failed to start**: [fix the cause](#session-doesnt-start), then start the runner again
* **Lost contact**: the log shows a `[runner:fatal]` line with `runner record gone server-side` or with `poll auth failed`. If the runner loses contact with Anthropic for a while, for example because the host sleeps, it can exit when it next reaches Anthropic.
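
These log lines are enough to sort an exit into a rough category. A minimal sketch, assuming the runner's output was saved to a file and the relevant line is among the last 20; the function name and the labels it prints are hypothetical.

```bash
# Hypothetical helper: prints an illustrative label for the latest exit.
# Assumption: the relevant line is within the last 20 lines of the log.
exit_reason() {
  local recent
  recent=$(tail -n 20 "$1")
  case $recent in
    *'poll auth failed'*) echo "auth-failed" ;;
    *'runner record gone server-side'*) echo "record-gone" ;;
    *'account workload drained'*) echo "drained" ;;
    *) echo "unknown" ;;
  esac
}
```

`poll auth failed` appears both after lost contact and after a revoked secret, so if it repeats on restart, check whether the secret was replaced.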

After the first turn, the session is still attached and the runner is still up, so you can [send the session a follow-up message](#send-a-follow-up-message-to-a-running-session) without restarting the runner.

For production, deploy the runner under an orchestrator that restarts it on exit and waits longer between restarts when the runner keeps exiting right after it starts. See [Deploy to production](/docs/en/self-hosted-environments-deploy) and [When the runner exits](/docs/en/self-hosted-environments-deploy#when-the-runner-exits).
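
That restart policy can be sketched as capped exponential backoff. The `supervise` name, the 60-second threshold for a healthy run, and the 300-second cap are all assumptions for illustration; this loop is a stand-in for testing, not a substitute for an orchestrator.

```bash
# Hypothetical helper: reruns the given command until you interrupt it.
supervise() {
  local delay=1 started
  while :; do
    started=$(date +%s)
    "$@" || echo "command exited with status $?" >&2
    # Assumption: a run of 60 seconds or more is healthy, so reset the wait.
    if [ $(( $(date +%s) - started )) -ge 60 ]; then
      delay=1
    fi
    sleep "$delay"
    # Double the wait for the next quick exit, capped at an assumed 300 seconds.
    delay=$((delay * 2))
    if [ "$delay" -gt 300 ]; then
      delay=300
    fi
  done
}
```

Prefix the runner command from step 2 with `supervise` to use it. Consecutive quick exits wait 1, 2, 4, 8 seconds and so on, while a runner that served a longer session restarts after one second.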

## Send a follow-up message to a running session

Once a session is running on your environment, send it a follow-up from the `claude` CLI on any machine where you've signed in with `claude auth login`; it doesn't have to be the machine that started the session. The following command posts one message:

```bash
claude -p "your message" --cloud <session-id>
```

For `<session-id>`, pass the bare `session_...` or `cse_...` ID or the session's claude.ai/code URL. A successful send prints `Sent to cloud session.` with the session ID and a view link. Accepted ID forms, JSON output, and the account and policy requirements are on [Send follow-ups from the CLI](/docs/en/claude-code-on-the-web#send-follow-ups-from-the-cli), since the command works the same against Anthropic-hosted sessions.
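
To confirm a send from a script, look for the confirmation text. A minimal sketch with a hypothetical `send_followup` wrapper, assuming `Sent to cloud session.` is printed only on success.

```bash
# Hypothetical wrapper: $1 is the session ID or URL, $2 is the message.
send_followup() {
  local out
  out=$(claude -p "$2" --cloud "$1" 2>&1)
  printf '%s\n' "$out"
  # Assumption: this confirmation text appears only when the send succeeds.
  case $out in
    *'Sent to cloud session.'*) return 0 ;;
    *) return 1 ;;
  esac
}
```

Matching human-readable text can break if the wording changes, so the JSON output described on the linked page is likely a better fit for long-lived automation.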

## What's next

* [Deploy to production](/docs/en/self-hosted-environments-deploy): harden the deployment, control egress, configure git credentials, and run the fleet under Kubernetes or Compose
* [Customize sessions](/docs/en/self-hosted-environments-configuration): wrapper scripts, lifecycle hooks, on-demand runners, MCP servers, and permissions
* [Test end to end](/docs/en/self-hosted-environments-testing): a CI smoke test that dispatches a session and reads Claude's replies