# Self-hosted environments reference
Source: https://code.claude.com/docs/en/self-hosted-environments-reference

Reference for the self-hosted runner and orchestrator: CLI flags, environment variables, and Prometheus metrics.

> [!NOTE]
>
> Self-hosted environments are in public beta on Team and Enterprise plans; an [Owner](/docs/en/cloud-environments#organization-shared-environments) enables them by turning on **Allow self-hosted environments** on the [**Cloud environments** admin page](https://claude.ai/admin-settings/cloud-environments). This page is the flag and metric reference; see the [quickstart](/docs/en/self-hosted-environments-quickstart) for setup and [Deploy to production](/docs/en/self-hosted-environments-deploy) for the fleet recipes.

You run two processes in a [self-hosted environment](/docs/en/self-hosted-environments): the runner, which executes Claude Code [cloud sessions](/docs/en/claude-code-on-the-web) on your hosts, and the optional autoscaling orchestrator, which starts runners as sessions queue. Each has its own flag table. Both run on Linux or macOS hosts, and defaults such as `/workspace` and `~/.claude` assume one of those systems. Run `claude self-hosted-runner --help` for the authoritative flag list on your installed version.

Metric series and a few API fields still use `pool` for what these pages call an environment. The environment ID is the `pool_id` field and has the form `ccpool_...`; wherever these pages show a `pool` identifier, it names the environment. CLI flags and environment variables spell it `environment`, as in `--environment-secret-file`. The deprecated `pool` spellings still work, as the [`--environment-secret-file` row](#runner-cli-flags) describes.

## Runner CLI flags

Most flags have a corresponding environment variable. When both are set, the flag takes precedence. Duration flags take minutes or seconds on the CLI, and the Default column shows the flag's unit. The paired environment variable is always in milliseconds, as its `_MS` suffix indicates: `--exit-if-unused-min 10` is equivalent to `SELF_HOSTED_RUNNER_IDLE_SHUTDOWN_MS=600000`, and a Helm value like `SELF_HOSTED_RUNNER_STARTUP_TIMEOUT_MS: "15"` means 15 milliseconds, not the 15-minute default.
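
If you generate Helm values or other environment files from a script, converting units in one place helps avoid that mistake. This is a minimal sketch, assuming the flag's `-min` or `-sec` suffix names its unit. The `flag_to_env_ms` helper is hypothetical and not part of Claude Code.

```python
# Milliseconds per unit, keyed by flag suffix.
# Assumption: the suffix names the unit the flag takes.
MS_PER_UNIT = {"-min": 60_000, "-sec": 1_000}


def flag_to_env_ms(flag: str, value: int) -> str:
    """Hypothetical helper: turn a duration flag value into a *_MS variable value."""
    for suffix, factor in MS_PER_UNIT.items():
        if flag.endswith(suffix):
            # Environment variables hold strings, so return one.
            return str(value * factor)
    raise ValueError(f"{flag} has no -min or -sec suffix")


print(flag_to_env_ms("--exit-if-unused-min", 10))   # 600000
print(flag_to_env_ms("--startup-timeout-min", 15))  # 900000
print(flag_to_env_ms("--drain-wait-sec", 120))      # 120000
```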

| Flag | Env var | Default | Description |
| :- | :- | :- | :- |
| `--agent-proxy-url <url>` | `SELF_HOSTED_RUNNER_AGENT_PROXY_URL` | unset | The `https://` URL of a [self-hosted Agent Proxy](/docs/en/self-hosted-agent-proxy), with no user name or password. Can't be combined with `--proxy-authorization-command` or `--proxy-authorization-file`. See [Point runners at the Agent Proxy](/docs/en/self-hosted-agent-proxy-setup#point-runners-at-the-agent-proxy). |
| `--api-url <url>` | none | `https://api.anthropic.com` | API base URL. Override only for testing. |
| `--base-dir <path>` | `SELF_HOSTED_RUNNER_BASE_DIR` | `/workspace`; none on Windows | Directory for repository checkouts and per-session working directories. The runner needs write access to this path or its parent. The runner creates the directory at startup and exits with `cannot create or write to base directory` when it can't create or write to it. Before v2.1.225, the runner created the directory when the first session started, so an unusable path failed sessions rather than startup. On Windows, which isn't a supported runner host, there is no default: the runner exits at startup unless you pass the flag or set the variable. Use the same value on every runner in an environment. See [Keep the base directory and capacity identical across runners](/docs/en/self-hosted-environments-deploy#keep-the-base-directory-and-capacity-identical-across-runners). |
| `--capacity <n>` | none | `1` | Maximum concurrent sessions this runner handles. All sessions belong to the same locked [owner](/docs/en/self-hosted-environments#key-concepts). Use the same value on every runner in an environment; see [Keep the base directory and capacity identical across runners](/docs/en/self-hosted-environments-deploy#keep-the-base-directory-and-capacity-identical-across-runners). |
| `--client-label <label>` | `SELF_HOSTED_RUNNER_CLIENT_LABEL` | the host's hostname | Label the runner sends when it registers. The runner also reports it as the `client_label` label of [`claude_code_self_hosted_runner_info`](#prometheus-metrics). Requires Claude Code v2.1.248 or later. |
| `--configure-git` | `SELF_HOSTED_RUNNER_CONFIGURE_GIT=1` | off | At startup, write global git identity, enable Anthropic commit signing, turn on git push negotiation, and install commit hooks that append a `Co-authored-by:` trailer. Push negotiation requires Claude Code v2.1.257 or later. See [Configure git](/docs/en/self-hosted-environments-deploy#configure-git). |
| `--confine-repo-settings <mode>` | `SELF_HOSTED_RUNNER_CONFINE_REPO_SETTINGS` | `warn` | Sets the mode of the guard that flags a session when a repository's committed settings try to grant write or read access outside that session's own workspace, set environment variables, or override the operator's sandbox or hooks posture, such as `sandbox.enabled: false` or `disableAllHooks`. The default `warn` logs the violation and still starts the session, `enforce` refuses the session, and `off` disables the scan. See [Harden your deployment](/docs/en/self-hosted-environments-deploy#harden-your-deployment). |
| `--debug-token-dir <path>` | `SELF_HOSTED_RUNNER_DEBUG_TOKEN_DIR` | unset | Write live tokens to disk for inspection. Debug only; don't use in production. |
| `--defer-shutdown-max-min <n>` | `SELF_HOSTED_RUNNER_DEFER_SHUTDOWN_MAX_MS` | `0` | On the first `SIGTERM` or `SIGINT`, keep serving the sessions already attached instead of draining them. N minutes later, release whatever is still attached and exit. Raise your host's stop timeout before you set this. See [Defer the drain past the first signal](/docs/en/self-hosted-environments-deploy#defer-the-drain-past-the-first-signal). `0` disables. Requires Claude Code v2.1.238 or later. |
| `--drain-grace-sec <n>` | `SELF_HOSTED_RUNNER_DRAIN_GRACE_MS` | `0` | Controls when the runner exits after its active sessions finish, until it receives a shutdown signal or reaches its retire time. `0` exits immediately without polling for more work. A positive value first keeps the runner alive and re-polling the locked owner's queue for that many seconds, at the cost of the per-session container isolation described in the [hardening section](/docs/en/self-hosted-environments-deploy#harden-your-deployment). After a first signal you deferred with [`--defer-shutdown-max-min`](/docs/en/self-hosted-environments-deploy#defer-the-drain-past-the-first-signal), the runner exits as soon as it holds no sessions, whatever you set here. |
| `--drain-marker-file <path>` | `SELF_HOSTED_RUNNER_DRAIN_MARKER_FILE` | unset | Marker file that your host writes to announce a graceful drain before sending `SIGTERM`. When the file exists as the drain starts, the runner reports its exit to Anthropic as a host drain rather than a plain shutdown signal. The drain itself, including the `--drain-wait-sec` hold, runs the same as without the flag. Name a path on a local filesystem that sessions can't write to. Requires Claude Code v2.1.271 or later. |
| `--drain-wait-sec <n>` | `SELF_HOSTED_RUNNER_DRAIN_WAIT_MS` | `0` | Once the drain starts, which is on `SIGTERM` unless you set [`--defer-shutdown-max-min`](/docs/en/self-hosted-environments-deploy#defer-the-drain-past-the-first-signal), wait up to N seconds for each session's in-flight turn and background tasks to finish before terminating the child. During this wait, the runner counts a background task that has just finished as still running until the follow-up turn that reads its result starts, for at most the [`SELF_HOSTED_RUNNER_BG_RESULT_GRACE_MS`](#environment-variable-only-settings) window. [Raise your stop timeout too](/docs/en/self-hosted-environments-deploy#let-running-turns-finish-before-a-restart). |
| `--environment-secret-file <path>` | `SELF_HOSTED_RUNNER_ENVIRONMENT_SECRET` | required | Path to a file containing the environment secret, or, for runners spawned by the [orchestrator](/docs/en/self-hosted-environments-configuration#on-demand-runners), the single-use work-order JWT. `SELF_HOSTED_RUNNER_ENVIRONMENT_SECRET` carries the secret value directly, not a file path. The older `--pool-secret-file` flag and `SELF_HOSTED_RUNNER_POOL_SECRET` variable still work and print a deprecation notice to stderr; preview-program runner builds older than v2.1.216 recognize only those older names. |
| `--exec-path <path>` | `SELF_HOSTED_RUNNER_EXEC_PATH` | own binary | Binary or wrapper script to spawn for each session. See [Wrapper scripts](/docs/en/self-hosted-environments-configuration#wrapper-scripts). |
| `--exit-if-unused-min <n>` | `SELF_HOSTED_RUNNER_IDLE_SHUTDOWN_MS` | `0` | Exit after N minutes of polling with no work ever assigned, for autoscaler scale-down. `0` disables. |
| `--git-host-rewrite <from>=<to>` | none | unset | Rewrite `https://<from>/...` source URLs to `https://<to>/...` before cloning, for split-horizon DNS. Repeatable; flag only. |
| `--git-ssh-rewrite <host>` | none | unset | Rewrite `https://<host>/...` source URLs to `git@<host>:...` before cloning, for SSH-only git hosts. Repeatable; flag only. For Bitbucket Cloud, see [Rewrite git URLs for private networks](/docs/en/self-hosted-environments-deploy#rewrite-git-urls-for-private-networks). |
| `--health-host 127.0.0.1` | none | every network interface | Serve `/healthz` and `/metrics` on `127.0.0.1` only. Requires Claude Code v2.1.341 or later. |
| `--health-port <port>` | `SELF_HOSTED_RUNNER_HEALTH_PORT` | `8080` | Port for the `/healthz` and `/metrics` listener. Set `0` to disable. |
| `--hold-idle-file <path>` | `SELF_HOSTED_RUNNER_HOLD_IDLE_FILE` | unset | File your host keeps changing to hold an idle session on the runner. See [Keep an idle session while its processes run](/docs/en/self-hosted-environments-deploy#keep-an-idle-session-while-its-processes-run). Requires Claude Code v2.1.311 or later. |
| `--hooks-dir <path>` | `SELF_HOSTED_RUNNER_HOOKS_DIR` | unset | Directory of lifecycle hook scripts. See [Lifecycle hooks](/docs/en/self-hosted-environments-configuration#lifecycle-hooks). |
| `--host-config-snapshot <mode>` | `SELF_HOSTED_RUNNER_HOST_CONFIG_SNAPSHOT` | `disk` | Where the runner keeps the startup snapshot of the [host config directory](#environment-variable-only-settings) that it seeds each session from. `disk` copies the snapshot into a runner-owned directory under `--base-dir` and, at each session start, verifies every file against an in-memory digest. If a file in the copy has been modified, the session fails and the runner refuses sessions until you restart it. `memory` holds the whole snapshot on the heap, capped at 64 MiB; over the cap, sessions start without host config and show a notice saying so. When the runner can't write the disk snapshot, it logs the failure and uses `memory` for that run. Requires Claude Code v2.1.271 or later. |
| `--kill-session-after-min <n>` | `SELF_HOSTED_RUNNER_MAX_LIFETIME_MS` | `0` | Limit a session to N minutes of wall-clock time, as a safeguard against stuck sessions. On v2.1.260 or later, the runner releases a session that reaches the limit so it can resume on its user's next message, and terminates it only if it's still on the runner when the [`SELF_HOSTED_RUNNER_MAX_LIFETIME_GRACE_MS`](#environment-variable-only-settings) grace window ends. Before v2.1.260, the runner terminated the session at the limit. See [Some sessions don't count as idle](/docs/en/self-hosted-environments-deploy#some-sessions-don’t-count-as-idle) for the details and how to choose a value. `0` disables. |
| `--lock-to-account <id>` | `SELF_HOSTED_RUNNER_LOCK_TO_ACCOUNT` | unset | Pre-lock the runner to a specific account at startup instead of locking on first session. Accepts an email address or `user_...` ID in the environment's organization. A pre-locked runner never picks up Claude Tag channel sessions, which have no account. |
| `--log-file <path>` | `SELF_HOSTED_RUNNER_LOG_FILE` | unset | Mirror runner logs to a file in addition to stdout and stderr, created with `0600` permissions. Required for `self-hosted-runner doctor` to tail logs locally. |
| `--log-level <level>` | none | `info` | Log verbosity: `info` or `debug`. |
| `--max-hold-min <n>` | `SELF_HOSTED_RUNNER_MAX_HOLD_MS` | `1440` | With `--hold-idle-file`, release a held session anyway N minutes after it went idle. A value at or below `--release-idle-session-min` holds nothing. `0` turns the hold off. Requires Claude Code v2.1.311 or later. |
| `--nested-model-access [bool]` | `SELF_HOSTED_RUNNER_NESTED_MODEL_ACCESS` | off | Let commands in a session run `claude -p` and call the model as the session's owner. The calls can bill usage credits without asking, and they stay out of the session's record. To keep people's access apart, run their sessions as separate Unix users. When the runner doesn't open access for a session, it logs `nested model access NOT OPENED` with the reason. Requires Claude Code v2.1.327 or later. |
| `--nested-model-allow <models>` | `SELF_HOSTED_RUNNER_NESTED_MODEL_ALLOW` | unset | Comma-separated model IDs that `--nested-model-access` forwards calls to. The runner checks each call's model against this list, not the host's `availableModels` setting. An ID ending in `*` matches a prefix. Repeatable, and required with `--nested-model-access`. |
| `--nested-model-call-budget <n>` | `SELF_HOSTED_RUNNER_NESTED_MODEL_CALL_BUDGET` | `200` | Maximum model calls per session through `--nested-model-access`. The limit counts calls and doesn't cap spend. The count restarts with the runner, and when the session moves to another runner. |
| `--no-agent-proxy-session-tokens` | `SELF_HOSTED_RUNNER_NO_AGENT_PROXY_SESSION_TOKENS=1` | off | [Register directly](/docs/en/self-hosted-agent-proxy-deploy#register-a-runner-directly-with-anthropic), so the runner and its sessions hold tokens that also work without the self-hosted Agent Proxy. |
| `--post-session-hook-timeout-sec <n>` | `SELF_HOSTED_RUNNER_POST_SESSION_HOOK_TIMEOUT_MS` | `60` | Time budget for the [`post-session` hook](/docs/en/self-hosted-environments-configuration#post-session) on every session end, including runner shutdown. |
| `--proxy-authorization-command <command>` | `SELF_HOSTED_RUNNER_PROXY_AUTHORIZATION_COMMAND` | unset | Shell command the runner runs for every connection to your egress proxy, using its trimmed stdout as the `Proxy-Authorization` header value. Requires `HTTPS_PROXY` or `HTTP_PROXY`, and can't be combined with `--proxy-authorization-file`. See [Authenticate to an egress proxy](/docs/en/self-hosted-environments-deploy#authenticate-to-an-egress-proxy). Requires Claude Code v2.1.238 or later. |
| `--proxy-authorization-file <path>` | `SELF_HOSTED_RUNNER_PROXY_AUTHORIZATION_FILE` | unset | File the runner reads for every connection to your egress proxy, using its trimmed contents as the `Proxy-Authorization` header value. Use this flag for a token another process rotates in place. Carries the same requirements as `--proxy-authorization-command`, and can't be combined with it. See [Authenticate to an egress proxy](/docs/en/self-hosted-environments-deploy#authenticate-to-an-egress-proxy). Requires Claude Code v2.1.238 or later. |
| `--push-outcome-on-release` | `SELF_HOSTED_RUNNER_PUSH_OUTCOME_ON_RELEASE` | off | On a runner-initiated session end such as a drain or idle release, the runner pushes primary session branches with new commits to `origin` before deleting the workspace. Best-effort; adds 30 seconds to the shutdown budget. Resuming from the pushed branches requires git 2.29 or later. Restrict push access to `claude/*` refs; see [Resumed sessions lose unpushed work](/docs/en/self-hosted-environments-deploy#resumed-sessions-lose-unpushed-work). A `checkout` hook's repositories aren't pushed; snapshot those from the [`post-session` hook](/docs/en/self-hosted-environments-configuration#post-session). |
| `--release-idle-session-min <n>` | `SELF_HOSTED_RUNNER_SESSION_IDLE_MS` | `0` | Release a session slot after N minutes of inactivity once a turn finishes or the session waits for the user's action. [Some sessions don't count as idle](/docs/en/self-hosted-environments-deploy#some-sessions-don’t-count-as-idle), so pair with `--kill-session-after-min`. A finished background task keeps the session busy for at most the [`SELF_HOSTED_RUNNER_BG_RESULT_GRACE_MS`](#environment-variable-only-settings) window. To delay a release, set [`--hold-idle-file`](/docs/en/self-hosted-environments-deploy#keep-an-idle-session-while-its-processes-run). `0` disables. |
| `--remove-session-state [bool]` | `SELF_HOSTED_RUNNER_REMOVE_SESSION_STATE` | off | Remove a session's per-session directories under `<base-dir>/_sessions/` when the session ends on this runner, whatever the outcome. [Reuse a pre-warmed checkout](/docs/en/self-hosted-environments-deploy#reuse-a-pre-warmed-checkout) describes what they hold and who can read them when they stay. The removal is best-effort: the per-session directories stay in place when the runner is killed or reaches its drain deadline before cleanup runs. With the flag on, a failed or interrupted session's debug log isn't kept on disk. Requires Claude Code v2.1.268 or later. |
| `--repository-folder <owner>/<repo>=<folder>` | `SELF_HOSTED_RUNNER_REPOSITORY_FOLDER` | unset | At `--capacity 1`, use `<folder>` as the clone of a repository that no `checkout` hook prepares. Repeatable; comma-separated in the variable. See [Reuse a pre-warmed checkout](/docs/en/self-hosted-environments-deploy#reuse-a-pre-warmed-checkout). Requires Claude Code v2.1.328 or later. |
| `--retire-at <epoch-seconds>` | `SELF_HOSTED_RUNNER_RETIRE_AT` | unset | Retire the runner at an absolute Unix timestamp in seconds, for infrastructure that kills the runner at a known time; [Runner lifecycle](/docs/en/self-hosted-environments#runner-lifecycle) describes the release sequence and how to size the margin. Values before 2001 or after the year 5138 are rejected by the flag and ignored by the environment variable. |
| `--server-auto-mode-lists <mode>` | `SELF_HOSTED_RUNNER_SERVER_AUTO_MODE_LISTS` | `no-allow` | Which of the [auto mode](/docs/en/permission-modes#eliminate-prompts-with-auto-mode) classifier rule lists that the control plane sends with a session may reach that session: `all`, `no-allow`, or `none`. See [Auto mode rule lists](#auto-mode-rule-lists) for what each value applies. An invalid value stops the runner at startup. Requires Claude Code v2.1.295 or later. |
| `--session-stop-grace-sec <n>` | `SELF_HOSTED_RUNNER_SESSION_STOP_GRACE_MS` | `5` | How long to wait for the Claude process to exit cleanly after a session ends, before force-killing it. Raise the value if the child's own `SessionEnd` hooks need more time. |
| `--start-dir <owner>/<repo>=<folder>` | `SELF_HOSTED_RUNNER_START_DIR` | unset | Have Claude start work in `<folder>` when `<owner>/<repo>` is the session's first repository, as in `acme/web=services/api`. Settings, hooks, and MCP servers [load as they do without the flag](/docs/en/self-hosted-environments-configuration#repository-settings-in-sessions-with-several-repositories). Repeatable; comma-separated in the variable. Requires Claude Code v2.1.330 or later. |
| `--startup-timeout-min <n>` | `SELF_HOSTED_RUNNER_STARTUP_TIMEOUT_MS` | `15` | How long to wait on a child process that hasn't initialized before releasing the session's slot. See [Session startup timeout](#session-startup-timeout) for where the count starts and which sessions it leaves running. `0` disables the timeout. On v2.1.337 or later, if the `--release-idle-session-min` limit comes first, the runner can apply it to a resumed session that loads with nothing to run. |
| `--trust-workspace [bool]` | `SELF_HOSTED_RUNNER_TRUST_WORKSPACE` | on | Honor a repository's `permissions.allow` and `additionalDirectories`. Set `false` to ignore both, along with the repository's hooks, `model`, and access-granting `sandbox.*` keys such as `sandbox.network.allowedDomains`. In that case, put the settings that sessions need in the [host config directory](#environment-variable-only-settings)'s `settings.json`, with absolute paths in `additionalDirectories`. A wrapper script or runner [`command` hook](/docs/en/self-hosted-environments-configuration#command) must pass on `CLAUDE_CODE_IGNORE_PERSISTED_TRUST`, or it can undo `false`. Ignoring hooks requires v2.1.319 or later. Ignoring `model` and those keys requires v2.1.339 or later. |
| `--use-anthropic-git-proxy` | `CLAUDE_RUNNER_USE_GIT_PROXY=1` | off | Clone repositories on github.com via the [Anthropic git proxy](/docs/en/self-hosted-environments-deploy#use-the-anthropic-git-proxy) instead of customer-managed git auth. Requires `--capacity 1` and git 2.32 or later; the runner refuses to start otherwise. Also requires Claude Code v2.1.267 or later. Supersedes the rewrite flags. |
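
Several rows in this table restrict which flags you can combine. A deployment script could check those rules before it launches a runner. This sketch covers four of them and assumes that a flag's presence means it's on and that no environment variable supplies a missing value. The `find_conflicts` and `runner_command` helpers and the secret path are hypothetical, and the runner's own startup checks remain authoritative.

```python
import shlex
from typing import Dict, List, Optional

# Maps each flag to its value; None marks a flag passed without a value.
Flags = Dict[str, Optional[str]]


def find_conflicts(flags: Flags) -> List[str]:
    """Hypothetical check for four of the flag combinations the table rules out.

    Assumption: a flag is on when present, and environment variables are ignored.
    """
    problems = []
    auth = [
        name
        for name in ("--proxy-authorization-command", "--proxy-authorization-file")
        if name in flags
    ]
    if len(auth) == 2:
        problems.append("set only one --proxy-authorization-* flag")
    if auth and "--agent-proxy-url" in flags:
        problems.append("--agent-proxy-url excludes --proxy-authorization-*")
    # --capacity defaults to 1 when it's omitted.
    if "--use-anthropic-git-proxy" in flags and flags.get("--capacity", "1") != "1":
        problems.append("--use-anthropic-git-proxy needs --capacity 1")
    if "--nested-model-access" in flags and "--nested-model-allow" not in flags:
        problems.append("--nested-model-access needs --nested-model-allow")
    return problems


def runner_command(flags: Flags) -> str:
    """Hypothetical helper: build a shell-quoted command line, or raise on a conflict."""
    problems = find_conflicts(flags)
    if problems:
        raise ValueError("; ".join(problems))
    argv = ["claude", "self-hosted-runner"]
    for name, value in flags.items():
        argv.append(name)
        if value is not None:
            argv.append(value)
    return shlex.join(argv)


print(runner_command({
    "--environment-secret-file": "/etc/runner/secret",  # hypothetical path
    "--capacity": "1",
    "--use-anthropic-git-proxy": None,
}))
```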

Most duration flags have a maximum, chosen to keep each timeout inside the runtime's 32-bit timer ceiling of roughly 24.85 days. The `--*-min` flags cap at 10080 minutes (7 days), `--drain-grace-sec` at 604800 seconds (also 7 days), and `--drain-wait-sec` at 86400 seconds (24 hours). `--session-stop-grace-sec` and `--post-session-hook-timeout-sec` are uncapped. What happens when a value exceeds its cap depends on where you set it:

* **Flag**: startup fails with an error.
* **Environment variable**: the runner clamps the value to the timer ceiling rather than rejecting it.
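
The difference between the two surfaces can be modeled in a few lines. This sketch assumes the ceiling is `2**31 - 1` milliseconds, the largest signed 32-bit integer, which matches the figure of roughly 24.85 days. The function names are hypothetical and model the documented behavior, not the runner's source.

```python
from typing import Optional

# Assumption: the ceiling is the largest signed 32-bit integer, in milliseconds.
TIMER_CEILING_MS = 2**31 - 1

# Caps for the second-based flags that have one.
SEC_CAPS = {"--drain-grace-sec": 604_800, "--drain-wait-sec": 86_400}


def flag_cap(flag: str) -> Optional[int]:
    """Hypothetical lookup: the cap in the flag's own unit, or None if uncapped."""
    return 10_080 if flag.endswith("-min") else SEC_CAPS.get(flag)


def duration_from_flag(flag: str, value: int) -> int:
    """Hypothetical model of the flag surface: reject a value over the cap."""
    cap = flag_cap(flag)
    if cap is not None and value > cap:
        raise ValueError(f"{flag} {value} exceeds the cap of {cap}")
    return value * (60_000 if flag.endswith("-min") else 1_000)


def duration_from_env(value_ms: int) -> int:
    """Hypothetical model of the variable surface: clamp to the timer ceiling."""
    return min(value_ms, TIMER_CEILING_MS)


print(round(TIMER_CEILING_MS / 86_400_000, 3))  # 24.855 (days)
print(duration_from_env(30 * 86_400_000))       # 2147483647 (30 days, clamped)
try:
    duration_from_flag("--kill-session-after-min", 30 * 24 * 60)
except ValueError as err:
    print(err)  # the same 30 days, passed as a flag, is rejected
```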

### Session startup timeout

If a session lost its slot during a turn such as `/code-review`, update the runner and the child binary to v2.1.309 or later. From v2.1.299 through v2.1.308, the runner released a session, even mid-turn, once the startup timeout passed without a `user` or `assistant` message.

With `--startup-timeout-min <n>`, the runner releases a session's slot when its child hasn't initialized within `<n>` minutes after cloning. During a turn that begins before the child initializes, the session keeps its slot until `<n>` minutes pass with no line on the child's [activity channel](/docs/en/self-hosted-environments-configuration#keep-stdin-and-file-descriptor-3-attached). Once the child initializes, the runner clears that count and `--release-idle-session-min` governs release. To limit a session whose child is alive but stuck, set `--kill-session-after-min`.
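
The three cases differ only in where the count starts, or whether it runs at all. This is a simplified sketch, assuming that during an early turn the count restarts at each activity line. It leaves out the v2.1.337 interaction with `--release-idle-session-min`. The function and its parameters are hypothetical.

```python
from typing import Optional


def startup_timeout_expired(
    now: float,
    cloned_at: float,
    timeout_min: float,
    initialized: bool,
    early_turn_last_activity: Optional[float] = None,
) -> bool:
    """Hypothetical model of --startup-timeout-min. All times are in minutes."""
    # 0 disables the timeout, and an initialized child clears the count.
    if timeout_min == 0 or initialized:
        return False
    # Assumption: during a turn that began before initialization, the count
    # runs from the latest activity line instead of from the clone.
    if early_turn_last_activity is not None:
        return now - early_turn_last_activity >= timeout_min
    return now - cloned_at >= timeout_min


# 20 minutes after cloning, with the default 15-minute timeout:
print(startup_timeout_expired(20, 0, 15, initialized=False))  # True
print(startup_timeout_expired(20, 0, 15, initialized=False,
                              early_turn_last_activity=18))   # False
print(startup_timeout_expired(20, 0, 15, initialized=True))   # False
```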

### Auto mode rule lists

`--server-auto-mode-lists` lets you decide which [auto mode](/docs/en/permission-modes#eliminate-prompts-with-auto-mode) classifier rules from outside the runner reach the sessions on your runners. Anthropic's control plane can send rule lists with a session and ask the runner to apply them. Some entries may be rules an admin of your organization wrote. The lists are `environment`, `soft_deny`, and `allow`:

* **`environment`**: an entry can make the classifier allow more as well as less.
* **`soft_deny`**: an entry blocks an action unless the user explicitly asked for it or an `allow` exception applies.
* **`allow`**: the exceptions to `soft_deny` entries.

The flag's value picks which lists the runner applies:

* **`no-allow`**: the default. Applies `environment` and `soft_deny` and withholds `allow`. An `environment` entry can still make the classifier allow more, so the default doesn't rule out every loosening.
* **`all`**: applies all three lists.
* **`none`**: applies none of them. Pick `none` to rule out every loosening from these lists. It also drops the `soft_deny` restrictions.
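
The three modes amount to a filter over the lists the control plane sends. This sketch shows that mapping, assuming each list can be treated as a list of strings. The `apply_mode` helper and the rule text are hypothetical placeholders.

```python
from typing import Dict, List

# The lists each --server-auto-mode-lists value lets through.
APPLIED_LISTS = {
    "all": ("environment", "soft_deny", "allow"),
    "no-allow": ("environment", "soft_deny"),
    "none": (),
}


def apply_mode(sent: Dict[str, List[str]], mode: str = "no-allow") -> Dict[str, List[str]]:
    """Hypothetical filter: keep only the lists that the mode applies."""
    if mode not in APPLIED_LISTS:
        # The runner stops at startup on an invalid value.
        raise ValueError(f"invalid mode: {mode}")
    return {name: rules for name, rules in sent.items() if name in APPLIED_LISTS[mode]}


# Assumption: entries are plain strings; these are placeholders, not real rules.
sent = {"environment": ["env rule"], "soft_deny": ["deny rule"], "allow": ["exception"]}
print(sorted(apply_mode(sent)))  # ['environment', 'soft_deny']
print(apply_mode(sent, "none"))  # {}
```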

No runner setting makes the control plane ask the runner to apply the lists. When it doesn't ask, sessions receive no list whatever you set. To see which happened, start the runner with `--log-level debug`. For each session the runner then logs a line containing `the server asked this runner to apply`, or one containing `the server did not ask this runner to apply the auto mode lists it sends`.
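
To count those outcomes across many sessions, you could scan a debug log for the two phrases. This sketch matches only the documented substrings and assumes nothing else about the line format. The `tally` helper is hypothetical, and the sample input reuses the phrases as stand-ins for real log lines.

```python
from collections import Counter
from typing import Iterable

ASKED = "the server asked this runner to apply"
NOT_ASKED = "the server did not ask this runner to apply the auto mode lists it sends"


def tally(lines: Iterable[str]) -> Counter:
    """Hypothetical helper: count log lines that contain each phrase."""
    counts = Counter()
    for line in lines:
        if NOT_ASKED in line:
            counts["not asked"] += 1
        elif ASKED in line:
            counts["asked"] += 1
    return counts


# Stand-in input, not real runner output.
sample = [ASKED, "an unrelated line", NOT_ASKED, ASKED]
result = tally(sample)
print(result["asked"], result["not asked"])  # 2 1
```

An open file object iterates line by line, so you can pass `tally` the file that `--log-file` writes.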

## Orchestrator CLI flags

The `self-hosted-runner orchestrator` subcommand spawns [on-demand runners](/docs/en/self-hosted-environments-configuration#on-demand-runners). It accepts `--api-url`, `--environment-secret-file`, `--hooks-dir`, `--health-port`, and `--log-level` with the same defaults as the runner and, where the runner's flag has one, the same environment variable. The exception is `--hooks-dir`, which is required and must contain a `spawn-runner` hook. The orchestrator also takes its own flags:

| Flag | Default | Description |
| :- | :- | :- |
| `--agent-proxy-url <url>` | unset | Self-hosted Agent Proxy URL for the runners that your `spawn-runner` hook starts. Takes precedence over `SELF_HOSTED_RUNNER_AGENT_PROXY_URL` in the orchestrator's environment. The orchestrator exits at start on an unusable URL. Your hook receives the URL in that variable and must set it on each runner it starts. |
| `--hook-concurrency <n>` | `4` | Maximum `spawn-runner` hooks running in parallel. Also caps how many spawn requests are claimed per poll. |
| `--hook-timeout <sec>` | `60` | Terminate the hook's process tree after this many seconds. The timeout plus its 5-second kill grace must stay below `--expected-spawn-seconds`; the orchestrator enforces this at startup. |
| `--hook-label <label>=<values>` | unset | Pass a session's [`--metadata`](/docs/en/cli-reference#cli-flags) label to the hook as `CLAUDE_RUNNER_META_<LABEL>`. List allowed values as `size=small,large` or `cpus=1..64`. A spawn request with another value [blocks the session from spawning](/docs/en/self-hosted-environments-configuration#the-spawn-runner-hook). Fixed-fleet runners ignore labels and can take the session. Repeat per label, identically on every replica. Requires `--min-idle 0` and Claude Code v2.1.328 or later. |
| `--expected-spawn-seconds <sec>` | `120` | Expected p99 time from when the orchestrator receives a spawn request to when the runner registers, including any wait for capacity on your platform. The server enforces a range of 10 to 3600. Sent on every poll as the server-side lease: if no runner registers before it elapses, the session is re-offered with a fresh order ID. All replicas must share this value. |
| `--min-idle <n>` | `0` | Keep at least N idle session slots free by spawning standby runners proactively. `0` disables pre-warming. Pair with the runner's `--exit-if-unused-min` so surplus standby runners reclaim themselves. |
| `--no-agent-proxy-session-tokens` | off | Have the runners that your hook starts [register directly](/docs/en/self-hosted-agent-proxy-deploy#register-a-runner-directly-with-anthropic). Your hook receives the setting as `SELF_HOSTED_RUNNER_NO_AGENT_PROXY_SESSION_TOKENS` and must set it on each runner it starts. |
| `--shutdown-drain-sec <n>` | `0` | On `SIGTERM`, stop polling for spawn requests and give running `spawn-runner` hooks and any unanswered poll up to this many seconds to finish before stopping what's left. At `0`, stop running hooks immediately. Maximum `3600`, which the orchestrator enforces at startup. To choose a value, see [Size `--shutdown-drain-sec` and the orchestrator's stop timeout](/docs/en/self-hosted-environments-configuration#size-shutdown-drain-sec-and-the-supervisors-stop-timeout-for-the-orchestrator). Requires Claude Code v2.1.299 or later. |
| `--health-host 127.0.0.1` | every network interface | Serve [`/healthz`](#health-endpoint) and `/metrics` on `127.0.0.1` only, so clients that connect over the network fail. The orchestrator exits at startup on any other value. Before you set the flag, see [Serve orchestrator health endpoints on loopback only](/docs/en/self-hosted-environments-configuration#serve-orchestrator-health-endpoints-on-loopback-only). Requires Claude Code v2.1.334 or later. |
| `--debug-dir <path>` | unset | Write debug files for each spawn request to disk. Debug only; don't set in production. |
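
Several orchestrator flags have limits or constrain each other, so it can help to check a planned configuration before rolling it out to every replica. This sketch encodes the limits from the table, assuming the 10 to 3600 range is inclusive. The `check_orchestrator` helper is hypothetical, and the orchestrator and server remain the source of truth.

```python
from typing import List

KILL_GRACE_SEC = 5  # grace period added to --hook-timeout


def check_orchestrator(
    hook_timeout: int = 60,
    expected_spawn: int = 120,
    shutdown_drain: int = 0,
    min_idle: int = 0,
    uses_hook_labels: bool = False,
) -> List[str]:
    """Hypothetical preflight check; the defaults mirror the table."""
    problems = []
    # The timeout plus the kill grace must stay strictly below the lease.
    if hook_timeout + KILL_GRACE_SEC >= expected_spawn:
        problems.append("--hook-timeout + 5 must be below --expected-spawn-seconds")
    # Assumption: both ends of the range are allowed.
    if not 10 <= expected_spawn <= 3600:
        problems.append("--expected-spawn-seconds must be 10 to 3600")
    if shutdown_drain > 3600:
        problems.append("--shutdown-drain-sec must be at most 3600")
    if uses_hook_labels and min_idle != 0:
        problems.append("--hook-label requires --min-idle 0")
    return problems


print(check_orchestrator())                                    # []
print(len(check_orchestrator(expected_spawn=60)))              # 1 (60 + 5 is not below 60)
print(check_orchestrator(hook_timeout=54, expected_spawn=60))  # []
```

If you lower `--expected-spawn-seconds` to 65 or less, you also have to lower `--hook-timeout` from its 60-second default.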

### SCM connector flags

The SCM connector isn't available, so leave the flags in this section unset. If you set `--scm-connector-host`, the connection doesn't open, and the orchestrator keeps retrying it. Runners still start as sessions queue.

The connector is a standing WebSocket connection from the orchestrator to Anthropic's control plane. It's designed to let hosted pre-session flows, such as the repository picker and the branch or ref resolver, reach a GitHub Enterprise Server host that's only routable from inside your network. See [Network requirements](/docs/en/github-enterprise-server#network-requirements) on the GitHub Enterprise Server page for what those flows need.

| Flag | Default | Description |
| :- | :- | :- |
| `--scm-connector-host <host[:port]>` | unset | GitHub Enterprise Server hostname to forward requests to. Port defaults to `443`. |
| `--scm-connector-id <n>` | required with `--scm-connector-host` | The numeric ID of your organization's GitHub Enterprise Server connection. |
| `--scm-connector-provider <slug>` | `ghe` | Path segment identifying the provider, matching `^[a-z0-9-]{1,32}$`. |
| `--scm-connector-ca-file <path>` | unset | Extra CA bundle, in PEM format, for TLS connections to the GitHub Enterprise Server host. |
| `--scm-connector-host-rewrite <from>=<to_host:to_port>` | unset | For end-to-end testing only: redirects the TCP connection while keeping the Host header and TLS SNI as `--scm-connector-host`. |

On each connection attempt the orchestrator sends its existing environment secret, and it retries automatically with exponential backoff, capped at 30 seconds plus jitter.

## Environment-variable-only settings

These runner settings are read from the environment only and cover behavior most deployments leave at the default:

| Env var | Default | Description |
| :- | :- | :- |
| `SELF_HOSTED_RUNNER_BG_RESULT_GRACE_MS` | `30000` | How long the runner considers a session busy after a background task finishes while the follow-up turn that reads the result hasn't started. The [`--drain-wait-sec` and `--release-idle-session-min` rows](#runner-cli-flags) describe where the hold applies on drain and idle release, and [Runner lifecycle](/docs/en/self-hosted-environments#runner-lifecycle) describes where it applies on `--retire-at` retirement. `0` or an unusable value falls back to the default, so the hold can't be turned off. Requires Claude Code v2.1.228 or later. |
| `SELF_HOSTED_RUNNER_HOST_CONFIG_DIR` | `~/.claude` | Directory captured into the runner's startup snapshot and seeded into each session's `CLAUDE_CONFIG_DIR`; changes on disk apply after a runner restart. Setting the variable, even to its own default, also moves where the runner reads `.claude.json` for [MCP seeding](/docs/en/self-hosted-environments-configuration#mcp-servers). Point it at an empty directory to disable seeding entirely. |
| `SELF_HOSTED_RUNNER_MAX_LIFETIME_GRACE_MS` | `900000` | How long the runner waits for a running turn to finish or the release to complete after a session reaches its `--kill-session-after-min` limit, before it terminates the session. |
| `SELF_HOSTED_RUNNER_POST_TURN_SETTLE_MS` | `7000` | Cap on how long the runner counts a session as busy for the `--drain-wait-sec` drain after a turn finishes, while the session's process reports the turn's end to Anthropic. `0` or an unusable value falls back to the default, so the hold can't be turned off. Requires Claude Code v2.1.275 or later. |
| `SELF_HOSTED_RUNNER_SKIP_AGENT_PROXY_CHECK` | unset | When `1`, the runner starts sessions without checking that it can reach the [self-hosted Agent Proxy](/docs/en/self-hosted-agent-proxy). The runner also [registers directly](/docs/en/self-hosted-agent-proxy-deploy#register-a-runner-directly-with-anthropic), so it needs direct access to the Anthropic API. Set the variable only when your [`--exec-path`](#runner-cli-flags) program gives sessions a route to the proxy, or trust in its listener certificate, that the runner lacks. Sessions still need the proxy, as do HTTPS clones without `--use-anthropic-git-proxy`. |
| `SELF_HOSTED_RUNNER_SIGKILL_GRACE_MS` | `30000` | How long the runner waits for the OS to deliver `SIGKILL` to a child stuck in uninterruptible I/O before the runner itself exits. Floored at `--post-session-hook-timeout-sec` plus 15 seconds, plus another 30 seconds when `--push-outcome-on-release` is set, so the effective minimum is 75 seconds at defaults. |
| `CLAUDE_RUNNER_DISABLE_RENEWAL_WARNING` | unset | When `1`, the runner doesn't post `The server has refused to renew this session's access to the model` in a session. After each refusal, it waits until the next scheduled renewal to ask again. Requires Claude Code v2.1.319 or later. |
| `CLAUDE_RUNNER_FETCH_DEPTH` | `50` | Git fetch depth for fresh clones. Set a positive integer, or `full` or `0` for a complete fetch. For a clone that's already in the workspace, see [Reuse a pre-warmed checkout](/docs/en/self-hosted-environments-deploy#reuse-a-pre-warmed-checkout). |
| `CLAUDE_RUNNER_FETCH_SERVER_PROGRESS_CAP_MS` | `600000` | How long in milliseconds, per attempt, a git fetch may wait for its first data while the git server's own progress numbers keep rising, as when the server prepares the pack for a large repository. `0` or `off` turns the wait off: such a fetch is then cut off after two minutes without data. Any other whole number is clamped to between `120000` and `1800000`, 2 to 30 minutes. Requires Claude Code v2.1.295 or later. |
| `CLAUDE_RUNNER_SKIP_GIT_VERIFY` | unset | When `1`, skip the `.git` presence check after a `checkout` hook runs. Set this when your hook materializes a non-git source. |
| `FORCE_AUTOUPDATE_PLUGINS` | unset | When `1`, let plugin marketplaces auto-update even though the binary is pinned |
| `CLAUDE_CODE_DISABLE_BOOT_IDLE_REPORT` | unset | When `1`, the runner uses the `--startup-timeout-min` limit instead of a shorter `--release-idle-session-min` limit to release a resumed session with nothing to run. The `ready_idle_sessions` [metric](#prometheus-metrics) stays at `0`. Requires Claude Code v2.1.337 or later. |
| `CLAUDE_CODE_DISABLE_ARTIFACT` | unset | When `1`, disable the Artifact tool in sessions regardless of the organization's admin setting, and drop the `*.frame.claudeusercontent.com` egress requirement |
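
The following fragment is a minimal sketch of setting a few of these variables, assuming the runner is a Kubernetes container. The values and the directory path are illustrative assumptions, not recommendations:

```yaml theme={null}
# Fragment of a runner container spec. All values are illustrative.
env:
  # 20 minutes in milliseconds: 20 * 60 * 1000. The default is 900000.
  - name: SELF_HOSTED_RUNNER_MAX_LIFETIME_GRACE_MS
    value: "1200000"
  # Fetch full history on fresh clones instead of the default depth of 50.
  - name: CLAUDE_RUNNER_FETCH_DEPTH
    value: "full"
  # 15 minutes, inside the 120000 to 1800000 range, so it isn't clamped.
  - name: CLAUDE_RUNNER_FETCH_SERVER_PROGRESS_CAP_MS
    value: "900000"
  # Hypothetical path to an empty directory, which disables seeding.
  - name: SELF_HOSTED_RUNNER_HOST_CONFIG_DIR
    value: "/var/lib/claude-empty-config"
```

Kubernetes requires `env` values to be strings, so quote the numbers.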

## Telemetry

Session children send operational telemetry to Anthropic unless you turn it off. For what telemetry contains, see [Telemetry services](/docs/en/data-usage#telemetry-services). Set telemetry variables on the runner process; the runner re-asserts them after applying server-provided environment variables, so the operator's setting takes precedence over the server's.

One control is specific to self-hosted environments: `CLAUDE_CODE_BYOC_ENABLE_DATADOG=1` opts in to Datadog operational metrics, which are off by default in self-hosted environments. The general Claude Code telemetry controls, `DISABLE_TELEMETRY`, `DO_NOT_TRACK`, `DISABLE_ERROR_REPORTING`, and `CLAUDE_CODE_DISABLE_NONESSENTIAL_TRAFFIC`, apply to session children as documented in the [environment variable reference](/docs/en/env-vars). [`CLAUDE_CODE_DISABLE_FEATURE_FLAGS`](/docs/en/env-vars#variables) is related but different: setting `CLAUDE_CODE_DISABLE_FEATURE_FLAGS=1` disables feature-flag fetching, and telemetry stays on unless `DISABLE_TELEMETRY` is also set. `CLAUDE_CODE_DISABLE_FEATURE_FLAGS` requires Claude Code v2.1.319 or later.

`CLAUDE_CODE_ENABLE_TELEMETRY` is unrelated: it enables OpenTelemetry export to your own collector, as described in [Monitoring](/docs/en/monitoring-usage), and doesn't control Anthropic's analytics.
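
Because `CLAUDE_CODE_ENABLE_TELEMETRY` doesn't control Anthropic's analytics, you can combine it with the other controls. This sketch, assuming the runner is a Kubernetes container, turns off reporting to Anthropic while keeping OpenTelemetry export to your own collector. Which controls you set is a policy choice; the selection here is only an example:

```yaml theme={null}
# Fragment of a runner container spec. The selection is illustrative.
env:
  # Turn off operational telemetry and error reporting to Anthropic.
  - name: DISABLE_TELEMETRY
    value: "1"
  - name: DISABLE_ERROR_REPORTING
    value: "1"
  # Separate control: stops feature-flag fetching only (v2.1.319 or later).
  - name: CLAUDE_CODE_DISABLE_FEATURE_FLAGS
    value: "1"
  # Enables OpenTelemetry export to your own collector. The exporter
  # settings it also needs are left out of this fragment.
  - name: CLAUDE_CODE_ENABLE_TELEMETRY
    value: "1"
```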

## Health endpoint

The runner serves `GET /healthz` on the configured health port once it has registered and finished its startup checks. From then on, the response is `200 OK` whenever the process is alive, whatever state the poll loop is in, so an HTTP probe on this endpoint detects a dead process only. The JSON body describes current state:

```json theme={null}
{
  "status": "ok",
  "runner_id": "ccrunner_...",
  "active_sessions": 2,
  "connected": true,
  "last_error": null,
  "last_poll_at": "2026-03-31T18:04:11.220Z",
  "last_poll_age_ms": 842
}
```

To see why the last poll failed, read the `last_error` field. One failed poll sets the `connected` field to `false` and the next successful one sets it back to `true`, so don't restart a runner on a single `false`. Anyone who can reach the health port can read `last_error`, which can show host names and error text from a proxy or the server. Both fields require Claude Code v2.1.347 or later.

Alert on `last_poll_age_ms`, but don't use it in a liveness probe; keep that probe on the HTTP status code. The value is the time since the last successful poll, so it also rises while the runner can't reach Anthropic. Both `last_poll_at` and `last_poll_age_ms` are `null` until the first poll succeeds. To catch polls that fail from the start, also alert on `claude_code_self_hosted_runner_poll_errors_total`, listed under [Prometheus metrics](#prometheus-metrics).
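
A minimal sketch of status-code-only probes, assuming a Kubernetes container on the default health port 8080. The periods and thresholds are assumptions to tune for your hosts:

```yaml theme={null}
# Fragment of a runner container spec. Timings are illustrative.
ports:
  - name: health
    containerPort: 8080
# /healthz isn't served until registration and startup checks finish, so
# hold off the liveness probe for up to 30 * 10s = 5 minutes.
startupProbe:
  httpGet:
    path: /healthz
    port: health
  periodSeconds: 10
  failureThreshold: 30
# HTTP probes judge the status code only and ignore the JSON body, so a
# runner that can't reach Anthropic isn't restarted.
livenessProbe:
  httpGet:
    path: /healthz
    port: health
  periodSeconds: 30
  failureThreshold: 3
```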

### Orchestrator health endpoint

The orchestrator's `/healthz`, on its health port, returns `200` whenever the process is alive. The body includes these top-level fields:

* `connected`: whether the most recent poll succeeded. To catch failing polls, gate readiness and alerting on this field.
* `last_error`: the reason when `connected` is `false`.
* `queue_counts`: spawn request counts by state.

> [!TIP]
>
> For an HTTP readiness probe, use the orchestrator's `GET /readyz` endpoint. The endpoint returns `200` when the most recent poll succeeded and `503` otherwise. Requires Claude Code v2.1.341 or later.
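
One way to split the two endpoints between probes, assuming a Kubernetes container with a port named `health`. The timings are assumptions:

```yaml theme={null}
# Fragment of an orchestrator container spec. Timings are illustrative.
# Restart only when the process stops answering.
livenessProbe:
  httpGet:
    path: /healthz
    port: health
  periodSeconds: 30
  failureThreshold: 3
# Mark the pod unready after three consecutive failed checks, such as the
# 503 that /readyz returns after a failed poll (v2.1.341 or later).
readinessProbe:
  httpGet:
    path: /readyz
    port: health
  periodSeconds: 15
  failureThreshold: 3
```

Keeping `/readyz` out of the liveness probe means failing polls mark the pod unready instead of restarting it.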

When the [SCM connector](#scm-connector-flags) is configured, the orchestrator's `/healthz` body also carries `scm_connector_connected` and a `scm_connector` object with `connected`, `last_connected_at`, `last_error`, `reconnects`, and `requests_forwarded`. Both fields are `null` when `--scm-connector-host` isn't set.

## Prometheus metrics

Each runner serves Prometheus metrics at `GET /metrics` on the same port as `/healthz`. Key series:

| Series | Notes |
| :- | :- |
| `claude_code_self_hosted_runner_info{runner_id,version,client_label}` | Always `1`; useful for fleet inventory and version-drift detection |
| `claude_code_self_hosted_runner_capacity` | Configured `--capacity` |
| `claude_code_self_hosted_runner_memory_available_bytes` | Approximate memory left before the kernel kills processes, on Linux. When it falls below 10% of `claude_code_self_hosted_runner_memory_limit_bytes`, the memory limit of the runner's container or machine, the runner logs `memory is running out`. Lower `--capacity` or add memory. Requires Claude Code v2.1.347 or later. |
| `claude_code_self_hosted_runner_active_sessions` | Sessions currently running |
| `claude_code_self_hosted_runner_locked_account{email}` | Present once the runner has locked to a user and a session token carrying an `act.email` claim has been issued. The series is absent on a runner locked to a Claude Tag agent, whose session tokens carry no `act.email`. The label value is the account email; if your metrics store is broadly readable, drop or hash the label at scrape time, for example with Prometheus `metric_relabel_configs`. |
| `claude_code_self_hosted_runner_environment_secret_expiration_timestamp_seconds` | Unix time when the runner's environment secret expires. Create a new secret on the environment's **Configuration** tab before then, because no runner can register with an expired one. Absent on a runner started with a [work order](/docs/en/self-hosted-environments-configuration#on-demand-runners). Requires v2.1.346 or later. |
| `claude_code_self_hosted_runner_last_poll_age_seconds` | Seconds since the last successful poll. Alert if over 60. |
| `claude_code_self_hosted_runner_poll_errors_total{error_kind}` | Cumulative PollWork failures by kind: `transport`, `timeout`, `5xx`, `429`, or `4xx`. All five series are present from process start; alert on `rate(...[5m]) > 0`. |
| `claude_code_self_hosted_runner_turn_api_errors_total{error_kind}` | Turns that ended on an API error, by kind, such as `claude_code_version_too_old`, `tls_untrusted_ca`, `429`, or `5xx`. Requires Claude Code v2.1.341 or later. |
| `claude_code_self_hosted_runner_sessions_started_total{client_platform}` | Session child processes spawned over the runner's lifetime, one series per session origin such as `web_claude_ai`, `ios`, `android`, `desktop_app`, or `claude_code_cli`, or `unknown` when the server didn't send one. Slack sessions carry either `claude_in_slack` or `claude-in-slack` depending on which Slack integration created them, so match both with a regex selector such as `{client_platform=~"claude[-_]in[-_]slack"}`. Use `sum()` for the fleet total. |
| `claude_code_self_hosted_runner_sessions_completed_total{client_platform}` | Sessions that ended cleanly, labeled the same way. Broader than a plain clean exit: see [session lifecycle counter semantics](#session-lifecycle-counter-semantics) for what counts. |
| `claude_code_self_hosted_runner_sessions_failed_total{client_platform}` | Sessions that ended in failure, labeled the same way. Same caveat: see [session lifecycle counter semantics](#session-lifecycle-counter-semantics). |
| `claude_code_self_hosted_runner_sessions_interrupted_total{client_platform}` | Sessions the runner terminated for an operational reason rather than a session outcome, labeled the same way. See [session lifecycle counter semantics](#session-lifecycle-counter-semantics). |
| `claude_code_self_hosted_runner_order_to_registered_seconds` | On an [on-demand runner](/docs/en/self-hosted-environments-configuration#on-demand-runners), seconds from Anthropic issuing the work order to accepting the runner's registration. Requires Claude Code v2.1.330 or later. |
| `claude_code_self_hosted_runner_order_to_first_session_seconds` | On an on-demand runner, seconds from Anthropic issuing the work order to assigning the runner its first session. Absent on a standby runner that `--min-idle` starts. Requires Claude Code v2.1.330 or later. |
| `claude_code_self_hosted_runner_initializing_sessions` | Sessions currently in the init phase, from assignment until the child's init event |
| `claude_code_self_hosted_runner_ready_idle_sessions` | Sessions in the `initializing_sessions` count that have loaded with nothing to run, such as a paused session a user opens without sending a message. Requires v2.1.337 or later on the runner and child. |
| `claude_code_self_hosted_runner_session_queue_wait_seconds` | Histogram of seconds each session waited in the environment's queue before a poll assigned it to the runner. Use for queue-time alerting without an [orchestrator](/docs/en/self-hosted-environments-configuration#on-demand-runners). Sessions still waiting aren't sampled. Requires v2.1.346 or later. |
| `claude_code_self_hosted_runner_session_init_duration_seconds` | Histogram of session init durations |
| `claude_code_self_hosted_runner_session_init_step_duration_seconds{step}` | Histogram of session init durations by step: `connect`, `prepare`, `sources`, `branches`, or `launch`. Requires Claude Code v2.1.345 or later. |
| `claude_code_self_hosted_runner_checkout_hook_duration_seconds{result}` | Histogram of [`checkout` hook](/docs/en/self-hosted-environments-configuration#checkout) durations by result: `ok`, `failed`, or `timeout`. Requires Claude Code v2.1.345 or later. |
| `claude_code_self_hosted_runner_session_init_errors_total` | Sessions that failed before reaching init: a checkout hook failure, a git prep failure, a token issue, or a pre-init child crash |
| `claude_code_self_hosted_runner_session_start_hook_errors_total` | `SessionStart` hooks that reported an error outcome, one per failing hook execution |
| `claude_code_self_hosted_runner_hook_no_verdict_total{tier,reason,call_refused}` | `PreToolUse` hook runs that failed without deciding a tool call, by a `reason` label such as `timed_out`. The `tier` label is `managed` for hooks from [managed settings](/docs/en/managed-settings), and the `call_refused` label is `true` when the failure blocked the call. Requires v2.1.345 or later on the runner and child. |
| `claude_code_self_hosted_runner_session_idle_seconds{session_id,client_platform}` | Per-session gauge of seconds since the session went idle. Useful for terminating sessions stuck on an unanswered permission prompt. |
| `claude_code_self_hosted_runner_release_calls_total{outcome}` | The runner's calls to [release a session](#runner-cli-flags), by outcome: `released`, `declined`, or `failed`. Requires Claude Code v2.1.341 or later. |
| `claude_code_self_hosted_runner_session_release_refused_seconds{session_id,client_platform}` | For a session waiting at a permission prompt, seconds since the runner's first declined or failed call to release the session. Requires Claude Code v2.1.341 or later. |
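
To keep account emails out of a broadly readable metrics store, you can drop the `email` label from `locked_account` at scrape time. This is a minimal sketch for a plain Prometheus scrape config; the job name and target host are hypothetical:

```yaml theme={null}
scrape_configs:
  - job_name: claude-runners  # hypothetical job name
    static_configs:
      # Hypothetical host, on the default health port.
      - targets: ["runner-1.example.com:8080"]
    metric_relabel_configs:
      # Remove the label named "email" from every series in this job
      # before the samples are stored.
      - action: labeldrop
        regex: email
```

The series itself survives, so you can still see which runners are locked. In a Prometheus Operator `PodMonitor`, the equivalent field is `metricRelabelings` on the endpoint.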

The orchestrator serves its own series at `GET /metrics` on the same port as its `/healthz`:

| Series | Notes |
| :- | :- |
| `claude_code_self_hosted_orchestrator_info{version,pool_id,orchestrator_uuid,hostname}` | Always `1` |
| `claude_code_self_hosted_orchestrator_environment_secret_expiration_timestamp_seconds` | Unix time when the orchestrator's environment secret expires. Before then, put a new secret in its [`--environment-secret-file`](#runner-cli-flags), or Anthropic refuses its polls and it exits. Requires v2.1.346 or later. On v2.1.347 or later, it picks up the new secret without a restart and logs `holds a new environment secret`. Restart the orchestrator if it runs an earlier version, or if it reads the secret from a variable or a Kubernetes `subPath` mount. |
| `claude_code_self_hosted_orchestrator_connected` | `1` when the most recent poll succeeded; drops to `0` after any failed poll, whatever the failure kind |
| `claude_code_self_hosted_orchestrator_last_poll_age_seconds` | Seconds since the last poll attempt, whether it succeeded or failed. The runner's `last_poll_age_seconds` metric differs: it measures time since the last success. Pair with `connected` to catch failing polls. The orchestrator's poll loop waits on hook execution, so alert above `--hook-timeout` plus a margin, around 90 seconds at defaults, rather than a flat 60. |
| `claude_code_self_hosted_orchestrator_poll_errors_total{error_kind}` | Cumulative PollSpawnHints failures by kind: `transport`, `timeout`, `5xx`, `429`, or `4xx`. All five series are present from process start; alert on `rate(...[5m]) > 0`. |
| `claude_code_self_hosted_orchestrator_queue_pending_sessions` | Spawn requests claimable right now |
| `claude_code_self_hosted_orchestrator_queue_backing_off_sessions` | Spawn requests in retry backoff after a retryable hook failure |
| `claude_code_self_hosted_orchestrator_queue_circuit_broken_sessions` | Sessions blocked from spawning. Each stays blocked until a user sends it a new message or an Owner retries it from the environment's **Activity** tab. The count can stay above zero after you fix the cause. Alert if above zero. |
| `claude_code_self_hosted_orchestrator_sessions_given_up_total{cause}` | Times Anthropic gave up starting a runner for a session, by cause: `lease_expiry`, `retries_exhausted`, or `hook_declined`. Use `SUM` across instances. Requires Claude Code v2.1.328 or later. |
| `claude_code_self_hosted_orchestrator_pool_pending_sessions` | Total sessions waiting on a runner for this environment. Environment-wide aggregate, identical on every orchestrator instance: use `MAX` rather than `SUM` across instances. |
| `claude_code_self_hosted_orchestrator_pool_active_sessions` | Sessions currently assigned to a live runner in this environment. Environment-wide aggregate, identical on every orchestrator instance: use `MAX` rather than `SUM` across instances. |
| `claude_code_self_hosted_orchestrator_spawn_hooks_total{result}` | Cumulative `spawn-runner` hook outcomes: `ok`, `retryable`, `non_retryable`. Counts orchestrator hook invocations, not session children the runners spawn. Not comparable to `sessions_started_total`: capacity above one, warm pools, and runners spawned again for the same session all make the two counts diverge. |
| `claude_code_self_hosted_orchestrator_spawn_hook_failures_total{cause}` | `spawn-runner` hook failures by cause: `exit_code`, `timeout`, `signal`, `exec_error`, `session_refused`, or `setup_error`. Requires Claude Code v2.1.341 or later. |
| `claude_code_self_hosted_orchestrator_spawn_hook_duration_seconds` | Histogram of hook durations |
| `claude_code_self_hosted_orchestrator_spawn_hook_slots`, `claude_code_self_hosted_orchestrator_spawn_hook_slots_busy` | Total and busy `spawn-runner` hook slots. The `--hook-concurrency` flag sets the total. When every slot is busy, the orchestrator waits for a free slot before it polls for sessions. Requires Claude Code v2.1.348 or later. |
| `claude_code_self_hosted_orchestrator_nack_errors_total{error_kind}` | Spawn failures the orchestrator couldn't report to Anthropic, by why the report failed: `transport`, `timeout`, `5xx`, `429`, or `4xx`. Requires Claude Code v2.1.348 or later. |
| `claude_code_self_hosted_orchestrator_warm_hints_dispatched_total` | Standby spawn requests dispatched since process start |
| `claude_code_self_hosted_orchestrator_session_queue_wait_seconds` | Histogram of seconds each session waited in the queue before the orchestrator claimed it for spawn, recorded from the queue-wait timestamp the control plane sends with each session's spawn request. Use for p50/p99 queue-time alerting. Pre-warming spawns aren't sampled. |
| `claude_code_self_hosted_orchestrator_session_queue_wait_by_reason_seconds{reason}` | Histogram of queue waits by [spawn reason](/docs/en/self-hosted-environments-configuration#find-out-why-a-spawn-request-was-sent), such as `resumed`. Requires Claude Code v2.1.328 or later. |
| `claude_code_self_hosted_orchestrator_clock_skew_seconds` | Local-minus-server clock skew; diagnostic, present once measured |
| `claude_code_self_hosted_orchestrator_scm_connector_connected` | `1` when the [SCM connector](#scm-connector-flags)'s WebSocket is open; `0` while dialing or backing off. Absent when `--scm-connector-host` isn't set. |
| `claude_code_self_hosted_orchestrator_scm_connector_requests_forwarded_total` | Cumulative HTTP requests proxied to the configured SCM host since process start. Absent when `--scm-connector-host` isn't set. |
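
The following rules sketch the two aggregation styles and a secret-expiry warning. They assume one environment per `namespace`; the rule names, the one-hour window, and the seven-day threshold are hypothetical choices:

```yaml theme={null}
groups:
  # Group, record, and alert names are hypothetical.
  - name: claude-code-self-hosted-orchestrator-aggregates
    rules:
      # Environment-wide gauge: every instance reports the same value,
      # so summing would multiply it by the number of instances.
      - record: namespace:claude_code_pool_active_sessions:max
        expr: max by (namespace) (claude_code_self_hosted_orchestrator_pool_active_sessions)
      # Counter that adds up across instances.
      - record: namespace_cause:claude_code_sessions_given_up:increase1h
        expr: sum by (namespace, cause) (increase(claude_code_self_hosted_orchestrator_sessions_given_up_total[1h]))
      # Seconds until expiry, compared with an assumed seven-day lead time.
      - alert: ClaudeOrchestratorSecretExpiring
        expr: claude_code_self_hosted_orchestrator_environment_secret_expiration_timestamp_seconds - time() < 7 * 24 * 3600
        for: 1h
        labels: {severity: warning}
        annotations:
          summary: "Orchestrator {{ $labels.pod }}: environment secret expires within 7 days"
```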

For autoscaling, pick the series that matches your scaling style and gate it before it feeds the scaler:

* **Queue-depth scaling**: feed `claude_code_self_hosted_orchestrator_pool_pending_sessions` into your HPA or KEDA scaler, not `queue_pending_sessions`.
* **Capacity scaling**: scale on the ratio of the runner's `active_sessions` to `capacity`.
* **Gate on `connected`**: filter the query with `claude_code_self_hosted_orchestrator_connected == 1` per instance, so a disconnected replica's stale value doesn't feed the scaler.

During a full poll outage, when every replica is disconnected, the gated query returns no data. HPA holds the current replica count on a missing metric, but KEDA's Prometheus scaler at its default `ignoreNullValues: "true"` reads the empty result as zero and scales in. To prevent that, set `ignoreNullValues: "false"` on the ScaledObject, optionally with a `fallback` replica floor.
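
A minimal sketch of queue-depth scaling with KEDA, assuming a single environment per Prometheus server. The Deployment name, Prometheus address, replica counts, and thresholds are hypothetical:

```yaml theme={null}
apiVersion: keda.sh/v1alpha1
kind: ScaledObject
metadata:
  name: claude-runner  # hypothetical
  namespace: claude-runners
spec:
  scaleTargetRef:
    name: claude-runner  # hypothetical runner Deployment name
  minReplicaCount: 2
  maxReplicaCount: 20
  # After three consecutive failed metric reads, run three replicas.
  fallback:
    failureThreshold: 3
    replicas: 3
  advanced:
    horizontalPodAutoscalerConfig:
      behavior:
        scaleDown:
          # Delay scale-in after the queue empties.
          stabilizationWindowSeconds: 900
  triggers:
    - type: prometheus
      metricType: AverageValue
      metadata:
        serverAddress: http://prometheus.monitoring.svc:9090  # hypothetical
        # Keep connected instances only, then take MAX across them.
        query: |
          max(
            claude_code_self_hosted_orchestrator_pool_pending_sessions
            and on (instance)
            claude_code_self_hosted_orchestrator_connected == 1
          )
        # Target of four pending sessions per replica.
        threshold: "4"
        # Treat an empty result as an error instead of zero.
        ignoreNullValues: "false"
```

Pending sessions drop to zero once runners pick them up, so this trigger alone scales toward `minReplicaCount` while sessions may still be running; the stabilization window only delays that. For capacity scaling, the fleet-wide ratio can be written as `sum(claude_code_self_hosted_runner_active_sessions) / sum(claude_code_self_hosted_runner_capacity)`.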

The following Prometheus Operator `PodMonitor` covers both processes. It selects pods by the `app.kubernetes.io/part-of: claude-code-self-hosted-runner` label and the named `health` port that the [Kubernetes recipe](/docs/en/self-hosted-environments-deploy#kubernetes) sets; adjust the namespaces to match your deployment:

```yaml theme={null}
# Example Prometheus Operator PodMonitor for the Claude Code self-hosted
# runner + orchestrator. Adjust the namespace and label selectors to match
# your deployment. Both the runner and the orchestrator serve /metrics on
# their --health-port (default 8080).
apiVersion: monitoring.coreos.com/v1
kind: PodMonitor
metadata:
  name: claude-code-self-hosted-runner
  namespace: monitoring
spec:
  namespaceSelector:
    matchNames:
      - claude-runners
  selector:
    matchExpressions:
      # Matches the runner Deployment from the Kubernetes recipe, plus any
      # on-demand runner Jobs and orchestrator pods you label the same way
      # and give a named 'health' containerPort.
      - key: app.kubernetes.io/part-of
        operator: In
        values: [claude-code-self-hosted-runner]
  podMetricsEndpoints:
    - port: health
      path: /metrics
      interval: 30s
```

### Sample alert rules

These sample alert rules are a starting point; tune the thresholds for your fleet size:

```yaml theme={null}
# Example Prometheus alert rules for the Claude Code self-hosted runner
# + orchestrator. Tune thresholds for your fleet size and SLOs.
groups:
  - name: claude-code-self-hosted-runner
    rules:
      - alert: ClaudeRunnerPollStale
        expr: claude_code_self_hosted_runner_last_poll_age_seconds > 60
        for: 2m
        labels: {severity: warning}
        annotations:
          summary: "Runner {{ $labels.pod }} has not polled in >60s"
      - alert: ClaudeRunnerVersionDrift
        expr: count(count by (version) (claude_code_self_hosted_runner_info)) > 1
        for: 30m
        labels: {severity: info}
        annotations:
          summary: "Runners are running mixed versions"
      - alert: ClaudeRunnerInitErrorsHigh
        expr: sum by (namespace) (increase(claude_code_self_hosted_runner_session_init_errors_total[10m])) > 3
        for: 5m
        labels: {severity: warning}
        annotations:
          summary: "Sessions are failing before init (checkout hook / git / token / pre-init crash)"
      - alert: ClaudeRunnerPollErrors
        expr: sum by (pod) (rate(claude_code_self_hosted_runner_poll_errors_total[5m])) > 0
        for: 2m
        labels: {severity: warning}
        annotations:
          summary: "Runner {{ $labels.pod }}: PollWork failing ({{ $value | humanize }}/s over 5m)"
      - alert: ClaudeRunnerSessionStartHookErrors
        expr: sum by (namespace) (increase(claude_code_self_hosted_runner_session_start_hook_errors_total[10m])) > 3
        for: 5m
        labels: {severity: warning}
        annotations:
          summary: "SessionStart hooks are failing"

  - name: claude-code-self-hosted-orchestrator
    rules:
      - alert: ClaudeOrchestratorDisconnected
        expr: claude_code_self_hosted_orchestrator_connected == 0
        for: 2m
        labels: {severity: critical}
        annotations:
          summary: "Orchestrator {{ $labels.pod }} cannot reach the Anthropic control plane"
      - alert: ClaudeOrchestratorPollStale
        expr: claude_code_self_hosted_orchestrator_last_poll_age_seconds > 90
        for: 2m
        labels: {severity: warning}
        annotations:
          summary: "Orchestrator {{ $labels.pod }} has not polled in >90s (poll loop waits on hook execution)"
      - alert: ClaudeOrchestratorCircuitBroken
        expr: max by (namespace) (claude_code_self_hosted_orchestrator_queue_circuit_broken_sessions and on (instance) max_over_time(claude_code_self_hosted_orchestrator_connected[2m]) == 1) > 0
        for: 1m
        labels: {severity: critical}
        annotations:
          summary: "Sessions blocked from spawning: {{ $value }}. Read each one's error in the Activity tab, fix the cause, then select Retry"
      - alert: ClaudeOrchestratorPollErrors
        expr: sum by (pod) (rate(claude_code_self_hosted_orchestrator_poll_errors_total[5m])) > 0
        for: 2m
        labels: {severity: warning}
        annotations:
          summary: "Orchestrator {{ $labels.pod }}: PollSpawnHints failing ({{ $value | humanize }}/s over 5m)"
      - alert: ClaudeOrchestratorSpawnHookFailing
        expr: sum by (pod) (increase(claude_code_self_hosted_orchestrator_spawn_hooks_total{result!="ok"}[5m])) > 3
        for: 5m
        labels: {severity: warning}
        annotations:
          summary: "Orchestrator {{ $labels.pod }}: >3 spawn-runner hook failures in 5m"
```

### Alert on lost runners and waiting sessions

To be alerted when runners are lost, sessions wait, or the orchestrator is down, load these Prometheus alert rules beside the [sample alert rules](#sample-alert-rules):

* **[Fixed fleet](/docs/en/self-hosted-environments-deploy#scale-the-fleet)**: `ClaudeRunnersBelowFloor`
* **[On-demand runners](/docs/en/self-hosted-environments-configuration#on-demand-runners)**: `ClaudeOrchestratorSessionsWaiting`, `ClaudeOrchestratorQueueWaitHigh`, and `ClaudeOrchestratorAbsent`

#### Alert when a fixed fleet loses runners

`ClaudeRunnersBelowFloor` fires when the number of registered, scraped runners stays below the floor for 10 minutes:

```yaml theme={null}
groups:
  # Fixed fleets only. With on-demand runners the count follows demand,
  # so ClaudeRunnersBelowFloor would fire whenever demand is low.
  - name: claude-code-self-hosted-fixed-fleet-capacity
    rules:
      - alert: ClaudeRunnersBelowFloor
        expr: (count(claude_code_self_hosted_runner_info{namespace="claude-runners"}) or vector(0)) < 2
        for: 10m
        labels: {severity: critical, namespace: claude-runners}
        annotations:
          summary: "Runners registered and scraped: {{ $value }}, below the floor. Check the runner workloads first, then the scrape targets if all are running."
```

* **Floor**: set the `2` in `expr` to about half your replica count, rounded up. With three replicas keep `2`, and the alert fires when one runner or none is left.
* **Namespace**: replace `claude-runners` in the matcher and in `labels`, and copy the alert for each further namespace. If your targets have no `namespace` label, remove the matcher and the label, or the alert reads 0 and fires.
* **`ClaudeRunnerPollStale` and `ClaudeRunnerPollErrors`**: keep them loaded from the [sample alert rules](#sample-alert-rules), because `ClaudeRunnersBelowFloor` still counts a runner that can't poll
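
To check the floor before you deploy it, you can run a Prometheus rule unit test. This sketch assumes the rule above is saved unchanged as `fixed-fleet.yml`; the file name and runner IDs are hypothetical:

```yaml theme={null}
# Run with: promtool test rules <this file>
rule_files:
  - fixed-fleet.yml  # hypothetical file holding ClaudeRunnersBelowFloor
evaluation_interval: 1m
tests:
  - interval: 1m
    input_series:
      # Runner a stays up; runners b and c disappear at minute 5.
      - series: 'claude_code_self_hosted_runner_info{namespace="claude-runners",runner_id="a"}'
        values: '1+0x20'
      - series: 'claude_code_self_hosted_runner_info{namespace="claude-runners",runner_id="b"}'
        values: '1+0x4 stale'
      - series: 'claude_code_self_hosted_runner_info{namespace="claude-runners",runner_id="c"}'
        values: '1+0x4 stale'
    alert_rule_test:
      # Below the floor for only five minutes: still pending.
      - eval_time: 10m
        alertname: ClaudeRunnersBelowFloor
        exp_alerts: []
      # Below the floor for more than ten minutes: firing.
      - eval_time: 16m
        alertname: ClaudeRunnersBelowFloor
        exp_alerts:
          - exp_labels: {severity: critical, namespace: claude-runners}
            exp_annotations:
              summary: "Runners registered and scraped: 1, below the floor. Check the runner workloads first, then the scrape targets if all are running."
```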

#### Alert when sessions wait for on-demand runners

`ClaudeOrchestratorSessionsWaiting` fires when the number of sessions waiting for a runner stays above 0 for 10 minutes. `ClaudeOrchestratorQueueWaitHigh` fires when over 1% of queue waits in the last 10 minutes exceeded 160 seconds, and that holds for 5 minutes:

```yaml theme={null}
groups:
  # On-demand runners only. Needs no edit for the namespace.
  - name: claude-code-self-hosted-on-demand-capacity
    rules:
      - alert: ClaudeOrchestratorSessionsWaiting
        expr: |
          max by (namespace) (
            claude_code_self_hosted_orchestrator_pool_pending_sessions
            and on (instance)
            max_over_time(claude_code_self_hosted_orchestrator_connected[2m]) == 1
          ) > 0
        for: 10m
        labels: {severity: warning}
        annotations:
          summary: "Sessions waiting for a runner: {{ $value }}, above the threshold for 10 minutes. Check claude_code_self_hosted_orchestrator_spawn_hooks_total by result, then runner workloads that don't start."
      - alert: ClaudeOrchestratorQueueWaitHigh
        expr: |
          histogram_quantile(0.99, sum by (namespace, le) (
            rate(claude_code_self_hosted_orchestrator_session_queue_wait_seconds_bucket[10m])
          )) > 160
        for: 5m
        labels: {severity: warning}
        annotations:
          summary: "Over 1% of queue waits in the last 10 minutes exceeded 160 seconds. Check whether ClaudeOrchestratorDisconnected is firing, then claude_code_self_hosted_orchestrator_spawn_hooks_total by result and claude_code_self_hosted_orchestrator_spawn_hook_duration_seconds."
```

* **Threshold**: if some session is always waiting, raise the `> 0` in `ClaudeOrchestratorSessionsWaiting` above the number you usually see
* **`ClaudeOrchestratorDisconnected`**: keep it loaded from the [sample alert rules](#sample-alert-rules), because `ClaudeOrchestratorSessionsWaiting` stops firing about 2 minutes after the last orchestrator in the namespace disconnects

#### Alert when the orchestrator is down

To learn that the [orchestrator](/docs/en/self-hosted-environments-configuration#on-demand-runners) itself is down, load `ClaudeOrchestratorAbsent`. It fires when no orchestrator in the namespace has been scraped for 5 minutes:

```yaml theme={null}
groups:
  # On-demand runners only. Replace claude-runners with the orchestrator's namespace.
  - name: claude-code-self-hosted-on-demand-orchestrator
    rules:
      - alert: ClaudeOrchestratorAbsent
        expr: absent(claude_code_self_hosted_orchestrator_connected{namespace="claude-runners"})
        for: 5m
        labels: {severity: critical}
        annotations:
          summary: "No orchestrator has been scraped for 5 minutes. If it's down, no on-demand runner starts, and sessions wait. Check the orchestrator workload first, then its scrape target if it's running."
```

* **Namespace**: replace `claude-runners` with the orchestrator's namespace, and copy the alert for each further namespace that runs an orchestrator. If your targets have no `namespace` label, remove the matcher, or the alert fires after 5 minutes and stays on.
* **Prometheus servers that don't scrape the orchestrator**: leave the alert out of their rule files, because on such a server it fires after 5 minutes and stays on
* **Don't rely on the orchestrator's other alerts**: they read metrics that the orchestrator itself serves. `ClaudeOrchestratorSessionsWaiting`, `ClaudeOrchestratorQueueWaitHigh`, and the orchestrator's [sample alert rules](#sample-alert-rules) all stop firing within about 10 minutes of the orchestrator going down.

### Pass through session-child metrics

Each session runs in its own child process with its own OpenTelemetry metrics. At `--capacity` above one, the runner rewrites how those child metrics are exposed. To re-expose each child's counter and gauge instruments on the runner's own `/metrics` endpoint, alongside the runner's series, set `OTEL_METRICS_EXPORTER=prometheus` on the runner host and `CLAUDE_CODE_ENABLE_TELEMETRY=1` in the session's environment. You can set the latter from your [wrapper script](/docs/en/self-hosted-environments-configuration#wrapper-scripts) or in the runner's own environment, which sessions inherit.

The runner rewrites the child's exporter to push over OTLP to a loopback-only receiver on the health port, tags each series with `session_id` and `client_platform` labels, and evicts a session's series when that session ends. Histograms don't pass through, and a child metric whose name would collide with the runner's own prefix is dropped.

At the default `--capacity 1`, the rewrite doesn't apply: the session's child binds its own Prometheus endpoint on port 9464 as usual.
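
A minimal sketch of the pass-through setup, assuming a Kubernetes container whose entrypoint is `claude self-hosted-runner`. The capacity of four is an arbitrary example, and your other flags are left out:

```yaml theme={null}
# Fragment of a runner container spec. Assumes the image's entrypoint is
# `claude self-hosted-runner`; other flags are omitted.
args: ["--capacity", "4"]  # any value above one triggers the rewrite
env:
  # Set on the runner host.
  - name: OTEL_METRICS_EXPORTER
    value: "prometheus"
  # Sessions inherit this from the runner's environment.
  - name: CLAUDE_CODE_ENABLE_TELEMETRY
    value: "1"
```

With this setup, a scrape of the health port collects the child counters and gauges too. At `--capacity 1`, scrape port 9464 as a second target instead.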

#### Join a session's metrics to the runner's

To see what idle sessions have cost, join the runner's `claude_code_self_hosted_runner_session_idle_seconds` to Claude Code's cost metric on `ccr_session_id`. The runner's metric doesn't carry that label, so give it one with `label_replace`, as in this query:

```text theme={null}
sum by (ccr_session_id) (claude_code_cost_usage_total)
and on (ccr_session_id)
label_replace(
  claude_code_self_hosted_runner_session_idle_seconds > 600,
  "ccr_session_id", "cse_$1", "session_id", "session_(.*)"
)
```

The query returns one result per session idle for over ten minutes: the cost in US dollars its Claude Code process has counted so far. To join another Claude Code metric, replace `claude_code_cost_usage_total` in the query. The query works at any `--capacity`.

* **`session_id`**: on port 9464, that label on Claude Code metrics holds Claude Code's own [`session.id`](/docs/en/monitoring-usage#standard-attributes), which matches no runner series. A join on it returns nothing, so join on `ccr_session_id`.
* **Claude Code metrics have no `ccr_session_id`**: check that [`OTEL_METRICS_INCLUDE_SESSION_ID`](/docs/en/monitoring-usage#metrics-cardinality-control) isn't set to `false`
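
To see how the join behaves, you can run the query against synthetic series in a Prometheus unit test. The session IDs, `model` label values, and numbers in this sketch are made up for illustration:

```yaml theme={null}
# Run with: promtool test rules <this file>. All sample data is hypothetical.
rule_files: []
evaluation_interval: 1m
tests:
  - interval: 1m
    input_series:
      # session_abc is idle for over 600 seconds; session_def isn't.
      - series: 'claude_code_self_hosted_runner_session_idle_seconds{session_id="session_abc"}'
        values: '900 960'
      - series: 'claude_code_self_hosted_runner_session_idle_seconds{session_id="session_def"}'
        values: '60 120'
      - series: 'claude_code_cost_usage_total{ccr_session_id="cse_abc",model="model-a"}'
        values: '1 1'
      - series: 'claude_code_cost_usage_total{ccr_session_id="cse_abc",model="model-b"}'
        values: '0.5 0.5'
      - series: 'claude_code_cost_usage_total{ccr_session_id="cse_def",model="model-a"}'
        values: '2 2'
    promql_expr_test:
      - expr: |
          sum by (ccr_session_id) (claude_code_cost_usage_total)
          and on (ccr_session_id)
          label_replace(
            claude_code_self_hosted_runner_session_idle_seconds > 600,
            "ccr_session_id", "cse_$1", "session_id", "session_(.*)"
          )
        eval_time: 1m
        # label_replace derives cse_abc from session_abc, and its two cost
        # series sum to 1.5. cse_def has no idle match and is dropped.
        exp_samples:
          - labels: '{ccr_session_id="cse_abc"}'
            value: 1.5
```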

### Session lifecycle counter semantics

The `sessions_started_total`, `sessions_completed_total`, `sessions_failed_total`, and `sessions_interrupted_total` counters classify each session by how it ended. Every spawned session child increments `sessions_started_total` at spawn time, and exactly one of the other three increments at exit, so `sessions_started_total` minus the sum of the other three equals the number of session children currently running.

* `completed`: the session ended cleanly. This covers the child exiting on its own with code `0`, the session being archived or deleted while the child was still connected, and the runner handing the slot back cleanly. A clean handback is a release at the idle timeout, the retire time, or the `--kill-session-after-min` limit; a startup timeout; or a server-side deassign that the poll loop noticed before the child exited. Increments `sessions_completed_total`.
* `failed`: the child exited on its own with a non-zero code, either a crash or a setup failure after spawn. Increments `sessions_failed_total`.
* `interrupted`: the runner terminated the child for an operational reason that's neither a session success nor a runner fault. One case is a drain, such as a Kubernetes rolling restart sending `SIGTERM`. Another is a session still on the runner when the [`SELF_HOSTED_RUNNER_MAX_LIFETIME_GRACE_MS`](#environment-variable-only-settings) grace window that follows its `--kill-session-after-min` limit ends. Increments `sessions_interrupted_total`.

Before v2.1.260, the runner terminated every session that reached its `--kill-session-after-min` limit and counted it in `sessions_interrupted_total`.
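
The started-minus-ended relationship can be written as a single query. `sessions_completed_total` and `sessions_interrupted_total` carry the same `claude_code_self_hosted_runner_` prefix as the started and failed counters.

```text theme={null}
# All four counters share the claude_code_self_hosted_runner_ prefix.
# Session children currently running = started - (completed + failed + interrupted)
sum(claude_code_self_hosted_runner_sessions_started_total)
-
(
  sum({__name__=~"claude_code_self_hosted_runner_sessions_(completed|failed|interrupted)_total"})
  # Treat the ended total as zero if none of the three series exists yet
  or vector(0)
)
```

The `or vector(0)` fallback keeps the subtraction from returning an empty result when no end-of-session series has been scraped.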

The [`post-session` hook](/docs/en/self-hosted-environments-configuration#post-session)'s `CLAUDE_RUNNER_EXIT_REASON` variable classifies clean handoffs differently from these counters. The hook reports a release, a startup timeout, a server deassign, and an archive or delete that the poll noticed first as `interrupted`. The counters record the same events as `completed`, because the slot was handed back cleanly. If you reconcile hook receipts directly against `sessions_completed_total`, the hook receipts undercount completions.

On a one-shot environment, meaning `--capacity 1` with the default `--drain-grace-sec 0`, each runner process exits moments after its one session ends. The three terminal counters, `sessions_completed_total`, `sessions_failed_total`, and `sessions_interrupted_total`, increment only at session end, right before that exit, so a Prometheus scrape every 15 to 60 seconds rarely catches the increment before the runner's series disappears. `sessions_started_total` increments at spawn and stays visible for the life of the session, so it reliably shows up, but on a one-shot environment it reads closer to "sessions currently running" than to a cumulative count.
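
To see that behavior on your own fleet, you can compare the started counter with the active-sessions gauge. This sketch assumes every scraped runner is one-shot.

```text theme={null}
# Assumption: all scraped runners use --capacity 1 and --drain-grace-sec 0.
# Sessions started by currently scraped runners, minus sessions active right now.
sum(claude_code_self_hosted_runner_sessions_started_total)
-
sum(claude_code_self_hosted_runner_active_sessions)
```

On a one-shot fleet the difference should stay near zero, because each runner's counter disappears with the runner. On runners that outlive their sessions, it grows as sessions end.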

Use the series in this table for the corresponding goal instead of the terminal counters:

| Goal | Use |
| :- | :- |
| Throughput | `claude_code_self_hosted_orchestrator_spawn_hooks_total{result="ok"}`, a counter on the long-lived orchestrator that increments once per successful `spawn-runner` hook and stays meaningful under `rate()`. It counts hook invocations rather than sessions, so pre-warming and repeated spawns for the same session make it diverge from session counts. |
| Utilization | `sum(claude_code_self_hosted_runner_active_sessions)` against `sum(claude_code_self_hosted_runner_capacity)`, both gauges valid at every scrape regardless of runner lifetime |
| Backlog | `claude_code_self_hosted_orchestrator_pool_pending_sessions` for queue depth, and `claude_code_self_hosted_orchestrator_queue_circuit_broken_sessions`, alerting if above zero |
| Failures | `claude_code_self_hosted_runner_sessions_failed_total`, best effort: real crashes after spawn do increment it, and `rate()` is meaningful on runners that outlive their sessions, with `--drain-grace-sec` above `0`. On a one-shot environment it has the same scrape-window problem as the other terminal counters, so treat any non-zero value you do see as worth investigating. Failures before spawn, such as a failed checkout hook, a git preparation error, or a token issue, appear only in `session_init_errors_total`. |
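
The throughput, utilization, and backlog rows can be sketched as the three separate queries below; run each one on its own. The five-minute window is an assumed value, so adjust it to your scrape interval.

```text theme={null}
# Throughput: successful spawn-runner hooks per minute (the 5m window is an assumption)
60 * sum(rate(claude_code_self_hosted_orchestrator_spawn_hooks_total{result="ok"}[5m]))

# Utilization: fraction of total capacity in use across the fleet
sum(claude_code_self_hosted_runner_active_sessions)
/
sum(claude_code_self_hosted_runner_capacity)

# Backlog alert condition: returns a result only when the value is above zero
max by (namespace) (claude_code_self_hosted_orchestrator_queue_circuit_broken_sessions and on (instance) max_over_time(claude_code_self_hosted_orchestrator_connected[2m]) == 1) > 0
```

The utilization ratio returns no result while no runners are being scraped, which can be normal on an on-demand fleet that has scaled to zero.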

The `orchestrator_*` rows exist only on environments running the [on-demand orchestrator](/docs/en/self-hosted-environments-configuration#on-demand-runners). On a fixed fleet whose runners outlive their sessions, with `--drain-grace-sec` above `0`, use `sum(rate(claude_code_self_hosted_runner_sessions_started_total[5m]))` for throughput; on a one-shot fleet that series has the same scrape-window problem as the terminal counters, so rely on the queued-sessions count instead. Check backlog on the environment's **Activity** tab, on the [**Cloud environments** admin page](https://claude.ai/admin-settings/cloud-environments): the runners don't export a queue-depth series.
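
On such a fixed fleet, the failure counters can be tracked with two separate queries, sketched here. The one-hour window is an assumed value, and the full name of `session_init_errors_total` carries the same `claude_code_self_hosted_runner_` prefix as the other runner series.

```text theme={null}
# Post-spawn failures per started session (the 1h window is an assumption)
sum(increase(claude_code_self_hosted_runner_sessions_failed_total[1h]))
/
sum(increase(claude_code_self_hosted_runner_sessions_started_total[1h]))

# Sessions that failed before reaching init over the same window
sum(increase(claude_code_self_hosted_runner_session_init_errors_total[1h]))
```

The ratio is approximate, since a session can start in one window and fail in the next, and it isn't meaningful when no sessions started in the window. The second query stays separate because failures before spawn never reach `sessions_failed_total`.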

To report a session's outcome, use the [`post-session` hook](/docs/en/self-hosted-environments-configuration#post-session) instead of the session lifecycle counters.

## What's next

* [Self-hosted environments](/docs/en/self-hosted-environments): the environment, runner, and session model; the [quickstart](/docs/en/self-hosted-environments-quickstart) and [Deploy to production](/docs/en/self-hosted-environments-deploy) hold setup and operations
* [Customize sessions](/docs/en/self-hosted-environments-configuration): wrapper scripts, lifecycle hooks, and on-demand runners
* [Verify session identity](/docs/en/self-hosted-environments-identity): the session token, its claims, and how to verify it