# Test self-hosted environments end to end
Source: https://code.claude.com/docs/en/self-hosted-environments-testing

Verify a self-hosted runner image from CI: dispatch a session with the CLI, read Claude's replies through a Stop hook, and script the full loop.

> [!NOTE]
>
> Self-hosted environments are in public beta on Team and Enterprise plans; [Availability and limitations](/docs/en/self-hosted-environments#availability-and-limitations) covers the enablement path. This page is the CI test recipe; see the [quickstart](/docs/en/self-hosted-environments-quickstart) for setup and [Deploy to production](/docs/en/self-hosted-environments-deploy) for the fleet recipes.

In a [self-hosted environment](/docs/en/self-hosted-environments), Claude Code [cloud sessions](/docs/en/claude-code-on-the-web) run on a runner image you build and maintain. Before rolling a new image out to your production environment, drive a full session against a test environment from a script: create a session, read Claude's reply, send a follow-up, and read that reply too. Run from CI, this loop is a smoke test that verifies your runner image, git access, and any custom tools before you promote a change.

This recipe assumes you've already [set up an environment and a runner](/docs/en/self-hosted-environments-quickstart#set-up-an-environment-and-runner), and that your CI job starts the runner process on the same host as the test script. A Stop hook you install on the runner writes each turn's final reply to a local file, and the script reads it from there. If your test runners are on separate infrastructure, see [Remote test runners](#remote-test-runners).

## Install the capture hook on your test runner

The read-back works through a Claude Code [Stop hook](/docs/en/hooks#stop): when Claude finishes a turn, the hook receives the final assistant message as `last_assistant_message` in its stdin JSON and appends it to `$E2E_REPLY_DIR/<session_id>.txt`. Install it the same way as the [commit-nudge Stop hook](/docs/en/self-hosted-environments-configuration#prompt-sessions-to-push-their-work): put it in the runner host's `~/.claude/` directory, which the runner seeds into every session.

### Save the hook files

Add the settings block and the script below to the runner host:

* The settings block: merge it into `~/.claude/settings.json`
* The script: save it as `~/.claude/hooks/e2e-stop-hook-capture.sh` and make it executable

```json theme={null}
{
  "hooks": {
    "Stop": [
      {
        "hooks": [
          {
            "type": "command",
            "timeout": 10,
            "command": "\"$CLAUDE_CONFIG_DIR/hooks/e2e-stop-hook-capture.sh\""
          }
        ]
      }
    ]
  }
}
```

```sh theme={null}
#!/bin/sh
# Stop hook for testing a self-hosted environment end to end: writes each
# turn's final assistant reply to $E2E_REPLY_DIR/<session_id>.txt so a
# co-located test driver can read it without calling the Anthropic API.
# Install on the TEST runner only. Requires jq.

# No-op unless the driver is listening. Never fail the turn.
[ -n "${E2E_REPLY_DIR:-}" ] && [ -d "$E2E_REPLY_DIR" ] || exit 0

# CLAUDE_CODE_REMOTE_SESSION_ID is exported in cse_... form; the session
# id the dispatch CLI prints is in session_... form. Same id, different
# prefix.
sid=$(printf '%s' "${CLAUDE_CODE_REMOTE_SESSION_ID:-}" | sed 's/^cse_/session_/')
[ -n "$sid" ] || exit 0

# last_assistant_message is absent when the final assistant turn had no
# text, such as a tool-use-only turn. The `// empty` filter makes that a
# zero-byte write rather than the literal string "null".
jq -r '.last_assistant_message // empty' >> "$E2E_REPLY_DIR/$sid.txt" 2>/dev/null
exit 0
```
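
If the runner host already has Stop hooks, overwriting `settings.json` would drop them. The sketch below shows one way to merge the settings block with `jq` instead. The `merge_capture_hook` name is hypothetical, and the sketch assumes the existing file is valid JSON.

```sh theme={null}
#!/bin/sh
# Hypothetical helper: appends the capture hook to hooks.Stop in the settings
# file given as $1, leaving every other setting untouched. Requires jq.
merge_capture_hook() (
  settings=$1
  # Single quotes keep $CLAUDE_CONFIG_DIR literal, as in the settings block.
  cmd='"$CLAUDE_CONFIG_DIR/hooks/e2e-stop-hook-capture.sh"'

  mkdir -p "$(dirname "$settings")" || exit 1
  [ -s "$settings" ] || echo '{}' > "$settings"
  tmp=$(mktemp) || exit 1

  # Skip the append when the command is already registered, so reruns are safe.
  status=0
  jq --arg cmd "$cmd" '
    if any(.hooks.Stop[]?.hooks[]?; .command == $cmd) then .
    else .hooks.Stop += [{hooks: [{type: "command", timeout: 10, command: $cmd}]}]
    end' "$settings" > "$tmp" && cat "$tmp" > "$settings" || status=1
  rm -f "$tmp"
  exit "$status"
)
```

Call it as `merge_capture_hook ~/.claude/settings.json`. Writing to a temporary file first means a `jq` parse error leaves the original settings intact.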

### Before you start the runner

The hook has these requirements:

* Install it before you start the runner. The runner snapshots `~/.claude/` once at startup, so a hook added to a running runner takes effect only after a restart.
* Export `E2E_REPLY_DIR` to the runner process. The hook is a no-op when the variable is unset or the directory doesn't exist, so create the directory and set the variable wherever you start the runner, such as the systemd unit, pod spec, or CI step. The test script below requires it too.
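
For a runner started from a CI step, both requirements can be checked just before launch. This is a minimal sketch: `prepare_runner_env` is a hypothetical name, and falling back to a fresh temporary directory is an assumption you may want to replace with a fixed path.

```sh theme={null}
#!/bin/sh
# Hypothetical helper: run in the same shell that starts the runner.
# $1 is the directory the runner snapshots, normally ~/.claude.
prepare_runner_env() {
  [ -x "$1/hooks/e2e-stop-hook-capture.sh" ] || {
    echo "capture hook is missing or not executable under $1/hooks" >&2
    return 1
  }
  # Plain text match on the script name, not a full JSON validation.
  grep -qF e2e-stop-hook-capture.sh "$1/settings.json" 2>/dev/null || {
    echo "capture hook is not registered in $1/settings.json" >&2
    return 1
  }
  # Assumption: a temporary directory is acceptable when none is configured.
  E2E_REPLY_DIR=${E2E_REPLY_DIR:-$(mktemp -d)}
  mkdir -p "$E2E_REPLY_DIR" || return 1
  export E2E_REPLY_DIR
}
```

Run `prepare_runner_env ~/.claude` and start the runner from the same shell so the process inherits the variable.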

Install this hook only on runners serving your test environment. It writes the final reply of every turn to disk whenever `E2E_REPLY_DIR` points to an existing directory. That's harmless on a throwaway CI runner, but keep the hook out of production runner images, where the variable might be set by accident.
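
Because the hook swallows its own errors, a missing `jq` or a bad path would otherwise surface only as a timeout in the test loop. A local dry run with a fake payload can catch that without creating a session. In this sketch, `dry_run_hook`, the `cse_demo` ID, and the cut-down payloads are made up for illustration.

```sh theme={null}
#!/bin/sh
# Hypothetical helper: feeds fake Stop payloads to the hook at $1 and checks
# what it writes. Returns 0 when the hook behaves as expected.
dry_run_hook() (
  hook=$1
  dir=$(mktemp -d) || exit 1
  trap 'rm -rf "$dir"' EXIT
  # cse_demo is a placeholder ID; the hook should rename it to session_demo.
  export E2E_REPLY_DIR="$dir" CLAUDE_CODE_REMOTE_SESSION_ID=cse_demo

  # A turn with text is appended to the reply file.
  printf '%s' '{"last_assistant_message":"dry-run reply"}' | "$hook"
  # A turn without text adds nothing, so the file content stays the same.
  printf '%s' '{}' | "$hook"

  [ "$(cat "$dir/session_demo.txt" 2>/dev/null)" = "dry-run reply" ]
)
```

For example, `dry_run_hook ~/.claude/hooks/e2e-stop-hook-capture.sh || echo "hook is broken"` fits as an early CI step.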

## Run the test loop

The `--environment` and `--ref` dispatch flags require Claude Code v2.1.224 or later on the machine that runs the script, the same floor as the runner itself. With the hook in place and a runner started on this host, the test script:

1. Creates a session on the test environment with `claude -p "<prompt>" --environment <environment-id> --output-format json`. Run the command from a git checkout so the CLI can auto-detect the repository from the `origin` remote. The optional `--ref <branch>` bases the session's checkout on a named ref. The command exits without waiting for Claude's reply. What it prints tells your script the outcome:
   * **Session created**: one line of JSON such as `{"ok":true,"session_id":"session_...","title":"...","url":"...","pool_id":"..."}`
   * **Session creation failed**: the line `{"ok":false,"error":"..."}`, and the command exits with status 1
   * **Some earlier errors**, such as cloud sessions being unavailable for your organization or a missing prompt: the error on stderr with no JSON line, and the command exits with status 1
2. Waits for the reply to appear in `$E2E_REPLY_DIR/<session_id>.txt`, written by the Stop hook on the runner once the turn completes.
3. Sends a follow-up with `claude -p "<message>" --cloud <session_id> --output-format json` (see [Send a follow-up message to a running session](/docs/en/claude-code-on-the-web#send-follow-ups-from-the-cli)), which posts a user event to the existing session and exits.
4. Waits for the follow-up's reply the same way as step 2.
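
The two failure outcomes in step 1 share exit status 1, so a script has to look at stdout to tell them apart. The sketch below shows one way to do that. The `dispatch` wrapper and its return codes 2 and 3 are hypothetical, and the pattern match assumes the JSON is compact, as in the samples above.

```sh theme={null}
#!/bin/sh
# Hypothetical wrapper around step 1. $1 is the prompt, $2 the environment ID.
# Returns 0 (created), 2 (creation failed), or 3 (no usable JSON line).
dispatch() (
  status=0
  out=$(claude -p "$1" --environment "$2" --output-format json < /dev/null) || status=$?
  # Assumption: no whitespace after the colon in "ok":true and "ok":false.
  case $status:$out in
    0:*'"ok":true'*)
      printf '%s\n' "$out" ;;
    *:*'"ok":false'*)
      printf 'session creation failed: %s\n' "$out" >&2
      exit 2 ;;
    *)
      # stderr is not captured above, so the CLI's message is already in the log.
      printf 'claude exited %s with no JSON result\n' "$status" >&2
      exit 3 ;;
  esac
)
```

On success the wrapper passes the JSON line through, so `dispatch "$prompt" "$id" | jq -r .session_id` yields the session ID.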

### `--environment` dispatch behavior

With `--environment`, Claude Code creates the session, prints the session ID and a link to it, and exits.

The flag takes precedence over the [`remote.defaultEnvironmentId`](/docs/en/settings-reference#remote-defaultenvironmentid) setting. It doesn't support `--output-format stream-json`, and can't be combined with flags that resume, attach to, or preconfigure a session, such as `--resume`, `--continue`, `--teleport`, `--session-id`, or `--init-only`. Alongside `--environment`, `--cloud` is rejected when it carries a session ID or URL, and in non-interactive runs when it carries a description. A bare `--cloud` is treated as absent. From a terminal, you can pass the task as the `--cloud` description instead of a positional prompt.
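
If your pipeline forwards extra arguments to the dispatch call, these rules can be encoded as an early check for non-interactive runs. This sketch covers only the flags named above in their space-separated long form. The `check_environment_args` name is hypothetical, and treating any non-flag word after `--cloud` as its value is an assumption, not a description of the CLI's parser.

```sh theme={null}
#!/bin/sh
# Hypothetical check for extra arguments passed alongside `-p --environment`.
# Returns 1 and names the conflict when it finds one.
check_environment_args() (
  prev=
  for arg in "$@"; do
    case $arg in
      --resume|--continue|--teleport|--session-id|--init-only)
        echo "$arg can't be combined with --environment" >&2
        exit 1 ;;
    esac
    case $prev:$arg in
      --output-format:stream-json)
        echo "stream-json isn't supported with --environment" >&2
        exit 1 ;;
      --cloud:-*) ;;  # bare --cloud followed by another flag
      --cloud:*)      # assumption: this word is the value of --cloud
        echo "--cloud can't carry a value in a non-interactive run" >&2
        exit 1 ;;
    esac
    prev=$arg
  done
)
```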

## Example script

The example script runs on the same machine as the test runner. Before you run it, prepare that machine:

* **Repository checkout**: run the script from a git checkout of the repository you want the session to work in.
* **Runner**: start a runner on this host with the capture hook installed and `E2E_REPLY_DIR` exported.
* **Sign-in**: sign in with a claude.ai account on the machine that runs the script, as [Authenticate from CI](#authenticate-from-ci) describes.
* **Environment ID**: set `CLAUDE_TEST_ENVIRONMENT_ID` to your test environment's `ccpool_...` ID, shown in the environment's detail dialog on the admin page or returned by the [create-environment call](#create-a-dedicated-test-environment).
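
Part of this list, plus the v2.1.224 version floor, can be checked before any session is created. The sketch below doesn't verify sign-in or that a runner is up. The function names are hypothetical, and it assumes `claude --version` prints the version number as its first word.

```sh theme={null}
#!/bin/sh
# Hypothetical helper: true when dotted version $1 is at least $2.
version_ge() {
  lowest=$(printf '%s\n%s\n' "$1" "$2" | sort -t. -k1,1n -k2,2n -k3,3n | head -n 1)
  [ "$lowest" = "$2" ]
}

# Hypothetical preflight: reports the first unmet prerequisite and returns 1.
preflight() {
  git remote get-url origin >/dev/null 2>&1 ||
    { echo "not in a git checkout with an origin remote" >&2; return 1; }
  [ -d "${E2E_REPLY_DIR:-}" ] ||
    { echo "E2E_REPLY_DIR is unset or not a directory" >&2; return 1; }
  case ${CLAUDE_TEST_ENVIRONMENT_ID:-} in
    ccpool_?*) ;;
    *) echo "CLAUDE_TEST_ENVIRONMENT_ID isn't a ccpool_ ID" >&2; return 1 ;;
  esac
  # Assumption: the first word of the output is the version number.
  installed=$(claude --version | cut -d ' ' -f 1)
  version_ge "$installed" 2.1.224 ||
    { echo "Claude Code $installed is older than 2.1.224" >&2; return 1; }
}
```

Comparing each field numerically matters here: as plain strings, `2.1.99` would sort after `2.1.224`.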

The script below runs the full loop against `$CLAUDE_TEST_ENVIRONMENT_ID` and asserts on a sentinel phrase in each reply.

```bash theme={null}
#!/usr/bin/env bash
# End-to-end test against a self-hosted environment, using Stop-hook read-back.
# Prereqs: `claude auth login` has been run on this machine (see "Authenticate
# from CI" below); jq is installed; CLAUDE_TEST_ENVIRONMENT_ID names an
# environment whose runner is the one on this host, with the capture hook
# installed and E2E_REPLY_DIR in its environment.

set -euo pipefail

: "${CLAUDE_TEST_ENVIRONMENT_ID:=${CLAUDE_TEST_POOL_ID:-}}"  # CLAUDE_TEST_POOL_ID is the legacy spelling
: "${CLAUDE_TEST_ENVIRONMENT_ID:?set CLAUDE_TEST_ENVIRONMENT_ID to a ccpool_... id served by a runner on this host}"
: "${E2E_REPLY_DIR:?set E2E_REPLY_DIR to the directory the Stop hook on your test runner writes to, and export it to the runner process}"
: "${TEST_REPO_REF:=main}"

[ -d "$E2E_REPLY_DIR" ] || {
  echo "FAIL: E2E_REPLY_DIR ($E2E_REPLY_DIR) does not exist. The Stop hook on the runner needs it." >&2
  exit 1
}

# Waits until $E2E_REPLY_DIR/<session_id>.txt contains $2, or fails after
# 90 seconds. Tune the timeout to your environment's cold-start time. The
# file is written by the Stop hook on the runner.
await_reply() {
  local expect="$2" f="$E2E_REPLY_DIR/$1.txt"
  local deadline=$(($(date +%s) + 90))
  while :; do
    if [ -f "$f" ] && grep -qF -- "$expect" "$f"; then
      return
    fi
    [ "$(date +%s)" -lt "$deadline" ] || {
      echo "FAIL: '$expect' not in $f within 90s. The Stop hook on the runner did not write it." >&2
      echo "-- $E2E_REPLY_DIR contents --" >&2; ls -la "$E2E_REPLY_DIR" >&2
      [ -f "$f" ] && { echo "-- $f --" >&2; cat "$f" >&2; }
      exit 1
    }
    sleep 1
  done
}

# 1. Create the session on the test environment. Run from a git checkout
# so the CLI can auto-detect the repo. --ref pins the checkout to a named
# ref.
TURN1="e2e-probe-$(date +%s)-$$: say exactly 'ok: custom tools are reachable' and nothing else"
EXPECT1="ok: custom tools are reachable"
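# Handle failure explicitly: under `set -e`, a bare assignment would exit
# before the {"ok":false,...} line is printed.
create_json=$(claude -p "$TURN1" --environment "$CLAUDE_TEST_ENVIRONMENT_ID" \
  --ref "$TEST_REPO_REF" --output-format json < /dev/null) || {
  echo "FAIL: session creation failed: $create_json" >&2
  exit 1
}
echo "create: $create_json"
SESSION_ID=$(jq -er '.session_id' <<<"$create_json")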

# 2. Wait for the turn-1 reply.
await_reply "$SESSION_ID" "$EXPECT1"
echo "turn-1 reply ok"

# 3. Post a follow-up via the CLI.
TURN2="e2e-probe-followup-$(date +%s): say exactly 'ok: follow-up delivered' and nothing else"
EXPECT2="ok: follow-up delivered"
followup_json=$(claude -p "$TURN2" --cloud "$SESSION_ID" --output-format json < /dev/null) || {
  echo "FAIL: follow-up was not posted: $followup_json" >&2
  exit 1
}
echo "followup: $followup_json"
jq -e '.ok == true' <<<"$followup_json" >/dev/null

# 4. Wait for the turn-2 reply.
await_reply "$SESSION_ID" "$EXPECT2"
echo "turn-2 reply ok"

echo "PASS: test-environment round-trip (session $SESSION_ID)"
```

Replace the `TURN1`/`TURN2` prompts and `EXPECT1`/`EXPECT2` sentinels with whatever exercises your setup, such as asking Claude to run one of your custom MCP tools and asserting on its output.
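
The hook appends to one file per session, so a sentinel reused across turns would match the earlier reply immediately. If you can't make each sentinel unique, one option is to record the file size before sending a turn and search only the bytes written after it. The two helper names in this sketch are hypothetical.

```sh theme={null}
#!/bin/sh
# Hypothetical helper: prints the size of reply file $1 in bytes, 0 if absent.
reply_size() {
  if [ -f "$1" ]; then wc -c < "$1" | tr -d ' '; else echo 0; fi
}

# Hypothetical helper: true when the part of file $1 after byte offset $2
# contains the fixed string $3.
new_reply_contains() {
  [ -f "$1" ] || return 1
  # tail -c +N starts output at byte N, counting from 1.
  fresh=$(tail -c "+$(($2 + 1))" "$1")
  case $fresh in
    *"$3"*) return 0 ;;
    *) return 1 ;;
  esac
}
```

Capture `offset=$(reply_size "$E2E_REPLY_DIR/$SESSION_ID.txt")` before posting the follow-up, then poll with `new_reply_contains` in place of the `grep` in `await_reply`.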

## Remote test runners

If your test runners are on separate infrastructure, such as a persistent Kubernetes fleet your CI job can't share a filesystem with, swap the file write in the Stop hook for a POST to an endpoint your driver listens on:

```sh theme={null}
#!/bin/sh
# Variant of the capture hook for runners on separate infrastructure.
# Set E2E_REPLY_URL on the runner to an endpoint the driver controls.
[ -n "${E2E_REPLY_URL:-}" ] || exit 0
sid=$(printf '%s' "${CLAUDE_CODE_REMOTE_SESSION_ID:-}" | sed 's/^cse_/session_/')
[ -n "$sid" ] || exit 0
jq -r '.last_assistant_message // empty' | \
  curl -fsS -X POST --data-binary @- "$E2E_REPLY_URL/$sid" >/dev/null 2>&1
exit 0
```

On the driver side, run anything that accepts the POST and holds the reply until the test asks for it, such as a small HTTP listener inside the CI job or a webhook receiver you already run. The hook runs on your infrastructure, so the endpoint only needs to be reachable from your runners.
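
The driver then needs a replacement for the file-based `await_reply`. This sketch assumes your listener returns the stored reply on a `GET` to the same `$E2E_REPLY_URL/<session_id>` path the hook posts to, and an error status until one arrives. That contract and the `await_remote_reply` name are assumptions, so adapt them to your receiver.

```sh theme={null}
#!/bin/sh
# Hypothetical helper: polls the listener until the reply for session $1
# contains $2, or fails after $3 seconds (default 90).
await_remote_reply() (
  sid=$1 expect=$2 limit=${3:-90}
  deadline=$(($(date +%s) + limit))
  while :; do
    # Assumption: GET returns what the hook posted. Errors mean "not yet".
    body=$(curl -fsS --max-time 5 "$E2E_REPLY_URL/$sid" 2>/dev/null) || body=
    case $body in
      *"$expect"*) exit 0 ;;
    esac
    if [ "$(date +%s)" -ge "$deadline" ]; then
      printf "FAIL: '%s' not received for %s. Last body: %s\n" \
        "$expect" "$sid" "$body" >&2
      exit 1
    fi
    sleep 1
  done
)
```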

## Authenticate from CI

Both `claude -p ... --environment` and `claude -p ... --cloud` authenticate with a claude.ai OAuth token; API keys, such as `sk-ant-xxxxx`, aren't accepted for either call.

### Long-lived CI host

Run `claude auth login` once interactively on the machine that executes the script, using a dedicated user account for automation. Claude Code stores the token in the OS keychain on macOS, or in `~/.claude/.credentials.json` on Linux and Windows. On a macOS host whose Keychain can't be written, as is typical in an SSH session where the login Keychain stays locked, Claude Code falls back to `~/.claude/.credentials.json` as well. See [Credential management](/docs/en/authentication#credential-management).

The CLI refreshes the short-lived access token automatically, but the underlying refresh-token grant is capped at 30 days from the initial login. Re-run `claude auth login` interactively on that host before the login's [earliest end date](/docs/en/authentication#check-when-a-stored-login-ends).
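
A rough reminder can keep the cap from surprising a CI job. This sketch assumes you record the login time yourself, for example with `date +%s > ~/.e2e-login-epoch` right after signing in. The marker file and both function names are hypothetical, and the result is only an upper bound, so the earliest end date remains the value to trust.

```sh theme={null}
#!/bin/sh
# Hypothetical helper: whole days left of the 30-day cap for a login at epoch
# $1, measured at epoch $2 (default: now).
login_days_left() {
  now=${2:-$(date +%s)}
  echo $((($1 + 30 * 86400 - now) / 86400))
}

# Hypothetical helper: returns 1 when the marker file $1 is unreadable or
# shows fewer than $2 days left.
check_login_age() {
  login_epoch=$(cat "$1") || return 1
  left=$(login_days_left "$login_epoch")
  [ "$left" -ge "$2" ] || {
    echo "about $left day(s) left: re-run claude auth login" >&2
    return 1
  }
}
```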

### Ephemeral CI runners

There is currently no long-lived CI token for dispatching cloud sessions. The scope that grants cloud-session control, `user:sessions:claude_code`, is capped server-side at 30 days, so `claude setup-token`, which mints a one-year inference-only token, doesn't cover it. The [environment secret](/docs/en/self-hosted-environments-quickstart#set-up-an-environment-and-runner) isn't accepted either, since it only authorizes a runner to register with the environment, not to create sessions.

Run `claude -p` from a [long-lived CI host](#long-lived-ci-host) instead. Contact your Anthropic account team if you need a machine-identity path that isn't bound to a human account.

## Create a dedicated test environment

Create and delete environments programmatically so each CI run gets a clean one; the runner your CI job starts registers into the fresh environment. The create and delete calls below are the same endpoints that the **Cloud environments** admin page on claude.ai uses, and they require the `anthropic-beta: ccr-byoc-2025-07-29` header.

### Mint the admin token

`$ADMIN_TOKEN` is a claude.ai OAuth access token for an account that holds an Owner role, minted as described in [Authenticate from CI](#authenticate-from-ci):

* **Mint it**: run `claude auth login` with an account that holds an Owner role, then read the current access token from wherever [Long-lived CI host](#long-lived-ci-host) says Claude Code stored it.
* **Read it fresh each run**: the CLI rotates the access token, and the same 30-day refresh-grant cap applies, so don't store a copy.
* **Pass it via stdin**: send the `Authorization` header on stdin, as the create and delete calls do, so the token never lands in curl's argument list or your build log.
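
On a host that stores credentials in `~/.claude/.credentials.json`, reading the token fresh might look like the sketch below. It doesn't assume a file layout: inspect the file on your host and pass the `jq` path to the access token yourself. The `load_admin_token` name is hypothetical, and the macOS Keychain case isn't covered.

```sh theme={null}
#!/bin/sh
# Hypothetical helper: sets ADMIN_TOKEN from JSON file $1 using jq path $2.
# The path is supplied by the caller because the file layout is not assumed.
load_admin_token() {
  # Turn tracing off, and leave it off, so the value can't reach the build log.
  set +x
  # -e makes jq exit non-zero when the path resolves to null.
  ADMIN_TOKEN=$(jq -er "$2" "$1") || {
    echo "no access token at $2 in $1" >&2
    return 1
  }
}
```

The function doesn't export the variable, so it adds nothing to the environment of child processes such as the runner.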

### Create the environment

Capture the response without echoing it: `pool_secret` is a long-lived credential that can register runners into the environment, so store it as a masked CI secret and print only the environment ID. The `-H @-` form that keeps the token out of the process list requires curl 7.55 or later; older curl treats `@-` as a literal header and sends the request without authorization.

```bash theme={null}
create=$(curl -fsS -X POST -H @- \
  -H "anthropic-beta: ccr-byoc-2025-07-29" -H "anthropic-version: 2023-06-01" \
  -H "content-type: application/json" \
  -d '{"name":"ci-test-environment"}' \
  https://api.anthropic.com/v1/code/runners/self-hosted/pools \
  <<<"Authorization: Bearer $ADMIN_TOKEN")
ENVIRONMENT_ID=$(jq -er .pool.pool_id <<<"$create")
ENVIRONMENT_SECRET=$(jq -er .pool_secret <<<"$create")
```
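
An older curl doesn't reject `-H @-` locally, so the problem shows up as an authorization failure from the server. A version guard ahead of the call can make the cause obvious. The function name in this sketch is hypothetical; it parses the `curl <version>` prefix on the first line of `curl --version`.

```sh theme={null}
#!/bin/sh
# Hypothetical helper: true when curl is 7.55 or later and supports -H @-.
curl_reads_header_stdin() {
  v=$(curl --version | sed -n '1s/^curl \([0-9][0-9.]*\).*/\1/p')
  [ -n "$v" ] || return 1
  major=${v%%.*}
  rest=${v#*.}
  minor=${rest%%.*}
  [ "$major" -gt 7 ] || { [ "$major" -eq 7 ] && [ "$minor" -ge 55 ]; }
}
```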

Until an [Owner turns on **Allow self-hosted environments**](/docs/en/self-hosted-environments#availability-and-limitations) for the organization, the call fails with a `403` `permission_error` reading `self-hosted runners are disabled by your organization's policy`.
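
With `-f`, curl reports only the status code and discards the response body, so that message never reaches your log. The variant sketched below drops `-f`, appends the status with `-w`, and logs the body only on failure. The request matches the create call above; `create_environment` is a hypothetical name, and treating any 2xx status as success is an assumption.

```sh theme={null}
#!/bin/sh
# Hypothetical helper: creates an environment named $1. Prints the response
# on stdout for the caller to capture, or logs the error body and returns 1.
create_environment() (
  resp=$(printf 'Authorization: Bearer %s\n' "$ADMIN_TOKEN" |
    curl -sS -X POST -H @- \
      -H "anthropic-beta: ccr-byoc-2025-07-29" -H "anthropic-version: 2023-06-01" \
      -H "content-type: application/json" \
      -d "{\"name\":\"$1\"}" -w '\n%{http_code}' \
      https://api.anthropic.com/v1/code/runners/self-hosted/pools) || exit 1
  # The last line is the status code from -w; everything before it is the body.
  code=$(printf '%s\n' "$resp" | tail -n 1)
  body=$(printf '%s\n' "$resp" | sed '$d')
  case $code in
    2??) printf '%s\n' "$body" ;;  # assumption: any 2xx means created
    *) printf 'create failed (HTTP %s): %s\n' "$code" "$body" >&2; exit 1 ;;
  esac
)
```

Always call it as `create=$(create_environment ci-test-environment)`, since a successful body contains `pool_secret`. The name is interpolated into JSON unescaped, so keep it to simple characters.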

To run the test script in the new environment, follow these steps on this host:

1. To let the script read Claude's replies, export `E2E_REPLY_DIR` and [install the capture hook](#install-the-capture-hook-on-your-test-runner).
2. Start a runner with `SELF_HOSTED_RUNNER_ENVIRONMENT_SECRET=$ENVIRONMENT_SECRET` and `--lock-to-account <email>`, using the email address that `claude -p` is signed in with. The lock keeps other people's sessions away from this host's Claude sign-ins.
3. Export `CLAUDE_TEST_ENVIRONMENT_ID` with the value of `$ENVIRONMENT_ID`.
4. Run the [test script](#example-script).
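
These steps can be sketched as one function, assuming the capture hook is already installed. It takes the runner start command from your own setup as trailing arguments rather than guessing it. The `run_in_new_environment` name is hypothetical.

```sh theme={null}
#!/bin/sh
# Hypothetical helper.
# Usage: run_in_new_environment <email> <test-script> <runner command...>
run_in_new_environment() (
  : "${ENVIRONMENT_ID:?}" "${ENVIRONMENT_SECRET:?}" "${E2E_REPLY_DIR:?}"
  account=$1 test_script=$2
  shift 2

  # Step 1: both the runner and the test script need the reply directory.
  export E2E_REPLY_DIR

  # Step 2: set the runner's secret variable for the runner process only.
  SELF_HOSTED_RUNNER_ENVIRONMENT_SECRET=$ENVIRONMENT_SECRET \
    "$@" --lock-to-account "$account" &

  # Steps 3 and 4: the test script's status becomes the function's status.
  CLAUDE_TEST_ENVIRONMENT_ID=$ENVIRONMENT_ID "$test_script"
)
```

The sketch doesn't stop the runner when the test script finishes. It also doesn't wait for the runner to finish registering, so you may need a readiness check or a longer reply timeout.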

### Delete the environment

Delete the environment when the run finishes, so each CI run starts clean:

```bash theme={null}
curl -fsS -X DELETE -H @- \
  -H "anthropic-beta: ccr-byoc-2025-07-29" -H "anthropic-version: 2023-06-01" \
  "https://api.anthropic.com/v1/code/runners/self-hosted/pools/$ENVIRONMENT_ID" \
  <<<"Authorization: Bearer $ADMIN_TOKEN"
```
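
A delete placed at the end of a script is skipped when an earlier step fails. One way around that is an `EXIT` trap, sketched below around the same request. Both function names are hypothetical, and the sketch assumes `$ADMIN_TOKEN` is still valid when the run ends; re-read it first if your runs are long.

```sh theme={null}
#!/bin/sh
# Hypothetical helper: the same DELETE request, with the header on stdin.
delete_environment() {
  printf 'Authorization: Bearer %s\n' "$ADMIN_TOKEN" |
    curl -fsS -X DELETE -H @- \
      -H "anthropic-beta: ccr-byoc-2025-07-29" -H "anthropic-version: 2023-06-01" \
      "https://api.anthropic.com/v1/code/runners/self-hosted/pools/$ENVIRONMENT_ID" \
      >/dev/null
}

# Hypothetical helper: runs "$@", deletes the environment whether or not the
# command succeeded, and returns the command's exit status.
with_environment_cleanup() (
  trap 'delete_environment || echo "WARN: $ENVIRONMENT_ID was not deleted" >&2' EXIT
  # Turn signals into normal exits so the EXIT trap also runs on cancellation.
  trap 'exit 130' INT
  trap 'exit 143' TERM
  "$@"
)
```

A failed delete only logs a warning, so the job's result still reflects the test itself.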