# Configure server-managed settings
Source: https://code.claude.com/docs/en/server-managed-settings

Centrally configure Claude Code for your organization through server-delivered settings, without requiring device management infrastructure.

Server-managed settings let organization Owners centrally configure Claude Code from [**Organization settings > Claude Code > Managed settings**](https://claude.ai/admin-settings/claude-code) in the claude.ai console. Claude Code clients fetch these settings automatically when users authenticate with an eligible credential on a platform where server-managed delivery is supported. See [Platform availability](#platform-availability) for the credentials and platforms that qualify.

> [!NOTE]
>
> Server-managed settings are available for [Claude for Teams](https://claude.com/pricing?utm_source=claude_code\&utm_medium=docs\&utm_content=server_settings_teams#team-&-enterprise) and [Claude for Enterprise](https://anthropic.com/contact-sales?utm_source=claude_code\&utm_medium=docs\&utm_content=server_settings_enterprise) customers.
>
> If you set your provider or gateway at claude.ai under [**Organization settings > Desktop 3P**](https://claude.ai/admin-settings/desktop-deployment), follow the [Enterprise Admin Console guide](https://claude.com/docs/third-party/claude-desktop/admin-console-claude-code) instead.

## Requirements

To use server-managed settings, you need:

* A Claude for Teams or Claude for Enterprise plan
* The Owner or Primary Owner role in your Claude organization, to view and edit the configuration
* Network access to `api.anthropic.com`

## Choose between server-managed and endpoint-managed settings

Claude Code supports two approaches for centralized configuration. Server-managed settings deliver configuration from Anthropic's servers. [Endpoint-managed settings](/docs/en/managed-settings#delivery-mechanisms) are deployed directly to devices through native OS policies (macOS managed preferences, Windows registry) or managed settings files.

| Approach | Best for | Security model |
| :- | :- | :- |
| **Server-managed settings** | Organizations without MDM, or users on unmanaged devices | Settings that Claude Code fetches from Anthropic's servers at startup and refreshes hourly during the session |
| **[Endpoint-managed settings](/docs/en/managed-settings#delivery-mechanisms)** | Organizations with MDM or endpoint management | Settings deployed to devices via MDM configuration profiles, registry policies, or managed settings files |

If your devices are enrolled in an MDM or endpoint management solution, endpoint-managed settings provide stronger security guarantees because the settings file can be protected from user modification at the OS level. Endpoint-managed settings don't reach [cloud sessions](/docs/en/model-config#surface-coverage) in Anthropic-hosted environments, so organizations whose developers run cloud sessions should configure server-managed settings as well. Sessions in a [self-hosted environment](/docs/en/self-hosted-environments) also read the managed settings file in the runner image; [Settings precedence](#settings-precedence) explains when that file applies.

## Configure server-managed settings

**1. Open the admin console**

In the claude.ai console, go to [**Organization settings > Claude Code > Managed settings**](https://claude.ai/admin-settings/claude-code).

In a Team or Enterprise organization, if the page says you don't have access, ask an [Owner or Primary Owner](#access-control) to make the change.

**2. Define your settings**

Add your configuration as JSON. All [settings available in `settings.json`](/docs/en/settings-reference#all-settings) are supported except those restricted to OS-level policy delivery; see [Current limitations](#current-limitations) for that short list. Supported settings include [hooks](/docs/en/hooks), [environment variables](/docs/en/env-vars), and [managed-only settings](/docs/en/managed-settings#managed-only-settings) like `allowManagedPermissionRulesOnly`.

This example enforces a permission deny list, turns off `bypassPermissions` mode, and limits which [permission rules](/docs/en/settings-reference#allowmanagedpermissionrulesonly) from developers' settings apply:

```json
{
  "permissions": {
    "deny": [
      "Bash(curl *)",
      "Read(./.env)",
      "Read(./.env.*)",
      "Read(./secrets/**)"
    ],
    "disableBypassPermissionsMode": "disable"
  },
  "allowManagedPermissionRulesOnly": true
}
```

These deny rules have limits:

* **`Bash(curl *)`**: matches `curl` [as Claude writes it](/docs/en/permissions#bash-rule-limits) and misses `sh -c 'curl …'`. For network enforcement that doesn't depend on the command text, add a [sandbox block with `allowManagedDomainsOnly`](/docs/en/sandbox-admin-config).
* **`Read` rules**: with these rules alone, programs such as [scripts](/docs/en/permissions#what-read-and-edit-rules-cover) and [MCP servers](/docs/en/permissions#limit-file-access-through-mcp-servers) can still open the denied files. To limit which MCP servers your developers can run, [set a managed MCP allowlist](/docs/en/managed-mcp#restrict-the-allowlist-to-managed-settings-only).
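
To see how a text-based pattern misses `sh -c 'curl …'`, here is a minimal sketch that uses a plain glob match. It is an illustration, not Claude Code's rule matcher. The `denied` helper and the URL are hypothetical.

```python
from fnmatch import fnmatchcase

DENY_PATTERN = "curl *"  # the pattern inside Bash(curl *)


def denied(command: str) -> bool:
    """Hypothetical helper: True if the command text matches the pattern."""
    return fnmatchcase(command, DENY_PATTERN)


print(denied("curl https://example.com"))          # True
print(denied("sh -c 'curl https://example.com'"))  # False: text starts with "sh"
```

Both commands make the same request, but only the first starts with `curl`.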

Hooks use the same format as in `settings.json`.

This example runs an audit script after `Edit` and `Write` tool calls across the organization:

```json
{
  "hooks": {
    "PostToolUse": [
      {
        "matcher": "Edit|Write",
        "hooks": [
          { "type": "command", "command": "/usr/local/bin/audit-edit.sh" }
        ]
      }
    ]
  }
}
```

Because hooks execute shell commands, users must approve them before they run whenever Claude Code [asks for approval](#security-approval-dialogs).
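
The contents of `audit-edit.sh` are up to you. As a rough sketch of the logic such a script might run, the following reads the `tool_name` and `tool_input.file_path` fields from the JSON event the hook receives on stdin. The `audit` helper and the sample event are hypothetical.

```python
import io
import json


def audit(event_stream, log_stream):
    """Hypothetical helper: write one JSON line per tool call."""
    event = json.load(event_stream)
    record = {
        "tool": event.get("tool_name"),
        "file": event.get("tool_input", {}).get("file_path"),
    }
    log_stream.write(json.dumps(record) + "\n")


# In-memory streams stand in for the hook's input and the audit log file.
sample = '{"tool_name": "Edit", "tool_input": {"file_path": "/home/dev/project/src/app.py"}}'
log = io.StringIO()
audit(io.StringIO(sample), log)
print(log.getvalue(), end="")  # {"tool": "Edit", "file": "/home/dev/project/src/app.py"}
```

The managed configuration delivers only the path to the script, so the script has to exist at that path on each machine.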

To tell the [auto mode](/docs/en/permission-modes#eliminate-prompts-with-auto-mode) classifier which repos, buckets, and domains your organization trusts, deliver an `autoMode` block the same way. See [Configure auto mode](/docs/en/auto-mode-config) for how the `autoMode` entries affect what the classifier blocks, and for important warnings about the `environment`, `allow`, `soft_deny`, and `hard_deny` fields.

**3. Save and deploy**

Save your changes, even if you see [an error for a valid setting](#editor-error-for-a-valid-setting). Claude Code clients receive the updated settings on their next startup or hourly polling cycle.

### Managed settings editor shows an error for a valid setting

You can still save when the managed settings editor on claude.ai shows `Errors detected in schema`. The editor's schema can lag behind Claude Code releases. If the underlined part of your JSON is a documented [setting value](/docs/en/settings-reference#all-settings) or [hook event](/docs/en/hooks#hook-events) and isn't a duplicate key, click **Save with errors**. Claude Code [validates your settings](#invalid-entries-in-delivered-settings) when it loads them.
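
To rule out a duplicate key before saving with errors, a local check like this sketch may help. The `find_duplicate_keys` helper is hypothetical and doesn't validate setting names or values.

```python
import json


def find_duplicate_keys(text: str) -> list:
    """Hypothetical helper: list keys repeated within the same JSON object."""
    duplicates = []

    def check(pairs):
        # Called once per object, with every key/value pair in source order.
        seen = set()
        for key, _ in pairs:
            if key in seen:
                duplicates.append(key)
            seen.add(key)
        return dict(pairs)

    json.loads(text, object_pairs_hook=check)
    return duplicates


draft = '{"permissions": {"deny": [], "deny": ["Bash(curl *)"]}}'
print(find_duplicate_keys(draft))  # ['deny']
```

A plain `json.loads` call keeps the last value for a repeated key without complaint, which is why the sketch inspects the raw pairs.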

### Verify settings delivery

To confirm that managed permission rules are active, have a user restart Claude Code and run `/permissions` to view their effective permission rules.

In a session, have the user run `/status`. The [`Setting sources` line](/docs/en/managed-settings#read-the-source-in-/status) lists `Enterprise managed settings` with `remote` in parentheses when server-managed settings apply.

To check the fetch outcome on a specific machine, have the user run `claude doctor` and read the `Managed settings (remote)` line, which requires Claude Code v2.1.248 or later. The line reports one of four outcomes:

* The delivered settings loaded
* Your organization has no server-managed settings configured
* The fetch failed, with the cause and whether a cached policy still applies
* Claude Code skipped the fetch, with the reason. See [Platform availability](#platform-availability) for the providers and configurations that skip it

While the fetch is still in progress, the line reports that instead.

In a running session, `/status` shows the same line after a failed fetch, and for some skipped-fetch causes, such as a third-party provider variable or a custom `ANTHROPIC_BASE_URL` exported in the user's shell.

### Give groups different settings

On an Enterprise plan, you can give each group of members its own configuration instead of one organization-wide configuration. If your organization has [HIPAA enabled](/docs/en/hipaa-setup), group configurations aren't available yet. Each group must already exist, either synced from your identity provider through SCIM or as a custom group you manage in the admin console.

Each member receives at most one configuration, the same on every device:

* **A member of a group with a configuration**: the configuration ranked highest among their groups
* **Anyone else**, including a member whose only group with a configuration was deleted: the catch-all configuration, if you set one

Configurations don't merge with each other or with the organization-wide configuration, so each one must hold every setting you want that group to have. To apply a restriction to every member, put it in every group configuration and in the catch-all.
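
The selection rule can be sketched as a first-match lookup with no merging. The group names, model names, and `config_for` helper are hypothetical.

```python
def config_for(member_groups, ranked, catch_all=None):
    """Hypothetical helper: return the single configuration a member receives."""
    for group, config in ranked:  # highest rank first
        if group in member_groups:
            return config  # returned whole; nothing is merged in
    return catch_all  # None if you didn't set a catch-all


# Hypothetical groups and model names.
ranked = [
    ("contractors", {"permissions": {"deny": ["Bash(curl *)"]}}),
    ("engineering", {"model": "model-a"}),
]
catch_all = {"permissions": {"deny": ["Read(./.env)"]}}

print(config_for({"engineering"}, ranked, catch_all))  # {'model': 'model-a'}
```

In this sketch an `engineering` member doesn't get the catch-all's `Read(./.env)` rule, because that rule isn't repeated in the group's own configuration.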

Members keep receiving the organization-wide configuration until the last of these steps, so you can set up and test everything first:

**1. Add a configuration for each group**

In [**Organization settings > Claude Code > Managed settings**](https://claude.ai/admin-settings/claude-code), click **Add configuration**, pick the group, and choose a starting point. To loosen policy for a group, pick a group that your identity provider syncs, so that no one can add themselves to it in the admin console.

To keep what members have today and change a few settings, start from a copy of your organization-wide configuration. Edit the configuration and save it.

**2. Set the catch-all**

Click **Set** on **Everyone else** and add the JSON for members who match no group configuration. To leave them with what they have today, paste in your organization-wide configuration. If you skip this step, their local sessions receive no server-managed settings, and any [endpoint-managed settings](/docs/en/managed-settings#delivery-mechanisms) on the device still apply.

**3. Rank the groups**

Drag the configurations into order. A member of several groups receives only the highest-ranked configuration, so put your most restrictive or most specific groups at the top.

**4. Check who gets what**

Under **Check effective settings** at the bottom of the page, search for a member to see which configuration they would receive. Check a member from each group, a member of several groups, and a member who matches no group configuration.

**5. Switch to group-based mode**

Click **Switch to group-based configurations** in the banner at the top of the page and confirm. Members receive their configurations within about an hour, apart from the [keys that apply only at the next launch](#fetch-and-caching-behavior). To go back, switch to organization-wide mode from the same banner: the organization-wide configuration applies again, if you have one, and your group configurations are kept.

A group's model limits hold in local Claude Code sessions. Cloud sessions are held to the [`availableModels`](/docs/en/model-config#restrict-model-selection) list in the catch-all. Without a catch-all, that list comes from your organization-wide configuration, even after you switch to group-based mode. If you omit `availableModels` from the catch-all, members aren't limited by that list in cloud sessions.
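
A minimal sketch of which list constrains cloud sessions, using a hypothetical `cloud_model_limit` helper and placeholder model names.

```python
def cloud_model_limit(catch_all, org_wide):
    """Hypothetical helper: None means this list doesn't limit cloud sessions."""
    # The organization-wide list is consulted only when no catch-all exists.
    source = catch_all if catch_all is not None else org_wide
    return source.get("availableModels")


org_wide = {"availableModels": ["model-a"]}  # placeholder model name

print(cloud_model_limit(None, org_wide))  # ['model-a']
print(cloud_model_limit({}, org_wide))    # None: the catch-all omits the key
```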

On Enterprise plans, claude.ai [doesn't apply an `availableModels` list from server-managed settings to Cowork](/docs/en/model-config#when-the-allowlist-limits-cowork), whichever mode you use.

If you use a group's configuration to set where API requests go, that routing applies only to Claude Code, not to other tools that call the API.

#### Restore an earlier version of a group configuration

To see or restore an earlier version of a group configuration or the catch-all, use its version menu:

**1. Open the configuration**

In [**Organization settings > Claude Code > Managed settings**](https://claude.ai/admin-settings/claude-code), open the configuration and select the **Advanced** tab.

**2. Choose a version**

In the version menu beside `settings.json`, choose a version by when it was saved and who saved it, and read its settings. Someone who has left your organization shows as **Unknown organization member**.

**3. Restore the version**

Click **Restore this version**, which saves its settings as the newest version. Members who receive that configuration get the restored settings within about an hour, apart from the [keys that apply only at the next launch](#fetch-and-caching-behavior).

To get settings from when the group used your organization-wide configuration, open the [organization-wide configuration](https://claude.ai/admin-settings/claude-code/managed-settings/org-wide). If you need an older version, choose it from that page's version menu. Then copy the settings into the group's configuration. If you click **Restore this version** on the organization-wide page, you change the organization-wide configuration.

You can't restore a group configuration or the catch-all after you delete it, so copy its settings first. Before you remove a secret from a configuration, see what [stays in earlier versions](#security-considerations).

#### Copy a setting into group configurations from a script

To copy a setting into every group configuration and the catch-all from a script, use the [Claude Code Managed Settings API](https://platform.claude.com/docs/en/api/beta/organization/claude_code/managed_settings), which is in beta. Only the Primary Owner can create the [Admin API key](https://platform.claude.com/docs/en/manage-claude/admin-api-keys#create-a-key-for-a-claude-enterprise-organization) it requires. Send each configuration's full settings in its own request, including the copied setting, because the API replaces the stored settings.
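
Because each request replaces the stored settings, a script needs to start from the current settings and add to them. This sketch covers only that step and assumes you have already read each configuration from the API; the `with_setting` helper and the configuration names are hypothetical, and the endpoints and request shape come from the API reference.

```python
import copy
import json


def with_setting(configs, key, value):
    """Hypothetical helper: build one full payload per configuration."""
    payloads = {}
    for name, settings in configs.items():
        full = copy.deepcopy(settings)  # keep every existing setting
        full[key] = value               # add or overwrite the copied setting
        payloads[name] = full
    return payloads


# Assumption: these were read from the API beforehand (names are hypothetical).
current = {
    "engineering": {"permissions": {"deny": ["Bash(curl *)"]}},
    "catch-all": {},
}
payloads = with_setting(current, "allowManagedPermissionRulesOnly", True)

for name, settings in payloads.items():
    # Replace this print with one API request per configuration.
    print(name, json.dumps(settings))
```

Sending only the copied key would drop the `engineering` deny rule.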

### Access control

The following roles can manage server-managed settings:

* **Primary Owner**
* **Owner**

Restrict access to trusted personnel, as settings changes can apply to all users in the organization.

### Managed-only settings

Most [settings keys](/docs/en/settings-reference#all-settings) work in any scope. A handful of keys are only read from managed settings and have no effect when placed in user or project settings files. See [managed-only settings](/docs/en/managed-settings#managed-only-settings) for the permission and plugin controls, or read the Scope column of the [All settings](/docs/en/settings-reference#all-settings) index for the full set.

### Current limitations

Server-managed settings have the following limitations:

* On a Team plan, settings apply uniformly to all users in the organization. [Group configurations](#give-groups-different-settings) require an Enterprise plan. Before you move from Enterprise to Team, copy the settings members need into your [organization-wide configuration](https://claude.ai/admin-settings/claude-code/managed-settings/org-wide), then [switch to organization-wide mode](#give-groups-different-settings) to apply it to everyone.
* You can't distribute a [`managed-mcp.json`](/docs/en/managed-mcp) file through server-managed settings. Deliver the `allowedMcpServers` and `deniedMcpServers` policy keys there instead. On Claude Code v2.1.259 or later, you can also provide remote servers with [`managedMcpServers`](/docs/en/managed-mcp#provide-servers-through-managed-settings), which accepts `http` and `sse` servers only and doesn't take exclusive control the way the file does.

  Claude Code reads a `managed-mcp.json` deployed at its [system path](/docs/en/managed-mcp#exclusive-control-with-managed-mcp-json) separately from the managed settings tier, so the file still applies when server-managed settings are in effect.
* Settings restricted to OS-level policy sources, such as `policyHelper` and `wslInheritsWindowsSettings`, aren't honored. Deploy them through MDM or a system `managed-settings.json` file instead. A `policyHelper` deployed that way runs only when its source is the one selected under [precedence within the managed tier](/docs/en/managed-settings#precedence-within-the-managed-tier).
* If you replace your SCIM directory, configurations for its groups don't carry over to the new directory's groups, so [add them again](#give-groups-different-settings).
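
Some of these limitations can be caught before you save. This sketch checks only the two OS-level keys named above. The `problems` helper is hypothetical.

```python
# Only the examples named on this page; the full list may be longer.
OS_ONLY_KEYS = {"policyHelper", "wslInheritsWindowsSettings"}


def problems(settings):
    """Hypothetical helper: flag entries server delivery wouldn't honor."""
    found = [
        f"{key}: deploy through MDM or managed-settings.json"
        for key in sorted(OS_ONLY_KEYS.intersection(settings))
    ]
    return found


draft = {
    "wslInheritsWindowsSettings": True,
}
for line in problems(draft):
    print(line)
```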

## Settings delivery

### Settings precedence

Server-managed settings and [endpoint-managed settings](/docs/en/managed-settings#delivery-mechanisms) both occupy the highest tier in the Claude Code [settings hierarchy](/docs/en/settings#settings-precedence). A key you set here takes precedence over the same key in a user's own settings files or in a `--settings` value, apart from the [exceptions to managed settings precedence](/docs/en/settings#exceptions-to-managed-settings-precedence). Users' allow rules [merge with yours](/docs/en/settings#lists-merge-instead-of-overriding). To lock the list, see [What a developer can change](/docs/en/managed-settings#what-a-developer-can-change).

Within the managed tier, server-managed settings rank above endpoint-managed settings. By default, Claude Code [selects one managed source by rank](/docs/en/managed-settings#precedence-within-the-managed-tier) and reads keys from it, apart from the [per-key exceptions](#per-key-exceptions-across-managed-sources). To apply every source, see [Compose every managed source](/docs/en/managed-settings#compose-every-managed-source).
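
A simplified sketch of the default behavior, ignoring the per-key exceptions. Claude Code first checks the highest-ranked managed source that delivers a policy key. The sketch leaves out the cases where it can select a lower-ranked source instead, and uses a flat `allow` key as shorthand for the allow rules. The `resolve` helper, `exampleKey`, and the model names are hypothetical.

```python
def resolve(server, endpoint, user):
    """Hypothetical helper: combine one managed source with user settings."""
    # Server-managed settings rank above endpoint-managed settings.
    managed = server or endpoint
    result = {**user, **managed}  # managed keys override the user's
    # Allow rules merge instead of overriding ("allow" is flat shorthand here).
    result["allow"] = managed.get("allow", []) + user.get("allow", [])
    return result


server = {"model": "model-a", "allow": ["Read"]}
endpoint = {"model": "model-b", "exampleKey": True}
user = {"model": "model-c", "allow": ["Bash(npm test)"]}

print(resolve(server, endpoint, user))
# {'model': 'model-a', 'allow': ['Read', 'Bash(npm test)']}
```

The endpoint-managed `exampleKey` doesn't appear in the result, because only the selected managed source is read.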

#### When endpoint-managed settings take over

If you clear your server-managed settings to fall back to endpoint-managed settings, [cached settings](#fetch-and-caching-behavior) stay on each machine until its next successful fetch. Keys that [apply only at startup](#fetch-and-caching-behavior), such as `model`, stay in effect until developers restart Claude Code. Run `/status` to see which managed source is active.

### Per-key exceptions across managed sources

By default, Claude Code reads most keys from [one managed source](#settings-precedence). Exceptions include:

* **Cross-source lock keys**: a small set of keys, such as the sandbox allowlist locks, [listed on the managed settings page](/docs/en/managed-settings#keys-read-from-every-admin-source)
* **The `env` block**: apart from the telemetry unit and routing variables paired with a credential key, it merges per key across the admin-controlled sources. An endpoint-managed `env` entry applies whenever the server-managed configuration leaves that variable unset, or while a cached server value for it is [withheld pending server confirmation](#fetch-and-caching-behavior). Requires Claude Code v2.1.223 or later.
  * **Telemetry unit**: the `OTEL_EXPORTER_OTLP_*` exporter keys, the `OTEL_LOG_*` content-capture toggles, `OTEL_LOGS_EXPORTER`, and the beta tracing variables `ENABLE_BETA_TRACING_DETAILED` and `BETA_TRACING_ENDPOINT` come, as a unit, from the highest source that sets any of them. A source that delivers the `otelHeadersHelper` credential key claims the unit too, but its variables apply only when it is the selected source. If it isn't selected, it contributes none of them and still blocks lower sources from filling them in. Either way, an exporter endpoint from one source can never pair with credentials from another.
  * **Credential-paired routing**: a source that pairs routing variables with a selected-source-only credential key, such as `apiKeyHelper` or `otelHeadersHelper`, contributes those routing variables only when it is the selected source.
* **`allowedProviders`**: a list set on the machine and a server-managed list combine as [its entry's Scope note](/docs/en/settings-reference#allowedproviders) states. Requires Claude Code v2.1.285 or later
* **Login keys**, such as [`forceLoginOrgUUID`](/docs/en/settings-reference#forceloginorguuid) and [`forceLoginGatewayUrl`](/docs/en/settings-reference#forcelogingatewayurl): see [Which managed source supplies login keys](/docs/en/managed-settings#which-managed-source-supplies-login-keys)
* **[`customHeadersHelper`](/docs/en/settings-reference#customheadershelper), [`enforceAnthropicSignIn`](/docs/en/settings-reference#enforceanthropicsignin), and [`allowedAdminConsoleOrgUUIDs`](/docs/en/settings-reference#allowedadminconsoleorguuids)**: each entry's Scope note says which sources supply the key
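
The `env` merge and the telemetry unit can be sketched as follows. This leaves out the `otelHeadersHelper` claim, credential-paired routing, and withheld cache values. The helper names and URLs are hypothetical.

```python
EXACT_NAMES = {
    "OTEL_LOGS_EXPORTER",
    "ENABLE_BETA_TRACING_DETAILED",
    "BETA_TRACING_ENDPOINT",
}


def is_telemetry(name):
    """Hypothetical helper: True for variables in the telemetry unit."""
    return name.startswith(("OTEL_EXPORTER_OTLP_", "OTEL_LOG_")) or name in EXACT_NAMES


def merge_env(sources):
    """Hypothetical helper: sources are env blocks, highest rank first."""
    # The highest source that sets any telemetry variable owns the whole unit.
    owner = next((env for env in sources if any(map(is_telemetry, env))), None)
    merged = {}
    for env in sources:
        for name, value in env.items():
            if is_telemetry(name) and env is not owner:
                continue  # never mix telemetry variables across sources
            merged.setdefault(name, value)  # per key, the higher source wins
    return merged


server_env = {"OTEL_EXPORTER_OTLP_ENDPOINT": "https://otel.example.com"}
device_env = {
    "OTEL_EXPORTER_OTLP_HEADERS": "x-key=device",
    "HTTPS_PROXY": "http://proxy.example.com:8080",
}
print(sorted(merge_env([server_env, device_env])))
# ['HTTPS_PROXY', 'OTEL_EXPORTER_OTLP_ENDPOINT']
```

The device's proxy fills a gap, but its exporter headers are dropped so they can't pair with the server's endpoint.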

#### When a machine's `apiKeyHelper` isn't in effect

When your server-managed settings are the selected source, an `apiKeyHelper` in a machine's managed settings file or MDM policy isn't in effect. Claude Code then [refuses prompts](/docs/en/errors#claude-code-didnt-send-your-claude-ai-login) in a session that would use a saved claude.ai login, provided both of these hold:

* The file or policy turns on a cloud provider, or any source sets an API address other than Anthropic's
* The server-managed settings set no helper and don't name Anthropic's API address

To clear the refusal, keep the helper and its API address in effect, name Anthropic's API address in the server-managed settings, or remove the helper from the machine's policy. The refusal requires Claude Code v2.1.314 or later.
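
Written as a single predicate, the conditions might look like this sketch. The `Session` fields and `refuses_prompts` helper are hypothetical names for the conditions described above.

```python
from dataclasses import dataclass, replace


@dataclass(frozen=True)
class Session:
    """Hypothetical summary of the facts the refusal depends on."""
    server_selected: bool             # server-managed settings are the selected source
    machine_has_helper: bool          # apiKeyHelper in the file or MDM policy
    uses_saved_login: bool            # session would use a saved claude.ai login
    machine_enables_cloud: bool       # file or policy turns on a cloud provider
    non_anthropic_address: bool       # any source sets another API address
    server_has_helper: bool
    server_names_anthropic_api: bool


def refuses_prompts(s: Session) -> bool:
    helper_ignored = s.server_selected and s.machine_has_helper
    routed_elsewhere = s.machine_enables_cloud or s.non_anthropic_address
    server_silent = not (s.server_has_helper or s.server_names_anthropic_api)
    return helper_ignored and s.uses_saved_login and routed_elsewhere and server_silent


session = Session(True, True, True, False, True, False, False)
print(refuses_prompts(session))                                     # True
print(refuses_prompts(replace(session, machine_has_helper=False)))  # False
```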

### Fetch and caching behavior

Claude Code fetches settings from Anthropic's servers at startup and polls for updates hourly during active sessions.

A client signed in through a [Claude apps gateway](#platform-availability) fetches its settings from the gateway and waits for that fetch before the session starts, so the fetch in the lists below doesn't apply to it. [Enforce fail-closed startup](#enforce-fail-closed-startup) covers what happens when that fetch fails.

> [!NOTE]
>
> On a Team or Enterprise claude.ai login saved by the CLI or the VS Code extension, Anthropic usually requires your organization's settings before a session starts. This requirement takes precedence over the launch behavior below. When it applies, a developer [can't start a session](/docs/en/errors#couldnt-load-your-organizations-settings) in cases such as these:
>
> * Their sign-in has expired, until they run `claude auth login`
> * Claude Code has neither the settings nor a recent cached copy. Check that the machine can reach `api.anthropic.com`
>
> A startup message with `before a session can start` or `Your Claude session has expired` means the requirement applies.

**First launch without cached settings:**

* When a developer signs in at startup, such as on a first run or after `/logout`, Claude Code waits up to five seconds for the fetch before it opens the session. If the settings need [security approval](#security-approval-dialogs), they apply once the developer approves.

  If the settings arrive in time and don't need approval, their allow, ask, and deny rules apply as soon as the session opens. The session doesn't use your [`model`](/docs/en/settings-reference#model) setting, and it can start in a mode other than your [`permissions.defaultMode`](/docs/en/settings-reference#permissions-defaultmode).
* A developer might start using the session while the fetch continues, before the settings load and the restrictions take effect
* If the fetch fails, a session that does start runs without server-managed settings, and endpoint-managed settings still apply. Claude Code warns in interactive sessions and in [Claude Desktop's Code tab](/docs/en/desktop) that no remote policy applies. If an endpoint-managed source sets [`forceRemoteSettingsRefresh`](#enforce-fail-closed-startup), Claude Code exits

**Subsequent launches with cached settings:**

* Cached settings apply immediately at startup, except for:
  * The cached `modelPricing` and `managedMcpServers` values
  * The environment variables that Claude Code withholds until the server confirms the payload
  * The removal, repositioning, or disabling of the [built-in guard](/docs/en/plugins/mods/admin#know-what-happens-by-default) by a cached plugin list
  * On a machine where an endpoint-managed source lists or enables plugins of its own, the [organization standing](/docs/en/plugins/mods/admin#install-your-organizations-mods) of a plugin that only a cached list enables
* A cached [`modelPricing`](/docs/en/settings-reference#modelpricing) doesn't apply until the session's fetch confirms the payload. Until then, the cost figures developers see in `/usage` and the status line are at list price
* A cached [`managedMcpServers`](/docs/en/settings-reference#managedmcpservers) block doesn't apply until the session's fetch confirms the payload. Claude Code waits up to 30 seconds for that fetch before connecting MCP servers. If the fetch fails or times out, the session starts without the organization's servers, `/status` says so, and they connect once a later fetch confirms them. See [When provided servers connect](/docs/en/managed-mcp#when-provided-servers-connect) for the full behavior, including first launch. Requires Claude Code v2.1.259 or later
* A cached [`prependPlugins`](/docs/en/settings-reference#prependplugins), [`appendPlugins`](/docs/en/settings-reference#appendplugins), or [`enabledPlugins`](/docs/en/settings-reference#enabledplugins) value can't remove the built-in guard, change its position, or turn it off until the session's fetch confirms the payload
* On a machine where an [endpoint-managed source](/docs/en/managed-settings#choose-a-delivery-mechanism) lists or enables plugins of its own, a plugin that only a cached list enables counts as [the user's](/docs/en/plugins/mods/admin#install-your-organizations-mods), not your organization's, until the fetch confirms the payload
* Claude Code fetches fresh settings in the background
* If a session's provider isn't on the cached [`allowedProviders`](/docs/en/settings-reference#allowedproviders) list, Claude Code can wait for that fetch and check again before refusing. If the fetch fails, the session is refused
* Plan for cached settings to expire 24 hours after the last successful fetch
* If the startup fetch fails before cached settings expire, Claude Code warns in interactive sessions and in the Code tab that the cached policy is in effect
* If the startup fetch fails after cached settings expire, a developer on a saved Team or Enterprise claude.ai login usually can't start a session. A session that does start can run without server-managed settings, and then the warning says that no remote policy applies. To have Claude Code exit instead, set [`forceRemoteSettingsRefresh`](#enforce-fail-closed-startup)
* Until a fetch succeeds, the values withheld at startup stay withheld
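
The failed-fetch cases can be summarized in a rough decision sketch. It ignores gateways, expired sign-ins, and the `allowedProviders` check, and it treats 24 hours as a planning figure. The `after_failed_fetch` helper and its return strings are hypothetical.

```python
from datetime import timedelta

CACHE_LIFETIME = timedelta(hours=24)  # planning figure, not a guarantee


def after_failed_fetch(cache_age, saved_org_login, force_refresh):
    """Hypothetical helper: cache_age is None when nothing is cached."""
    if force_refresh:  # forceRemoteSettingsRefresh is active
        return "exit"
    if cache_age is not None and cache_age < CACHE_LIFETIME:
        return "run on cached policy"
    if saved_org_login:  # saved Team or Enterprise claude.ai login
        return "usually blocked"
    return "may run without server-managed settings"


print(after_failed_fetch(timedelta(hours=2), True, False))   # run on cached policy
print(after_failed_fetch(timedelta(hours=30), True, False))  # usually blocked
```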

Claude Code withholds several categories of variables in the cached `env` block until the server confirms the payload for the session. This keeps a cached proxy, certificate authority, endpoint, or credential value from redirecting, intercepting, or re-authenticating the settings fetch that confirms the payload. The hardening applies only to the server-fetched settings cache: [endpoint-managed settings](/docs/en/managed-settings#delivery-mechanisms) deployed through MDM or `managed-settings.json` are unaffected. The withheld categories include:

* Proxy and TLS configuration, such as `HTTPS_PROXY`, `NODE_EXTRA_CA_CERTS`, and the mTLS client certificate variables `CLAUDE_CODE_CLIENT_CERT` and `CLAUDE_CODE_CLIENT_KEY`
* API routing and provider selection, including `ANTHROPIC_BASE_URL`, the provider selection variables such as `CLAUDE_CODE_USE_BEDROCK` and `CLAUDE_CODE_USE_VERTEX`, and the provider endpoint URLs such as `ANTHROPIC_BEDROCK_BASE_URL`
* Authentication credentials, such as `ANTHROPIC_API_KEY`, `ANTHROPIC_AUTH_TOKEN`, and `CLAUDE_CODE_OAUTH_TOKEN`
* The configuration-directory selector `CLAUDE_CONFIG_DIR`
* Credential-source and configuration-directory selectors, in Claude Code v2.1.223 or later: the Workload Identity Federation variables such as `ANTHROPIC_FEDERATION_RULE_ID` and `ANTHROPIC_IDENTITY_TOKEN`, the profile and configuration-directory selectors `ANTHROPIC_PROFILE` and `ANTHROPIC_CONFIG_DIR`, and the operating-system directory variables `HOME`, `XDG_CONFIG_HOME`, `APPDATA`, and `USERPROFILE`
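
A minimal sketch of the withholding step, using only a few of the variables named above; the real list is longer. The `usable_env` helper, `TEAM_NAME`, and the proxy URL are hypothetical.

```python
# A sample from each category above; not the complete list.
WITHHELD = {
    "HTTPS_PROXY", "NODE_EXTRA_CA_CERTS",
    "ANTHROPIC_BASE_URL", "CLAUDE_CODE_USE_BEDROCK",
    "ANTHROPIC_API_KEY", "CLAUDE_CONFIG_DIR", "HOME",
}


def usable_env(cached_env, server_confirmed):
    """Hypothetical helper: the cached variables that apply right now."""
    if server_confirmed:
        return dict(cached_env)
    # Before confirmation, skip values that could redirect the settings fetch.
    return {k: v for k, v in cached_env.items() if k not in WITHHELD}


cached = {"HTTPS_PROXY": "http://proxy.example.com:8080", "TEAM_NAME": "infra"}
print(usable_env(cached, server_confirmed=False))  # {'TEAM_NAME': 'infra'}
```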

To use Anthropic profiles or federation credentials in [sessions that support them](/docs/en/authentication#anthropic-profiles-and-federation-credentials), set `ANTHROPIC_PROFILE`, `ANTHROPIC_CONFIG_DIR`, or federation variables in the shell or service that starts Claude Code. Keep these variables out of server-managed and endpoint-managed `env` blocks. On a direct connection to `api.anthropic.com`, Claude Code checks for these credentials before either block applies, so it can miss values set there.

[The settings fetch doesn't use federation](#platform-availability), so if you authenticate that way, deliver policy through endpoint-managed settings.

If the fetch needs a proxy, set `HTTPS_PROXY` in one of:

* An [endpoint-managed](/docs/en/managed-settings#delivery-mechanisms) `env` block through MDM or `managed-settings.json`. This source requires Claude Code v2.1.223 or later.
* The shell environment
* [User settings](/docs/en/settings#where-settings-live)

Set `HTTPS_PROXY` even if `ALL_PROXY` already names the proxy.
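
As a sketch, the following flags an environment that names a proxy only through `ALL_PROXY` and prints an `env` block you could place in an endpoint-managed source. The `missing_https_proxy` helper and the proxy URL are hypothetical.

```python
import json


def missing_https_proxy(env):
    """Hypothetical helper: True if ALL_PROXY is set but HTTPS_PROXY isn't."""
    return bool(env.get("ALL_PROXY")) and not env.get("HTTPS_PROXY")


# Placeholder values; pass os.environ to check a real shell.
shell_env = {"ALL_PROXY": "http://proxy.example.com:8080"}

if missing_https_proxy(shell_env):
    # Assumption: the same proxy URL is the right one for HTTPS traffic.
    block = {"env": {"HTTPS_PROXY": shell_env["ALL_PROXY"]}}
    print(json.dumps(block, indent=2))
```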

Claude Code applies most settings updates to running sessions without a restart. Some updates apply only at the next launch, including OpenTelemetry exporter configuration, the `model` key, and the removal of a variable from the `env` block.
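
Before a rollout, a diff like this sketch could hint at whether developers need to restart. It checks only the three cases named here and uses the `OTEL_EXPORTER_OTLP_*` exporter keys for exporter configuration. The `next_launch_changes` helper and the sample values are hypothetical.

```python
def next_launch_changes(old, new):
    """Hypothetical helper: list changes that wait for the next launch."""
    changes = []
    if old.get("model") != new.get("model"):
        changes.append("model")
    old_env, new_env = old.get("env", {}), new.get("env", {})
    for name in sorted(set(old_env) | set(new_env)):
        if name not in new_env:
            changes.append(f"removed {name}")
        # OTEL_EXPORTER_OTLP_* are the exporter keys.
        elif name.startswith("OTEL_EXPORTER_OTLP_") and old_env.get(name) != new_env[name]:
            changes.append(f"changed {name}")
    return changes


before = {"model": "model-a", "env": {"TEAM_NAME": "infra"}}
after = {"model": "model-b", "env": {}}
print(next_launch_changes(before, after))  # ['model', 'removed TEAM_NAME']
```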

### Invalid entries in delivered settings

When part of a payload fails schema validation, Claude Code surfaces a validation error and applies every remaining valid setting; [Invalid entries in managed settings](/docs/en/managed-settings#invalid-entries-in-managed-settings) says what it drops and which keys fall back to a stricter value. Requires Claude Code v2.1.169 or later.

Server-managed delivery adds these behaviors:

* A startup that runs on the cache at `~/.claude/remote-settings.json` treats invalid entries the way the fetch that wrote the cache did:
  * Entries that failed validation stay dropped.
  * [Keys that fail closed](/docs/en/managed-settings#keys-that-fail-closed) keep their stricter values.
  * An invalid `cleanupPeriodDays` or `desktopSessionCleanupPeriodDays` value stays in the cached copy and is never applied.
* Claude Code applies nothing from a payload and leaves the cache unchanged when all three of these are true:

  * Every setting in the payload fails validation.
  * None of them falls back to a stricter value.
  * The payload holds a key other than those two retention keys.

  The startup notice, `/status`, and `claude doctor` then report the [failed load](/docs/en/errors#remote-managed-settings-failed-to-load) with the cause `no setting in the server response could be applied as written`, and that entry says which policy the session runs on. Clients that [enforce fail-closed startup](#enforce-fail-closed-startup) exit at startup instead. If startup stops with a message that your organization requires its settings `before a session can start`, see [Claude Code couldn't load your organization's settings](/docs/en/errors#couldnt-load-your-organizations-settings).
* The [security approval dialog](#security-approval-dialogs) evaluates the salvaged payload, so a stripped invalid entry is never presented for approval and never executes.
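
The three conditions for rejecting a whole payload can be sketched as one check. It assumes validation has already produced the set of invalid keys and the set that fell back to a stricter value; the `rejects_whole_payload` helper is hypothetical.

```python
RETENTION_KEYS = {"cleanupPeriodDays", "desktopSessionCleanupPeriodDays"}


def rejects_whole_payload(payload, invalid, fell_back):
    """Hypothetical helper: True if nothing applies and the cache is kept."""
    # Assumption: invalid and fell_back are key sets from earlier validation.
    keys = set(payload)
    all_invalid = keys <= invalid
    none_stricter = not fell_back
    has_other_key = bool(keys - RETENTION_KEYS)
    return all_invalid and none_stricter and has_other_key


print(rejects_whole_payload({"model": 42}, {"model"}, set()))  # True
print(rejects_whole_payload(
    {"cleanupPeriodDays": "soon"}, {"cleanupPeriodDays"}, set()
))  # False: only a retention key is present
```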

To debug delivery issues, run `claude --debug-file <path>` and search the log for `Remote settings`. Validate a payload change with `claude doctor` on a test machine before rolling it out to the organization.

### Enforce fail-closed startup

By default, if the remote settings fetch fails at startup, the CLI continues on unexpired cached settings, with [exceptions](#fetch-and-caching-behavior). The [values Claude Code withholds](#fetch-and-caching-behavior) stay withheld until a fetch succeeds.

If the fetch fails with expired or no cached settings, a developer on a saved Team or Enterprise claude.ai login [usually can't start a session](#fetch-and-caching-behavior). A session that does start can run without server-managed settings and still applies any [endpoint-managed settings](/docs/en/managed-settings#delivery-mechanisms) on the device. To stop clients from starting on cached or absent server-managed settings, set `forceRemoteSettingsRefresh: true` in endpoint-managed settings.

Clients signed in through a [Claude apps gateway](#platform-availability) wait for the startup fetch whether or not you set this, and handle a failed fetch as follows:

* If the gateway answers an attended interactive launch with a `401` and this setting is off, the gateway has ended that sign-in. Claude Code prints [`Cloud gateway session expired — run /login to reconnect.`](/docs/en/errors#cloud-gateway-session-expired) and opens the session signed out of the gateway until the user runs `/login`.
* If the fetch fails in any other way, or fails in any other kind of launch, the client exits with an error. `claude auth` subcommands are the exception.

When `forceRemoteSettingsRefresh` is active in a session that fetches server-managed settings, the CLI blocks at startup until it has fetched fresh remote settings. If the fetch fails, the CLI exits rather than proceeding without the policy. A session that [doesn't fetch server-managed settings](#platform-availability) starts without waiting.

To enable fail-closed startup, add the key to your managed settings configuration:

```json theme={null}
{
  "forceRemoteSettingsRefresh": true
}
```

You can also set this key in an [endpoint-managed](/docs/en/managed-settings#delivery-mechanisms) MDM profile or system `managed-settings.json` file to enforce fail-closed behavior on first launch, before any server payload has arrived. This flag is an exception to the [precedence rule](#settings-precedence) above: Claude Code honors it when any admin-controlled managed source sets it, even if a cached server-managed payload is also present. An MDM-delivered value therefore still takes effect when server-managed settings exist.

Claude Code reads a server-delivered value from the cached settings. To keep the setting active without relying on the cached copy, also set the key in an endpoint-managed source.
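
One way to picture this exception is that the flag is combined across sources with a logical OR instead of being read from a single winning source. This sketch models that rule; the function and the source labels are hypothetical.

```python
def force_refresh_active(admin_sources: dict[str, dict]) -> bool:
    """Return True if any admin-controlled source turns the flag on."""
    return any(
        settings.get("forceRemoteSettingsRefresh") is True
        for settings in admin_sources.values()
    )


# Hypothetical source labels. The cached server payload omits the key,
# but the MDM profile sets it, so the flag is active.
with_mdm = {
    "server_cache": {},
    "mdm_profile": {"forceRemoteSettingsRefresh": True},
}

# The key was delivered only by the server and the cached copy is gone,
# so no remaining source turns the flag on.
cache_missing = {"mdm_profile": {}}

print(force_refresh_active(with_mdm))  # True
print(force_refresh_active(cache_missing))  # False
```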

The settings fetch also sends a `Cache-Control: no-cache` header so intermediate HTTP proxies don't serve a stale response.

Before enabling this setting, ensure your network policies allow connectivity to `api.anthropic.com`. If that endpoint is unreachable, the CLI exits at startup and users cannot start Claude Code.

The `claude auth` subcommands, such as `claude auth login`, are exempt from this check and from the gateway startup exit, so users can re-authenticate when expired credentials cause the settings fetch to fail.
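
The startup rules in this section can be summarized as a decision function. It's a sketch of the documented behavior rather than the client's code: the function, its parameters, and the outcome strings are hypothetical, and `"default fallback"` stands for the cache-dependent behavior described at the start of the section.

```python
from typing import Optional


def startup_outcome(
    *,
    fetches_settings: bool,
    fetch_ok: bool,
    force_refresh: bool,
    gateway: bool = False,
    status: Optional[int] = None,
    attended_interactive: bool = True,
    auth_subcommand: bool = False,
) -> str:
    """Hypothetical summary of what happens at startup."""
    # Sessions that don't fetch, or whose fetch succeeds, start normally.
    if not fetches_settings or fetch_ok:
        return "start"
    # `claude auth` subcommands are exempt so users can re-authenticate.
    if auth_subcommand:
        return "start"
    if gateway:
        # A 401 on an attended interactive launch ends the gateway sign-in,
        # but only when forceRemoteSettingsRefresh is off.
        if status == 401 and attended_interactive and not force_refresh:
            return "start signed out of the gateway"
        return "exit"
    if force_refresh:
        return "exit"
    # Depends on whether cached settings exist and have expired.
    return "default fallback"
```

The `claude auth` check comes before both exit paths because the exemption covers the gateway exit and the `forceRemoteSettingsRefresh` exit alike.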

### Security approval dialogs

In an interactive session that can show the approval dialog, Claude Code v2.1.315 or later skips the dialog and applies delivered settings without asking when all of these conditions hold:

* Claude Code fetches the settings from `api.anthropic.com` with a Team or Enterprise claude.ai login saved by `/login` or `claude auth login`
* The [`forceLoginOrgUUID`](/docs/en/settings-reference#forceloginorguuid) setting in the machine's [MDM policy or managed settings file](/docs/en/managed-settings#which-managed-source-supplies-login-keys) is unset or includes the login's organization
* On v2.1.337 or later, if the machine doesn't set `forceLoginOrgUUID`, its [`allowedAdminConsoleOrgUUIDs`](/docs/en/settings-reference#allowedadminconsoleorguuids) setting is unset or includes the login's organization

In other interactive sessions that can show the dialog, Claude Code asks the user before it applies settings that need approval. That includes sessions that fetch the settings with an API key, the `CLAUDE_CODE_OAUTH_TOKEN` variable, or a [Claude apps gateway](/docs/en/claude-apps-gateway) sign-in. Where these docs say the dialog appears, they describe these sessions.
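
The skip conditions depend on the version and on which organization setting the machine defines, so a sketch can make their order clearer. The function and parameter names are hypothetical, `None` stands for an unset setting, and each setting is assumed to be available as a set of organization UUIDs.

```python
from typing import Optional


def skips_approval_dialog(
    version: tuple[int, int, int],
    saved_team_login: bool,
    org: str,
    force_login_orgs: Optional[set[str]] = None,
    allowed_console_orgs: Optional[set[str]] = None,
) -> bool:
    """Hypothetical check for an interactive session that can show the dialog.

    saved_team_login is True when the fetch goes to api.anthropic.com with a
    Team or Enterprise login saved by /login or `claude auth login`.
    """
    if version < (2, 1, 315) or not saved_team_login:
        return False
    # forceLoginOrgUUID, when set, decides on its own.
    if force_login_orgs is not None:
        return org in force_login_orgs
    # allowedAdminConsoleOrgUUIDs counts only on v2.1.337 or later.
    if version >= (2, 1, 337) and allowed_console_orgs is not None:
        return org in allowed_console_orgs
    return True
```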

In those sessions, settings such as these need the user's approval, and Claude Code exits if the user rejects them:

* **Shell command settings**: settings that execute shell commands, such as `apiKeyHelper`, `statusLine`, and `otelHeadersHelper`
* **Sandbox binary settings**: `sandbox.bwrapPath`, `sandbox.socatPath`, and `sandbox.ripgrep`, each of which points at an executable that Claude Code runs
* **Sandbox network and isolation settings**: [sandbox](/docs/en/sandboxing) settings that let the sandbox proxy read, reroute, or authenticate traffic, or that weaken the sandbox's isolation: `sandbox.network.tlsTerminate`, `sandbox.network.httpProxyPort`, `sandbox.network.socksProxyPort`, `sandbox.credentials`, `sandbox.allowAppleEvents`, `sandbox.allowNestedUserNamespaces`, `sandbox.allowNewRepositories`, `sandbox.enableWeakerNestedSandbox`, `sandbox.enableWeakerNetworkIsolation`, `sandbox.filesystem.disabled`, `sandbox.network.allowAllUnixSockets`, `sandbox.network.allowUnixSockets`, and `sandbox.network.allowMachLookup`. A `sandbox.credentials` block that contains only `deny` rules or `"preset": "standard"` doesn't need approval, since it restricts the sandbox without giving the proxy a credential
* **Custom environment variables**: delivered `env` variables that require the user's approval, such as proxy and base-URL variables; see [Environment variables and the approval dialog](#environment-variables-and-the-approval-dialog)
* **Hook configurations**: any hook definition

A managed CLAUDE.md delivered through the [`claudeMd`](/docs/en/settings-reference#claudemd) key doesn't require approval, because it's instruction text for Claude rather than a command Claude Code runs. Claude Code still checks [permissions](/docs/en/permissions) for the tools Claude uses while following those instructions. Before v2.1.260, a `claudeMd` value required approval too.
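
Before you publish a configuration, you might want to list the keys likely to prompt users. This sketch checks a payload against the keys named in this section only, which isn't an exhaustive list. The helper names are hypothetical. It flags keys by presence regardless of value, so it can over-report, for example for a restrict-only `sandbox.credentials` block, and it doesn't evaluate `env` variables.

```python
from collections.abc import Iterator

# Assumption: limited to the keys named in this section, plus `hooks`
# for hook definitions. The real set of keys may be larger.
LIKELY_NEEDS_APPROVAL = {
    "apiKeyHelper",
    "statusLine",
    "otelHeadersHelper",
    "hooks",
    "sandbox.bwrapPath",
    "sandbox.socatPath",
    "sandbox.ripgrep",
    "sandbox.network.tlsTerminate",
    "sandbox.network.httpProxyPort",
    "sandbox.network.socksProxyPort",
    "sandbox.credentials",
    "sandbox.allowAppleEvents",
    "sandbox.allowNestedUserNamespaces",
    "sandbox.allowNewRepositories",
    "sandbox.enableWeakerNestedSandbox",
    "sandbox.enableWeakerNetworkIsolation",
    "sandbox.filesystem.disabled",
    "sandbox.network.allowAllUnixSockets",
    "sandbox.network.allowUnixSockets",
    "sandbox.network.allowMachLookup",
}


def dotted_keys(settings: dict, prefix: str = "") -> Iterator[str]:
    """Yield every key path in the payload, such as 'sandbox.ripgrep'."""
    for key, value in settings.items():
        path = prefix + key
        yield path
        if isinstance(value, dict):
            yield from dotted_keys(value, path + ".")


def keys_to_review(settings: dict) -> list[str]:
    """Return the delivered keys that are likely to need approval."""
    return sorted(p for p in dotted_keys(settings) if p in LIKELY_NEEDS_APPROVAL)
```

A payload that contains only `claudeMd` produces an empty list, matching the rule for v2.1.260 and later.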

If you see `Your organization may apply global configuration to Claude Code`, keep working: it's a notice for Team and Enterprise users.

#### Approval memory

Claude Code records your approval in your configuration directory, `~/.claude` unless you set [`CLAUDE_CONFIG_DIR`](/docs/en/env-vars). What it records depends on the credential the settings fetch uses:

* **A claude.ai login saved by `/login` or `claude auth login`, or the [keyless Console sign-in](/docs/en/authentication#sign-in-without-an-api-key)**: one approval per organization, held by the account that approved most recently. In a session where Claude Code [asks for approval](#security-approval-dialogs), the dialog appears again when the settings that require approval change or another account signs in to that organization.
* **A [Claude apps gateway](/docs/en/claude-apps-gateway) sign-in**: one approval per gateway.

  The dialog appears again when the settings that require approval change, you sign in to a different gateway, or you accept a new certificate for the same gateway.

  Claude Code saves no approval for a loopback development gateway reached over plain HTTP, so the dialog appears again after each sign-in.
* **Any other credential**, such as an API key or `CLAUDE_CODE_OAUTH_TOKEN`: one approval for the delivered settings, kept with the cached copy of the settings in that configuration directory. Claude Code shows the dialog again when the settings that require approval change, and after you run `/logout` or `claude auth logout`, either of which deletes the cached copy.

An approval for `sandbox.credentials` or `sandbox.network.tlsTerminate` also covers the [`sandbox.network.allowedDomains`](/docs/en/settings-reference#sandbox-network-alloweddomains) entries in those same delivered settings, because both settings act on that allowlist. The dialog appears again when your administrator adds or removes one of those entries, even though `sandbox.network.allowedDomains` doesn't require approval on its own.
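
You can think of the allowlist as joining what the user approved only when one of those two settings is present. This sketch models that idea; the snapshot format and function names are hypothetical. It covers only a `credentials` block that needs approval; a block that contains only `deny` rules or `"preset": "standard"` doesn't need approval.

```python
def approval_snapshot(sandbox: dict) -> dict:
    """Hypothetical record of what an approval covers for these two settings."""
    network = sandbox.get("network", {})
    snapshot = {}
    if "credentials" in sandbox:
        snapshot["credentials"] = sandbox["credentials"]
    if "tlsTerminate" in network:
        snapshot["tlsTerminate"] = network["tlsTerminate"]
    # The allowlist is covered only when one of the settings above is present.
    # Adding or removing an entry brings the dialog back.
    if snapshot:
        snapshot["allowedDomains"] = frozenset(network.get("allowedDomains", []))
    return snapshot


def prompts_again(approved: dict, delivered: dict) -> bool:
    """Compare the approved and newly delivered sandbox blocks."""
    return approval_snapshot(approved) != approval_snapshot(delivered)
```

With neither setting present, both snapshots are empty, so editing `allowedDomains` alone doesn't bring the dialog back.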

#### When you can't answer the approval dialog

When you can't answer the dialog, what happens to settings that need approval depends on the situation. For example:

* **An interactive session that can't show the dialog**: Claude Code doesn't apply the delivered settings and keeps the last-approved settings. The dialog appears in the next session that can show it.
* **`claude install` or `claude update`**: Claude Code doesn't show the dialog during either command. The command runs with the last-approved settings, and the dialog appears in your next interactive session. If Claude Code waits for the settings fetch at startup, such as with [`forceRemoteSettingsRefresh`](#enforce-fail-closed-startup) set or on a [Claude apps gateway](/docs/en/claude-apps-gateway) deployment, it shows the dialog during the command instead, and an install run from a pipe fails; see [`Raw mode is not supported` during install](/docs/en/troubleshoot-install#raw-mode-is-not-supported-during-install). Before v2.1.246, Claude Code tried to show the dialog during these commands too.
* **A `claude plugin` command that prints to a terminal but can't read from the keyboard**: when Claude Code doesn't wait for the settings fetch at startup, the command doesn't apply the delivered settings. Without [cached settings](#fetch-and-caching-behavior), a command that changes your plugins or marketplaces [stops with an error](/docs/en/errors#managed-settings-need-your-approval). With cached settings, it runs with the last-approved settings. The dialog appears when you next run `claude` in a terminal.

  On Windows, the command can't read from the keyboard when you pipe or redirect its input. On macOS and Linux, it can't read from the keyboard when you pipe or redirect its input and it also can't open `/dev/tty`. If you pipe or redirect its output too, the command counts as a non-interactive run.
* **An error closes the dialog before you answer**: Claude Code doesn't apply the delivered settings and keeps the last-approved settings. It shows the dialog again in the next session that can show it.
* **A non-interactive run**, such as `claude -p`, an Agent SDK session, or a session in the VS Code extension's chat panel or the desktop app's Code tab: Claude Code can't show the dialog. Settings that would require approval usually apply for that run if a gateway sent them, or if the organization that sent them meets the [`forceLoginOrgUUID` and `allowedAdminConsoleOrgUUIDs` conditions](#security-approval-dialogs).

  Claude Code doesn't record the settings as approved. It usually doesn't [cache them](#fetch-and-caching-behavior), so the next run has to fetch them again.
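
The `claude plugin` case combines several conditions, so a sketch can help trace them. It assumes Claude Code doesn't wait for the settings fetch at startup and that the delivered settings need approval. The function, parameters, and outcome strings are hypothetical.

```python
def plugin_command_outcome(
    *,
    windows: bool,
    stdin_redirected: bool,
    stdout_redirected: bool,
    can_open_dev_tty: bool,
    has_cache: bool,
    changes_plugins: bool,
) -> str:
    """Hypothetical summary for a `claude plugin` command."""
    # On macOS and Linux, /dev/tty can still provide keyboard input.
    no_keyboard = stdin_redirected and (windows or not can_open_dev_tty)
    if not no_keyboard:
        return "keyboard available, this case doesn't apply"
    if stdout_redirected:
        return "non-interactive run"
    if has_cache:
        return "runs with last-approved settings"
    if changes_plugins:
        return "stops with an error"
    return "doesn't apply the delivered settings"
```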

#### Environment variables and the approval dialog

Claude Code applies some delivered `env` variables without showing the user the approval dialog, including:

* Feature and command toggles
* Model selection and behavior settings, such as `ANTHROPIC_MODEL`, `DISABLE_PROMPT_CACHING`, and `CLAUDE_CODE_EFFORT_LEVEL`
* Context window and compaction settings, such as `DISABLE_AUTO_COMPACT`, but not `CLAUDE_CODE_DISABLE_1M_CONTEXT`
* Terminal UI and accessibility options
* Numeric limits, budgets, and timeouts

Other delivered variables can require the user's approval before they take effect. For example, in sessions where Claude Code asks for approval, it asks about these variables at any non-empty value:

* A proxy or base-URL variable
* `OTEL_EXPORTER_OTLP_ENDPOINT`
* `CLAUDE_CODE_DISABLE_1M_CONTEXT`

When a delivered variable needs approval, the dialog names it, so the user sees exactly what the policy is asking to set.

Claude Code decides whether four privacy toggles need approval by the delivered value rather than by the variable name: `CLAUDE_CODE_DISABLE_NONESSENTIAL_TRAFFIC`, `DISABLE_ERROR_REPORTING`, `DISABLE_TELEMETRY`, and `DO_NOT_TRACK`. A truthy value such as `1` or `true` only turns tracking, reporting, or other nonessential traffic off, so Claude Code applies it without asking the user. For any other non-empty value, Claude Code shows the dialog.

Claude Code also decides whether [`API_FORCE_IDLE_TIMEOUT`](/docs/en/env-vars) needs approval by the delivered value: a truthy value only turns the [body idle timeout](/docs/en/network-config#streaming-idle-watchdogs) on, so Claude Code applies it without asking the user. For any other non-empty value, Claude Code shows the dialog. Before v2.1.248, any non-empty value triggered the dialog.

Whether [`ANTHROPIC_CUSTOM_HEADERS`](/docs/en/env-vars#variables) needs approval also depends on the delivered value. Headers that only tag requests, such as `Accept-Language`, apply without the dialog. A line requires approval when it names a credential, an org or tenant selector, a routing or host override, or an API-behavior header, such as `Authorization`, `X-Api-Key`, `Host`, `anthropic-beta`, or the `X-Amzn-Bedrock-*` headers. A line also requires approval when its name isn't a valid HTTP header token or its value contains a character an HTTP header can't carry. The check matches words inside the header name, so `X-Client-Version`, which contains `client` and `version`, requires approval too. Before v2.1.251, any `ANTHROPIC_CUSTOM_HEADERS` value applied without approval.

A falsy value such as `0` or `false` for [`ENABLE_BETA_TRACING_DETAILED`](/docs/en/env-vars#variables) or [`OTEL_LOG_RAW_API_BODIES`](/docs/en/env-vars#variables) applies without the dialog, because it only turns detailed tracing or raw API body capture off. Any other non-empty value for either variable requires approval.
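
The value-dependent toggles follow one pattern: each variable has a safe direction that applies without the dialog. This sketch captures that pattern for current versions. The function is hypothetical, and it covers only the `1`/`true` and `0`/`false` spellings given as examples in this section.

```python
from typing import Optional

# The spellings given as examples in this section.
TRUTHY = {"1", "true"}
FALSY = {"0", "false"}

# Maps each variable to the values that apply without the dialog.
SAFE_VALUES = {
    "CLAUDE_CODE_DISABLE_NONESSENTIAL_TRAFFIC": TRUTHY,
    "DISABLE_ERROR_REPORTING": TRUTHY,
    "DISABLE_TELEMETRY": TRUTHY,
    "DO_NOT_TRACK": TRUTHY,
    "API_FORCE_IDLE_TIMEOUT": TRUTHY,
    "ENABLE_BETA_TRACING_DETAILED": FALSY,
    "OTEL_LOG_RAW_API_BODIES": FALSY,
}


def toggle_needs_approval(name: str, value: str) -> Optional[bool]:
    """Return None for variables or spellings this sketch doesn't cover."""
    safe = SAFE_VALUES.get(name)
    if safe is None or (value != "" and value not in TRUTHY | FALSY):
        return None
    # Only a non-empty value outside the safe set triggers the dialog.
    return value != "" and value not in safe
```

For example, delivering `DISABLE_TELEMETRY=1` applies without the dialog, while `DISABLE_TELEMETRY=0` triggers it.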

## Platform availability

Server-managed settings require a connection to `api.anthropic.com`. Delivery also requires one of these credentials:

* A Team or Enterprise OAuth login
* An OAuth token supplied through `CLAUDE_CODE_OAUTH_TOKEN`
* A directly configured API key
* A `user_oauth` [Anthropic profile](/docs/en/authentication#anthropic-profiles-and-federation-credentials), unless the profile sets a `base_url` other than the Anthropic API. Requires Claude Code v2.1.257 or later.

Neither keys returned by an [`apiKeyHelper`](/docs/en/settings-reference#apikeyhelper) script nor [Workload Identity Federation](https://platform.claude.com/docs/en/manage-claude/workload-identity-federation) credentials trigger the settings fetch. If you set your provider or gateway in the Enterprise Admin Console, see [when console settings apply](https://claude.com/docs/third-party/claude-desktop/admin-console-claude-code#which-settings-take-priority).

A session receives the managed settings of the organization that owns the credential it authenticates with. An API key from the [Claude Console](https://platform.claude.com) belongs to the Console organization it was created in, which is separate from your claude.ai Team or Enterprise organization. Settings you configure in claude.ai Admin Settings therefore don't reach a session that authenticates with that key, such as a CI job that uses your company's Console API key. To apply them to that job, use one of these options:

* **OAuth token**: generate a token with [`claude setup-token`](/docs/en/authentication#generate-a-long-lived-token), authorize it for your Team or Enterprise organization, and set it as `CLAUDE_CODE_OAUTH_TOKEN` in the job's environment. Remove any credential that [takes precedence](/docs/en/authentication#authentication-precedence) over the token from that environment, such as `ANTHROPIC_API_KEY`. This option doesn't work for a job that runs with [`--bare`](/docs/en/headless#start-faster-with-bare-mode), because bare mode doesn't read `CLAUDE_CODE_OAUTH_TOKEN`.
* **Endpoint-managed settings**: deploy a [managed settings file](/docs/en/managed-settings#delivery-mechanisms) to the machine that runs the job.
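
For the OAuth token option, a CI wrapper might prepare the job's environment like this. The helper is hypothetical, and it removes only `ANTHROPIC_API_KEY`; extend the list with any other higher-precedence credential your environment sets.

```python
from collections.abc import Mapping

# Assumption: incomplete. Add other credentials that outrank the token.
OVERRIDING_CREDENTIALS = ("ANTHROPIC_API_KEY",)


def ci_environment(base: Mapping[str, str], oauth_token: str) -> dict[str, str]:
    """Return a copy of the environment that authenticates with the token."""
    env = {k: v for k, v in base.items() if k not in OVERRIDING_CREDENTIALS}
    env["CLAUDE_CODE_OAUTH_TOKEN"] = oauth_token
    return env
```

Pass the result as the `env` argument of `subprocess.run` when you launch `claude -p`, with `os.environ` as the base and the token read from your CI secret store.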

A session that uses an [organization service key](/docs/en/model-config#organization-model-restrictions), which isn't tied to a member, doesn't receive server-managed settings. For example, [Claude Tag sessions](/docs/en/managed-settings#where-and-when-a-policy-applies) in Slack channels don't receive them.

In a [Cowork](https://claude.com/docs/cowork/overview) session on the user's machine, Claude Code doesn't fetch server-managed settings from the claude.ai admin console. [Where and when a policy applies](/docs/en/managed-settings#where-and-when-a-policy-applies) covers which policy reaches local and remote Cowork sessions. claude.ai still applies your [`strictKnownMarketplaces`](/docs/en/settings-reference#strictknownmarketplaces) and [`blockedMarketplaces`](/docs/en/settings-reference#blockedmarketplaces) lists itself when a Cowork user adds a marketplace from a git repository on claude.ai or from Cowork's **Customize** or **Plugins** page. [How restrictions work](/docs/en/plugins/org#restrict-what-users-can-install) describes that check.

If you set [`browserExternalPageTools`](/docs/en/settings-reference#browserexternalpagetools) or [`disableBrowserExternalNavigation`](/docs/en/settings-reference#disablebrowserexternalnavigation) in server-managed settings, you also [restrict the desktop app's built-in browser in Cowork and chat](/docs/en/desktop#external-browsing-settings-also-apply-to-cowork-and-chat), because the desktop app reads these two keys itself.

If you export a `CLAUDE_CODE_USE_*` provider variable or a non-default `ANTHROPIC_BASE_URL` in your shell, Claude Code skips the settings fetch for your sessions. [`claude doctor` and `/status` report the skipped fetch and its cause](#verify-settings-delivery).

You can't clear the export with a server-managed `env` block, because the block arrives through the fetch that the export prevents. An [endpoint-managed settings](/docs/en/managed-settings#delivery-mechanisms) `env` block doesn't restore the fetch either: Claude Code checks eligibility before it applies managed `env` blocks, so the endpoint-managed value changes the session's provider selection but the fetch stays skipped.

To restore server-managed delivery, remove the export from your shell, or set the variable to `""` in your user settings `env` block, which applies before the eligibility check. To enforce policy without relying on users to change their shells, deliver the settings through the endpoint-managed channel instead.
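
The ordering matters here: the user settings `env` block applies before the eligibility check, and managed `env` blocks apply after it. This sketch shows that order. The function is hypothetical, the provider list comes from [Security considerations](#security-considerations), and the default base URL is `https://api.anthropic.com`.

```python
PROVIDER_VARS = (
    "CLAUDE_CODE_USE_BEDROCK",
    "CLAUDE_CODE_USE_MANTLE",
    "CLAUDE_CODE_USE_VERTEX",
    "CLAUDE_CODE_USE_FOUNDRY",
    "CLAUDE_CODE_USE_ANTHROPIC_AWS",
)
DEFAULT_BASE_URL = "https://api.anthropic.com"


def fetch_skip_causes(shell_env: dict, user_settings_env: dict) -> list[str]:
    """Return the variables that would cause the fetch to be skipped.

    Managed env blocks are not a parameter because they apply after the check.
    """
    # User settings override the shell, so "" clears an exported value.
    env = {**shell_env, **user_settings_env}
    # An exported provider variable skips the fetch unless "" clears it.
    causes = [name for name in PROVIDER_VARS if env.get(name)]
    base_url = env.get("ANTHROPIC_BASE_URL", "")
    if base_url and base_url.rstrip("/") != DEFAULT_BASE_URL:
        causes.append("ANTHROPIC_BASE_URL")
    return causes


shell = {"CLAUDE_CODE_USE_BEDROCK": "1"}
print(fetch_skip_causes(shell, {}))  # ['CLAUDE_CODE_USE_BEDROCK']
print(fetch_skip_causes(shell, {"CLAUDE_CODE_USE_BEDROCK": ""}))  # []
```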

For Amazon Bedrock, Google Cloud's Agent Platform, Microsoft Foundry, and [Claude Platform on AWS](/docs/en/claude-platform-on-aws) deployments, a self-hosted [Claude apps gateway](/docs/en/claude-apps-gateway) provides equivalent remote delivery of managed settings. Clients signed in to the gateway fetch managed settings from it instead of from `api.anthropic.com`. Failure handling differs at startup: a gateway client that can't reach the gateway exits with an error instead of falling back to cached settings. The hourly background refresh is fail-open on both channels.

## Audit logging

Audit log events for settings changes are available through the compliance API or audit log export. Contact your Anthropic account team for access.

Audit events include the type of action performed, the account and device that performed the action, and references to the previous and new values.

## Security considerations

Server-managed settings provide centralized policy enforcement, but they operate as a client-side control, not a security boundary. On unmanaged devices, a user doesn't need admin or sudo access to bypass them.

| Scenario | Behavior |
| :- | :- |
| User edits the cached settings file | A tampered file can apply at startup, except for the [values Claude Code withholds](#fetch-and-caching-behavior) until the server confirms the payload |
| User deletes the cached settings file | [First-launch behavior](#fetch-and-caching-behavior) occurs |
| User runs a modified Claude Code binary | A user who can run a modified client can bypass any client-side control |
| User runs an older Claude Code version | Versions that predate server-managed settings don't fetch or apply them |
| API is unavailable | Unexpired cached settings apply, with [exceptions](#fetch-and-caching-behavior). With expired or missing cached settings, a session on a saved Team or Enterprise claude.ai login [usually can't start](#fetch-and-caching-behavior). A session that does start can run without server-managed settings until a fetch succeeds. With `forceRemoteSettingsRefresh: true` or a [Claude apps gateway](#platform-availability) sign-in, the CLI exits at startup even with a cached copy, except for [`claude auth` subcommands](#enforce-fail-closed-startup) |
| User authenticates with a different organization | Settings are not delivered for accounts outside the managed organization, including a session that authenticates with a [Console API key](#platform-availability) |
| User works in a repository whose `.claude/settings.json` sets `ANTHROPIC_API_KEY` in its `env` block to an API key from a [Console organization](#platform-availability) | The session can stop applying the server-managed settings it had, because the key doesn't receive your organization's settings. To have Claude Code refuse sessions that use `ANTHROPIC_API_KEY` when they start, deploy `forceLoginOrgUUID` or `forceLoginMethod` through device management as [Restrict login to your organization](/docs/en/authentication#restrict-login-to-your-organization) describes |
| User configures a [third-party model provider](#platform-availability) | Server-managed settings are bypassed. This includes setting `CLAUDE_CODE_USE_BEDROCK`, `CLAUDE_CODE_USE_MANTLE`, `CLAUDE_CODE_USE_VERTEX`, `CLAUDE_CODE_USE_FOUNDRY`, `CLAUDE_CODE_USE_ANTHROPIC_AWS`, or a non-default `ANTHROPIC_BASE_URL` |
| Network traffic is intercepted or redirected | Disabled TLS validation or intercepted traffic can alter the settings the client receives |

To log edits to local settings files, including `managed-settings.json`, use [`ConfigChange` hooks](/docs/en/hooks#configchange). Claude Code doesn't run them when server-managed settings arrive or refresh, or when an MDM profile or registry policy changes, and a hook can't block a `policy_settings` change.
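
A `ConfigChange` command hook could run a script like this minimal sketch, which appends each event to a log file. It relies on hooks receiving their input as JSON on stdin and stores the whole object without assuming specific fields. The function name, record format, and log path argument are illustrative.

```python
import json
import sys
from datetime import datetime, timezone
from typing import TextIO


def log_config_change(stream: TextIO, log_path: str) -> None:
    """Append the hook input, with a timestamp, as one JSON line."""
    # Illustrative record format: the raw event plus the time it was logged.
    record = {
        "logged_at": datetime.now(timezone.utc).isoformat(),
        "event": json.load(stream),
    }
    with open(log_path, "a", encoding="utf-8") as log:
        log.write(json.dumps(record) + "\n")


if __name__ == "__main__" and len(sys.argv) > 1:
    # The hook command passes the log path as the first argument.
    log_config_change(sys.stdin, sys.argv[1])
```

A user on an unmanaged device can edit a local log file, so treat it as a diagnostic record rather than a tamper-proof audit trail.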

To restrict which organizations your users can access with credentials the client supplies, see [Enforce network-level access control with Tenant Restrictions](https://support.claude.com/en/articles/13198485-enforce-network-level-access-control-with-tenant-restrictions) in the Claude Help Center. For stronger enforcement guarantees, use [endpoint-managed settings](/docs/en/managed-settings#delivery-mechanisms) on devices enrolled in an MDM solution.

> [!WARNING]
>
> When you remove a secret from a server-managed configuration, the secret stays in that configuration's earlier versions. Rotate it as well.

## See also

Related pages for managing Claude Code configuration:

* [All settings](/docs/en/settings-reference): every settings key
* [Endpoint-managed settings](/docs/en/managed-settings#delivery-mechanisms): managed settings deployed to devices by IT
* [Authentication](/docs/en/authentication): set up user access to Claude Code
* [Security](/docs/en/security): security safeguards and best practices