# Settings files and precedence
Source: https://code.claude.com/docs/en/settings

Change Claude Code settings, pick the scope a key belongs in, verify the change, and learn which value Claude Code uses when a key is set in several places.

Settings are the JSON keys that change how Claude Code behaves: which model it starts with, what it can run without asking, which files it can't read, how it looks in your terminal, and what your organization enforces.

> [!TIP]
>
> To look up a specific key, go to [All settings](/docs/en/settings-reference), which lists every key with the file you set it in, its default, and an example.

Claude Code reads settings from JSON settings files such as `~/.claude/settings.json`. It looks for them in a few locations, and [the file it reads a setting from decides who the setting applies to](#settings-files-and-who-they-affect). This page covers those files: which one to put a setting in, how to change a setting and confirm it applied, and which value Claude Code uses when the same key is set in more than one file. [Configure permissions](/docs/en/permissions) covers what Claude Code can run without asking and how to write `allow`, `ask`, and `deny` rules.

> [!NOTE]
>
> This page covers Claude Code running on your machine: the terminal, the [VS Code](/docs/en/vs-code) and [JetBrains](/docs/en/jetbrains) extensions, and the [desktop app](/docs/en/desktop), which all read the same settings files. A [cloud session](/docs/en/claude-code-on-the-web) runs on a different machine and reads only some of them; see [Settings in cloud sessions](#settings-in-cloud-sessions).

## Settings files and who they affect

Claude Code reads settings from four files, and an organization can also deliver managed settings from the claude.ai console. Each source has a scope: the set of people and projects a setting saved in it applies to, whether that's only you, everyone in a project, or everyone in your organization.

| Scope | File | Who it affects | Use it for |
| :- | :- | :- | :- |
| User | `~/.claude/settings.json` | You, in every project on this machine | Personal preferences: theme, editor mode, default model, your own permission rules |
| Shared project | `.claude/settings.json` | Everyone working in the folder that contains it. In a git repository, commit it so teammates get it | Team permissions, hooks, plugins, and the environment variables the project needs |
| Project local | `.claude/settings.local.json` | You, in this one project only. Claude Code keeps it out of git when it creates the file; if you create it by hand, add it to `.gitignore` yourself | Personal overrides for one project, and testing before you share |
| Managed | `managed-settings.json` and other [managed sources](/docs/en/managed-settings#delivery-mechanisms) | Everyone your organization deploys it to; [Settings precedence](#settings-precedence) says what can override it | Security policy and compliance requirements |

In the File column, `~/.claude` is the `.claude` folder in your home directory, and a bare `.claude` is the `.claude` folder inside your project.

### Compare the scope of each settings file

Suppose you have three projects on your machine, `website/`, `api/`, and `acme-app/`, a teammate has their own clone of `acme-app/`, and you start a [cloud session](#settings-in-cloud-sessions) on `acme-app/`.

Each settings file reaches a different set of those folders when you start Claude Code from them:

* **`~/.claude/settings.json`**: every project on your machine, and nothing on your teammate's or in the cloud session
* **`acme-app/.claude/settings.json`**: your `acme-app/`. It reaches your teammate's clone and the cloud session only if you commit the file to version control; until you do, it's a file on your disk like any other and nobody else has it
* **`acme-app/.claude/settings.local.json`**: your `acme-app/` only. Claude Code adds it to your global git excludes the first time it writes the file, so it stays out of your commits; if you create the file by hand, [add it to `.gitignore` yourself](#keep-personal-settings-out-of-a-repository)
* **Managed settings**, whether a `managed-settings.json` file, an MDM policy, or [server-managed settings](/docs/en/server-managed-settings) from the claude.ai console: every project on every machine your organization deploys them to, or that you sign in to with your organization account. Only server-managed settings reach the cloud session

### Find or create your settings files

Installing Claude Code doesn't create any settings file. If your machine or project already has one, it came from one of these sources:

* **Managed**: your organization deploys it. You don't create or edit it.
* **Shared project**: a project that already uses Claude Code may have one committed. If not, create it at `.claude/settings.json` in the project folder.
* **User** and **Project local**: create them yourself, or let Claude Code create them. It writes `~/.claude/settings.json` when you save a user setting, such as the theme. It writes `.claude/settings.local.json` when you give a standing approval on a permission prompt, such as "Yes, and don't ask again" for a Bash command.

> [!NOTE]
>
> On Windows, `~/.claude` means `%USERPROFILE%\.claude`. To keep the home-directory files somewhere else, set [`CLAUDE_CONFIG_DIR`](/docs/en/env-vars); Claude Code then stores your settings, session history, and plugins there instead.

Claude Code also keeps a fifth file, [`~/.claude.json`](/docs/en/claude-directory#ce-claude-json), that it writes for itself; you don't need to edit it. It holds your account details, [MCP server](/docs/en/mcp) configurations, per-project state such as trust decisions, and the [global config keys](/docs/en/settings-reference#global-config-settings) that `/config` writes for you.
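
To see which of the user, shared project, and project local files you already have, you can check their paths directly. This is a minimal sketch: `list_settings_files` is a hypothetical helper, and it assumes the user file keeps the name `settings.json` when `CLAUDE_CONFIG_DIR` is set.

```bash
# Hypothetical helper: report which file-based settings exist for a project folder.
list_settings_files() {
  local project="${1:-$PWD}" f
  # Assumption: CLAUDE_CONFIG_DIR replaces ~/.claude and the file name stays the same.
  local user_dir="${CLAUDE_CONFIG_DIR:-$HOME/.claude}"
  for f in "$user_dir/settings.json" \
           "$project/.claude/settings.json" \
           "$project/.claude/settings.local.json"; do
    if [ -f "$f" ]; then echo "found: $f"; else echo "missing: $f"; fi
  done
}

list_settings_files
```

Run it from the repository root, since the local file can live there rather than in a subdirectory. It doesn't check managed sources.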

### Share settings with your team

Commit `.claude/settings.json` so everyone who clones the repository gets the same permissions, hooks, and plugin settings. Each teammate can still override it for themselves in their own `.claude/settings.local.json`, so personal exceptions don't need a commit. For a complete team file, see [a team's shared settings](/docs/en/settings-example#a-teams-shared-settings).
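
As a starting point, the sketch below creates a small shared file ready to commit. The helper name `init_shared_settings` is hypothetical, and the two rules assume an npm project with a `.env` file; swap in your own.

```bash
# Hypothetical helper: write a minimal shared settings file without overwriting one.
init_shared_settings() {
  local file="$1/.claude/settings.json"
  if [ -e "$file" ]; then
    echo "already exists: $file" >&2
    return 1
  fi
  mkdir -p "$1/.claude"
  # Assumption: the project has an npm "lint" script and a .env file to protect.
  cat > "$file" <<'EOF'
{
  "permissions": {
    "allow": ["Bash(npm run lint)"],
    "deny": ["Read(./.env)"]
  }
}
EOF
}

# Usage, from the repository root:
#   init_shared_settings . && git add .claude/settings.json && git commit -m "Share Claude Code settings"
```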

Some of what you commit waits until each teammate [trusts the folder](/docs/en/permissions#project-allow-rules-and-workspace-trust), and a few keys never take effect from a repository file; [Troubleshoot a setting that doesn't apply](#common-cases) covers both.

### Keep personal settings out of a repository

To change a setting for yourself in one project, save it in `.claude/settings.local.json` inside the project. Claude Code applies that file over the committed `.claude/settings.json`, so if the committed file sets `"model": "claude-sonnet-5"` and you want Opus, put `"model": "claude-opus-5-5"` in your local file and only your sessions change.
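
Done by hand, that override could look like the sketch below. `use_opus_locally` is a hypothetical helper, and it assumes the project has no local file yet; if one exists, add the key in your editor instead.

```bash
# Hypothetical helper: create the local override and keep it out of git.
use_opus_locally() {
  local dir="$1" entry=".claude/settings.local.json"
  # Assumption: no local file exists yet, so nothing is overwritten.
  if [ -e "$dir/$entry" ]; then
    echo "already exists: $dir/$entry" >&2
    return 1
  fi
  mkdir -p "$dir/.claude"
  printf '{\n  "model": "claude-opus-5-5"\n}\n' > "$dir/$entry"
  # The leading newline guards against a .gitignore with no trailing newline.
  grep -qxF "$entry" "$dir/.gitignore" 2>/dev/null ||
    printf '\n%s\n' "$entry" >> "$dir/.gitignore"
}

# Usage, from the repository root:
#   use_opus_locally .
```

The `.gitignore` step is there because you, not Claude Code, created `.claude/settings.local.json`.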

Claude Code also writes to this file, keeps it out of your commits, and applies its allow rules without the trust step:

* **Claude Code writes it too.** When Claude asks permission to run a Bash command and you choose "Yes, and don't ask again", Claude Code saves that [permission approval](/docs/en/permissions#permission-system) here as an `allow` rule.
* **You don't need to gitignore it yourself, unless you created it by hand.** The first time Claude Code writes the file in a git repository that doesn't already ignore it, it adds `**/.claude/settings.local.json` to your global git excludes file, so the file stays out of your commits in every repository. That file is `core.excludesFile` when your global git config sets it to an absolute or `~`-prefixed path; otherwise it's `$XDG_CONFIG_HOME/git/ignore`, or `~/.config/git/ignore` when `XDG_CONFIG_HOME` is unset. If you created the file by hand and Claude Code hasn't written to it yet, add it to `.gitignore` yourself.
* **Its allow rules don't wait for trust while the file stays untracked.** Because the file is yours and not the repository's, Claude Code applies its `allow` rules without the [workspace trust](/docs/en/permissions#project-allow-rules-and-workspace-trust) step it requires for the committed file. If the file is tracked by git, the trust step applies to it too; see [When your local settings file needs trust](/docs/en/permissions#when-your-local-settings-file-needs-trust).
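
The rule for choosing the global excludes file can be sketched as a short function, which also tells you where to look for the added entry. `global_excludes_file` is a hypothetical name, and the sketch assumes a `~`-prefixed path has the form `~/path`.

```bash
# Hypothetical helper: map a core.excludesFile value to the excludes file path.
global_excludes_file() {
  case "$1" in
    /*)    echo "$1" ;;            # absolute path: use it as is
    "~/"*) echo "$HOME/${1#??}" ;; # assumption: only the ~/path form is expanded
    # Anything else falls back to the XDG location (":-" also covers an empty value).
    *)     echo "${XDG_CONFIG_HOME:-$HOME/.config}/git/ignore" ;;
  esac
}

global_excludes_file "$(git config --global --get core.excludesFile 2>/dev/null)"
```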

#### Where Claude Code keeps the local file in a git repository

If you start Claude Code in a subdirectory of a git repository, it reads and writes `.claude/settings.local.json` at the repository root, so an `allow` rule you save with "Yes, and don't ask again" applies across the whole repository. In a [worktree](/docs/en/worktrees), it uses the file at the main checkout's root.

Two rules qualify the root location:

* **The file sometimes stays next to `.claude/settings.json` instead**: this happens outside a git repository, when the repository root is your home directory, on Windows, or when the repository root or its `.git` or `.claude` entry isn't owned by your user.
* **Paths in the file don't anchor at the repository root**: a permission rule path that starts with `/`, or a relative sandbox path, [anchors at the session's primary working directory](/docs/en/permissions#read-and-edit) instead.
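
The placement rule reduces to one condition, modeled below. This is a simplified sketch, not Claude Code's implementation: the function, its arguments, and the example paths are hypothetical, and you supply the facts it would otherwise have to detect.

```bash
# Hypothetical model of where settings.local.json lives.
# $1: primary working directory
# $2: repository root (main checkout root in a worktree), empty outside git
# $3: "yes" on Windows
# $4: "yes" if you own the root and its .git and .claude entries
local_settings_path() {
  local workdir="$1" root="$2" windows="$3" owned="$4"
  if [ -z "$root" ] || [ "$root" = "$HOME" ] ||
     [ "$windows" = yes ] || [ "$owned" != yes ]; then
    echo "$workdir/.claude/settings.local.json" # stays next to settings.json
  else
    echo "$root/.claude/settings.local.json"    # lives at the repository root
  fi
}

local_settings_path /src/app/web /src/app no yes  # /src/app/.claude/settings.local.json
local_settings_path /src/app/web /src/app yes yes # /src/app/web/.claude/settings.local.json
```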

If you can't find a permission rule in the file at the repository root, check for a second `.claude/settings.local.json` in the directory where you started Claude Code. Versions before v2.1.211 saved the file there, and its rules can still apply. For most single-value keys that both files set, such as `model`, the root file's value applies.
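
One way to search both locations at once is a plain text match, as in this sketch. `find_local_rule` is a hypothetical helper, the rule shown is only an example, and it assumes the rule appears in the file exactly as you type it.

```bash
# Hypothetical helper: print each local settings file that contains a rule string.
find_local_rule() {
  local rule="$1" dir
  shift
  for dir in "$@"; do
    # Assumption: a fixed-string match is enough; this doesn't parse the JSON.
    grep -lF -- "$rule" "$dir/.claude/settings.local.json" 2>/dev/null || true
  done | sort -u # drop the duplicate when both directories are the same
}

# Check the repository root and the current directory.
find_local_rule 'Bash(npm run lint)' "$(git rev-parse --show-toplevel 2>/dev/null)" "$PWD"
```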

The Agent SDK's [`resolveSettings()`](/docs/en/agent-sdk/typescript#resolvesettings) helper reads the file from the starting directory.

Claude Code reads the shared `.claude/settings.json` from the session's [primary working directory](/docs/en/permissions#working-directories), so to use a file committed at the repository root, start Claude Code there. After you [move the session with `/cd`](/docs/en/permissions#move-the-session-to-another-directory), Claude Code reads both project files from the new directory instead, placing the local file by the same rules. Reading them from the directory you moved to requires Claude Code v2.1.246 or later. For a worktree session that you start from the desktop app, see [What worktrees share with the main checkout](/docs/en/worktrees#what-worktrees-share-with-the-main-checkout).
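
If you often work in a subdirectory, a small wrapper can start Claude Code at the root for you. This is a sketch with a hypothetical name, `claude_at_root`, and it assumes the shared file is committed at the top level of the current checkout.

```bash
# Hypothetical wrapper: start Claude Code at the top of the current git checkout.
# The parentheses run the body in a subshell, so your own directory doesn't change.
claude_at_root() (
  # Assumption: .claude/settings.json is committed at this top-level directory.
  root="$(git rev-parse --show-toplevel)" || exit 1
  cd "$root" && claude "$@"
)
```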

### Check what your organization enforces

If your organization manages Claude Code, some settings are decided for you and nothing you put in your own files changes them. To see which, run `/status`: the `Setting sources` line names the managed source that applies to you. [What a developer can change](/docs/en/managed-settings#what-a-developer-can-change) covers local admin rights and tools other than Claude Code.

Managed settings reach you through the [delivery mechanisms](/docs/en/managed-settings#delivery-mechanisms) on the managed settings page, most commonly:

* [Server-managed settings](/docs/en/server-managed-settings), which Claude Code fetches from the claude.ai admin console or a self-hosted [Claude apps gateway](/docs/en/claude-apps-gateway)
* MDM or OS-level policies, and `managed-settings.json` files in a system directory
* An embedding host such as Claude Desktop, through the SDK `managedSettings` option; see [Control policy from an embedding host](/docs/en/managed-settings#parent-settings-from-embedding-hosts)

In a [Cowork](https://claude.com/docs/cowork/overview) session that runs on your machine in the Claude Desktop app, Claude Code doesn't fetch server-managed settings from the claude.ai admin console, and it reads policy deployed to your device unless your organization's Claude Desktop configuration sets `requireCoworkFullVmSandbox`. [Where and when a policy applies](/docs/en/managed-settings#where-and-when-a-policy-applies) covers Cowork and cloud sessions.

If you're the administrator, [Set up Claude Code for your organization](/docs/en/admin-setup) walks through choosing what to enforce, and [Deploy managed settings](/docs/en/managed-settings) covers delivery and how to confirm a policy is in force. If the managed settings editor in the claude.ai admin console shows a warning, see [Configure server-managed settings](/docs/en/server-managed-settings#configure-server-managed-settings).

## Change a setting

You can change a setting from the `/config` menu, by editing a settings file, or for one session from the command line.

Claude Code's system prompt isn't published. To give Claude standing instructions, use [`CLAUDE.md` files](/docs/en/memory) or the `--append-system-prompt` flag.

### Use the /config menu

Run `/config` inside Claude Code and open the **Config** tab. It lists a short set of personal options such as theme, editor mode, and verbose output, not every settings key. Select an option to change it; Claude Code saves it for you:

* **Most options**: `~/.claude/settings.json`
* **Output style**: `.claude/settings.local.json`
* **The [global config options](/docs/en/settings-reference#global-config-settings)**: `~/.claude.json`

To set one option without the menu, pass `key=value`, such as `/config verbose=true`.

> [!NOTE]
>
> `/config` is part of the terminal interface. The [VS Code](/docs/en/vs-code) chat panel and the [desktop app](/docs/en/desktop) don't open it; change settings there by editing a settings file or through those apps' own settings.

### Edit a settings file

Open the settings file for the scope you want in your editor and add or change a key. Settings files are strict JSON: a `//` comment or a trailing comma is a syntax error, and Claude Code reports the file as a [Settings Error](#fix-a-broken-settings-file) at the next start. For example, to let Claude Code run your lint and test commands without asking and stop it reading `.env` files, add this to `~/.claude/settings.json`:

```json ~/.claude/settings.json
{
  "$schema": "https://json.schemastore.org/claude-code-settings.json",
  "permissions": {
    "allow": [
      "Bash(npm run lint)",
      "Bash(npm run test *)"
    ],
    "deny": [
      "Read(./.env)",
      "Read(./.env.*)"
    ]
  }
}
```

Each entry under `permissions` is a rule that names a tool and what it may do; [Configure permissions](/docs/en/permissions) explains the syntax. The `$schema` line points to the [published JSON schema](https://json.schemastore.org/claude-code-settings.json) for Claude Code settings, which gives you autocomplete and inline validation in VS Code, Cursor, and any other editor that supports JSON schema. The schema can lag behind the newest CLI releases, so a validation warning on a recently documented key doesn't mean your configuration is invalid.

After you save, run `/status` inside Claude Code to confirm the file loaded; [Confirm what loaded](#check-what-loaded) says what the `Setting sources` line shows and how a broken file is reported.
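
You can also catch a stray comment or trailing comma before you start a session by running the file through a JSON parser. This sketch assumes `python3` is installed and uses its `json.tool` module; `check_json` is a hypothetical helper.

```bash
# Hypothetical helper: report whether a file parses as JSON.
check_json() {
  # Assumption: python3 is on PATH. Parse errors go to stderr.
  if python3 -m json.tool "$1" > /dev/null; then
    echo "valid JSON: $1"
  else
    echo "invalid JSON: $1"
    return 1
  fi
}

# Usage:
#   check_json ~/.claude/settings.json
```

This checks syntax only. A file that parses can still hold a value the settings schema rejects.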

For a complete personal file, team file, and organization file, each shown with a comment on every key it sets, see the [example settings files](/docs/en/settings-example).

### Change a setting for one session

To try a value without saving it, set it when you start Claude Code. You have three ways to do it:

* **`--settings`**: pass keys as inline JSON or as a path to a JSON file. Claude Code applies them above your user, project, and local files and below managed settings. With `--settings`, you can't set [`Managed` or `Global config`](/docs/en/settings-reference#scopes) keys or some user settings keys, such as [`prependPlugins`](/docs/en/settings-reference#prependplugins).
* **A flag for that key**: some keys have their own flag, such as `--model` for `model` and `--effort` for `effortLevel` and `modelSettings`.
* **An environment variable**: export the key's paired variable before you run `claude`, such as `ANTHROPIC_MODEL` for `model`.

Commands you run inside a session mostly save your choice: when you change a setting in `/config`, Claude Code writes it to your settings files, and `/model` saves the value as your default for new sessions.

To switch the model for this session only, run `/model` and press `s` on the model's row. To check which `/effort` choices Claude Code saves as your default, see [Adjust effort level](/docs/en/model-config#adjust-effort-level).

This example uses the `--settings` flag to start one session on Opus without changing your default:

```bash
claude --settings '{"model": "claude-opus-5-5"}'
```
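
The other session-only routes can be wrapped as shell functions. In this sketch, the function names and the `./opus.json` file are hypothetical.

```bash
# Hypothetical shortcuts; none of them writes to a settings file.

# The key's own flag.
opus_with_flag() { claude --model claude-opus-5-5 "$@"; }

# The paired variable, set for this one command instead of exported to the shell.
opus_with_env() { ANTHROPIC_MODEL=claude-opus-5-5 claude "$@"; }

# A file path. Assumption: ./opus.json contains {"model": "claude-opus-5-5"}.
opus_with_file() { claude --settings ./opus.json "$@"; }
```

Setting the variable in front of the command keeps it from carrying over to later sessions started from the same shell, which an `export` would do.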

### When edits take effect

Claude Code watches your settings files and reloads them when they change, so it applies most edits to the running session without a restart, including edits to `permissions`, `hooks`, and credential helpers such as `apiKeyHelper`. Claude Code also loads a settings file you create mid-session if its folder existed when the session started. For the project's `.claude/` folder, it loads the file even when you create the folder in the same session.

The reload covers user, project, local, and managed settings. Claude Code runs the [`ConfigChange` hook](/docs/en/hooks#configchange) for direct edits to settings files, but not for managed settings that arrive from MDM or the claude.ai console. Those reach a running session on a schedule rather than on save; the [delivery table](/docs/en/managed-settings#choose-a-delivery-mechanism) gives the schedule for each source.

Claude Code reads some keys only once, at session start, so an edit to one of them doesn't reach the running session. Admin-side keys that also wait for a restart, such as `requiredMinimumVersion`, are listed under [where and when a policy applies](/docs/en/managed-settings#where-and-when-a-policy-applies). These are the startup-only keys you're most likely to edit mid-session:

* [`model`](/docs/en/settings-reference#model): use [`/model`](/docs/en/model-config#setting-your-model) to switch mid-session. Each model has its own prompt cache, so the first request after a switch re-reads the whole conversation uncached; see [Switching models](/docs/en/prompt-caching#switching-models)
* [`effortLevel`](/docs/en/settings-reference#effortlevel) and [`modelSettings`](/docs/en/settings-reference#modelsettings): use [`/effort`](/docs/en/model-config#adjust-effort-level) to change effort mid-session

If you remove [`permissions.blockReadsOutsideWorkingDirectories`](/docs/en/settings-reference#permissions-blockreadsoutsideworkingdirectories) mid-session, the file tools keep the block in the running session. To lift it, remove the key from every settings file that sets it, then restart each running session.

### Confirm what loaded

Run `/status` inside Claude Code to see which settings sources are active. The **Status** tab includes a `Setting sources` line that lists the sources in use, such as `User settings` or `Project local settings`, and skips empty files. Settings you pass with the `--settings` flag show as `Command line arguments`.

When [managed settings](/docs/en/admin-setup#decide-how-settings-reach-devices) are in effect, the managed settings entry shows in parentheses how they reached your machine.

To list settings entries Claude Code rejected, run [`claude doctor`](/docs/en/debug-your-config).

### Fix a broken settings file

Claude Code reports broken JSON and some invalid values at the start of an interactive session:

* **Settings Error**: a user, project, or local file has invalid JSON or a value the schema rejects. Claude Code shows a dialog that lets you fix the file with Claude's help, exit, or continue without the broken settings.
* **Settings Warning**: only individual entries fail, such as a malformed permission rule or an unknown hook event name. Claude Code skips those values and keeps the rest of the file in effect.
* **Managed settings**: Claude Code keeps enforcing the rest of the file. [Invalid entries in managed settings](/docs/en/managed-settings#invalid-entries-in-managed-settings) says what it drops and which keys fall back to a stricter value until you fix them. For a managed settings document that isn't valid JSON, see [Managed settings document could not be parsed](/docs/en/errors#managed-settings-document-could-not-be-parsed).
* **Configuration error**: [`~/.claude.json`](/docs/en/claude-directory#ce-claude-json) can't be parsed. Claude Code copies the broken file to `~/.claude/backups/.claude.json.corrupted.<timestamp>`.

  * **Interactive session**: Claude Code asks whether to exit and fix the file, reset to the default configuration, or restore a backup if it finds a usable one.
  * **`claude -p`**: Claude Code [exits by default](/docs/en/errors#configuration-error-in-claude-json).
  * **Blank file with no backup to restore**: Claude Code starts with default settings.

  To restore an earlier copy, see [Configuration error in \~/.claude.json](/docs/en/errors#configuration-error-in-claude-json).

After you continue, run `/status` to see the affected files and `claude doctor` for the details of each error.
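
The copies of a broken `~/.claude.json` have names that start with a dot, so a plain `ls` hides them. This sketch lists them; `list_corrupted_copies` is a hypothetical helper, and it assumes the default `~/.claude/backups` location.

```bash
# Hypothetical helper: list saved copies of a broken ~/.claude.json.
list_corrupted_copies() {
  # Assumption: the default backups folder, unless you pass another one.
  local dir="${1:-$HOME/.claude/backups}" f
  for f in "$dir"/.claude.json.corrupted.*; do
    # With no match the glob stays literal, so check that the file exists.
    if [ -f "$f" ]; then echo "$f"; fi
  done
}

list_corrupted_copies
```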

#### Broken settings in a `-p` run

A `-p` run shows no dialog. Unless [a managed settings document can't be parsed](/docs/en/errors#managed-settings-document-could-not-be-parsed), Claude Code skips a broken user, project, or local file or its broken values and continues with the rest.

With the default `text` [output format](/docs/en/headless#get-structured-output), stderr lists what didn't load or was skipped:

```text
These settings did not load, so nothing in them is in effect, including hooks, permission rules and sandbox settings, though environment variables they already set can stay:
  /home/you/.claude/settings.json (cleanupPeriodDays): Expected number, but received string
These settings entries were skipped; the rest of each source is in effect:
  /home/you/app/.claude/settings.json (permissions.allow): Invalid permission rule "Bash(ls) x" was skipped: Malformed Tool(content) rule. Rules take the form Tool or Tool(content) and must end at the closing ")"; parentheses inside the content are literal
Fix each problem listed, then start Claude Code again. For settings sent with applyFlagSettings, shown as SDK inline settings, send them again instead.
```

After a `-p` run that ignores a setting, run `claude doctor` from your terminal to see what it dropped.
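
In a script, you may want a run with dropped settings to count as a failure. One possible approach is to scan stderr for the two headings in the sample output. `run_checked` is a hypothetical wrapper, and it assumes the default `text` format and that the wording of those headings stays the same across versions.

```bash
# Hypothetical wrapper: return nonzero if a -p run reported dropped settings.
run_checked() {
  local log rc=0
  log="$(mktemp)"
  claude -p "$@" 2> "$log" || rc=$?
  cat "$log" >&2 # replay stderr so nothing is hidden
  # Assumption: these headings match the wording your version prints.
  if grep -qE '^These settings (did not load|entries were skipped)' "$log"; then
    rc=1
  fi
  rm -f "$log"
  return "$rc"
}

# Usage:
#   run_checked "Summarize README.md"
```

The check happens after the run finishes, so it flags the problem but doesn't stop the run from starting without those settings.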

## Settings precedence

When the same key appears in more than one place, Claude Code uses the value from the highest level that sets it. The stack below shows the levels, highest on top; a key at a higher level overrides the same key anywhere below it.

In order, highest precedence first:

1. **Managed settings**: what your organization deploys through a `managed-settings.json` file, an MDM policy, or [server-managed settings](/docs/en/server-managed-settings). Nothing in your own settings files or `--settings` overrides a managed key. For the managed keys a flag such as `--model` can change for one session, see [What a developer can change](/docs/en/managed-settings#what-a-developer-can-change).
2. **Command line**: JSON you pass with `--settings <file-or-json>`, for one session only. See [Change a setting for one session](#change-a-setting-for-one-session).
3. **Project local settings** (`.claude/settings.local.json`): your personal settings for this project.
4. **Shared project settings** (`.claude/settings.json`): settings checked into source control.
5. **User settings** (`~/.claude/settings.json`): your personal settings for every project.
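
For a single-value key, this order amounts to taking the first level that sets a value. The sketch below is a simplified model, not Claude Code's implementation: `resolve_key` is hypothetical, an empty argument stands for "not set", and it leaves out list keys, environment variables, and the security exceptions.

```bash
# Hypothetical model. Arguments, highest first: managed, command line, local, shared, user.
# Assumption: an empty string means the level doesn't set the key.
resolve_key() {
  local value
  for value in "$@"; do
    if [ -n "$value" ]; then
      echo "$value"
      return 0
    fi
  done
  return 1 # no level sets the key
}

resolve_key "" "" claude-opus-5-5 claude-sonnet-5 "" # claude-opus-5-5 (local beats shared)
resolve_key true false false false false             # true (managed beats the rest)
```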

Environment variables aren't a level in this stack. When a behavior has both a shell variable and a settings key, which one applies is decided per pair, not by level: `ANTHROPIC_MODEL` exported in your shell applies over the `model` key from any file, while `ANTHROPIC_DEFAULT_MODEL` applies only when no file sets `model`. The [environment variables reference](/docs/en/env-vars#precedence) says which keys have a pair and which one Claude Code reads first. An `env` block inside a settings file is an ordinary key and follows the levels above.

For a few security-sensitive keys, Claude Code honors a stricter value from a lower level over a managed value. See [Exceptions to managed settings precedence](#exceptions-to-managed-settings-precedence).

### Lists merge instead of overriding

When you set the same list key, such as `permissions.allow`, in more than one file, Claude Code combines the lists instead of picking one, so each file can add entries without removing another file's. Four keys that hold model lists or per-model entries follow their own rules:

* [`fallbackModel`](/docs/en/settings-reference#fallbackmodel) is an ordered chain where position carries meaning, so Claude Code takes the whole value from the highest-precedence file that defines it.
* [`modelPicker`](/docs/en/settings-reference#modelpicker) holds one ordered list of rows plus a replace flag, so Claude Code never merges rows from two sources. It takes the whole value from the highest of managed settings, `--settings`, and user settings that defines it, and ignores the key in project and local settings. Requires Claude Code v2.1.242 or later.
* [`availableModels`](/docs/en/settings-reference#availablemodels): when the [managed settings that apply](/docs/en/managed-settings#how-claude-code-combines-managed-sources) define this list, Claude Code ignores entries you add in user, project, or local settings. Some apps that embed Claude Code can [supply their own model list](#exceptions-to-managed-settings-precedence) instead.
* [`modelSettings`](/docs/en/settings-reference#modelsettings): Claude Code resolves it one model at a time, together with [`effortLevel`](/docs/en/settings-reference#effortlevel). The `modelSettings` entry states which file's value applies to a model.
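
The contrast between a merged list such as `permissions.allow` and a whole-value key such as `fallbackModel` can be modeled in a few lines. Both functions and the `model-*` names are hypothetical, and the sketch assumes plain concatenation; it makes no claim about the order Claude Code uses or how it handles duplicates.

```bash
# Hypothetical model. Each argument is one file's list (one entry per line),
# highest precedence first; an empty argument means the file doesn't set the key.

# Assumption: merging is plain concatenation.
merge_lists() {
  local list
  for list in "$@"; do
    if [ -n "$list" ]; then printf '%s\n' "$list"; fi
  done
}

# Take the whole list from the highest file that defines it.
highest_list() {
  local list
  for list in "$@"; do
    if [ -n "$list" ]; then printf '%s\n' "$list"; return 0; fi
  done
}

merge_lists "" 'Bash(npm run test *)' 'Bash(npm run lint)' # both rules survive
highest_list "" 'model-a' "$(printf 'model-b\nmodel-c')"   # only model-a
```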

### Precedence examples

While Claude works, Claude Code shows a one-line tip under the spinner, such as "Use /config to change your default permission mode (including Plan Mode)". Suppose you want those tips off, so you set [`spinnerTipsEnabled`](/docs/en/settings-reference#spinnertipsenabled) to `false` in `~/.claude/settings.json`. Each scenario below is something that can turn them back on, and what you can do about it.

#### Team settings override personal settings

If you turn [spinner tips](/docs/en/settings-reference#spinnertipsenabled) off in `~/.claude/settings.json` and your team turns them on in `.claude/settings.json`, Claude Code uses the project value. Shared project sits above user, so you see tips in that project and nowhere else.

You can get your value back: add `"spinnerTipsEnabled": false` to `.claude/settings.local.json` in that project. Project local sits above shared project, so your sessions there stop showing tips and your teammates' sessions don't change.

#### Organization settings override everything

If your organization's managed settings set the `spinnerTipsEnabled` key to `true`, that value overrides user, project, and local settings and the `--settings` flag.

To turn the tips off, ask your administrator to change the managed value. Run `/status` to see which managed source applies.

#### The command line overrides your files for one session

You started the session with `claude --settings '{"spinnerTipsEnabled": true}'`. Command line sits above every file except managed, so that session shows tips even though your files say `false`.

You get your value back on the next session; `--settings` lasts one session and doesn't write to any file.

#### A flag or environment variable sets the same thing

Some keys have a command-line flag or an environment variable that overrides the settings value regardless of which file set it: `ANTHROPIC_MODEL` overrides the [`model`](/docs/en/settings-reference#model) setting, and `--model` overrides both for a session.

Whether you can get your value back depends on the key: unset the variable or drop the flag, and check the key's entry on the [settings reference](/docs/en/settings-reference) and the variable's row on the [environment variables reference](/docs/en/env-vars) for which one Claude Code uses.
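
For `model`, the order this page describes can be written as a chain of fallbacks. This is a simplified sketch: `pick_model` and the `built-in default` label are hypothetical, and it ignores restrictions such as a managed `availableModels` list.

```bash
# Hypothetical model of the starting model.
# $1: value of --model (empty if not passed)
# $2: winning "model" value from the settings files (empty if none sets it)
# Assumption: no managed restriction changes the result.
pick_model() {
  local flag="$1" file="$2"
  # Order: flag, ANTHROPIC_MODEL, settings files, ANTHROPIC_DEFAULT_MODEL.
  echo "${flag:-${ANTHROPIC_MODEL:-${file:-${ANTHROPIC_DEFAULT_MODEL:-built-in default}}}}"
}

pick_model claude-opus-5-5 claude-sonnet-5 # claude-opus-5-5
```

The two variables sit on opposite sides of the settings files, which is why variables don't form a single level in the stack.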

### Troubleshoot a setting that doesn't apply

When you set a key and Claude Code doesn't behave as if you had, start with `/status` to see which files it loaded, then find your symptom below. [Debug your configuration](/docs/en/debug-your-config) covers the wider checks, including a clean-configuration test.

#### A value you set is ignored

If Claude Code ignores a value you set, something else is setting the same key, the settings file can't set that value, or the file didn't load:

* **A higher level sets it.** Another settings file, a `--settings` flag, or a managed source sets the key above yours; the [stack](#settings-precedence) says which. A flag or environment variable can also override the key on its own, decided key by key; the key's entry on the [settings reference](/docs/en/settings-reference) says which one Claude Code uses, and the [`env` entry](/docs/en/settings-reference#env) covers a managed `env` value versus a shell export.
* **A security key keeps its strict value.** For a few keys Claude Code honors the restrictive value from any file, so a project `true` for [`disableClaudeAiConnectors`](/docs/en/settings-reference#disableclaudeaiconnectors) stays on; see [Exceptions to managed settings precedence](#exceptions-to-managed-settings-precedence).
* **The file can't set that value.** [`permissions.defaultMode`](/docs/en/settings-reference#permissions-defaultmode) values `auto` and `bypassPermissions` don't take effect from project or local settings; set them in user or managed settings instead, or pass `--permission-mode` for one session. Before v2.1.257, `bypassPermissions` took effect from any file.

  A telemetry export variable in an [`env`](/docs/en/settings-reference#env) block doesn't take effect from project or local settings either, apart from a few off values. [Variables Claude Code ignores in `env`](/docs/en/settings-reference#variables-claude-code-ignores-in-env) lists the variables and those values.
* **The file is broken.** Check for invalid JSON or a rejected value; see [Fix a broken settings file](#fix-a-broken-settings-file).
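
To check the first cause quickly, you can search your own files for the key in precedence order. `who_sets` is a hypothetical helper; it assumes both project files sit in the folder you pass, and it can't see managed sources, flags, or environment variables.

```bash
# Hypothetical helper: list the files that mention a key, highest precedence first.
who_sets() {
  local key="$1" project="${2:-$PWD}" f
  # Assumption: both project files live under the same folder.
  for f in "$project/.claude/settings.local.json" \
           "$project/.claude/settings.json" \
           "${CLAUDE_CONFIG_DIR:-$HOME/.claude}/settings.json"; do
    # Text match on the quoted name; it can also match a nested key or a value.
    if grep -qF -- "\"$key\"" "$f" 2>/dev/null; then echo "$f"; fi
  done
}

who_sets spinnerTipsEnabled
```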

#### A change you made in Claude Code is lost in new sessions

When you save a choice for new sessions from inside Claude Code, such as a default model with `/model`, Claude Code writes it to your user settings file, `~/.claude/settings.json`. If you can't write to that file, for example because another tool generates it or links it to a read-only copy, the change applies to the current session and is gone in the next one. Set the key in the tool that generates the file, or replace the file with one you can write to.
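
A quick check for both cases might look like this sketch. `check_writable` is a hypothetical helper, and it assumes the file's write permission is what blocks the save.

```bash
# Hypothetical helper: show whether a file is a symlink and whether you can write to it.
check_writable() {
  if [ -L "$1" ]; then echo "symlink to: $(readlink "$1")"; fi
  # -e and -w follow symlinks, so they describe the link's target.
  # Assumption: write permission is the only thing blocking the save.
  if [ ! -e "$1" ]; then
    echo "missing"
  elif [ -w "$1" ]; then
    echo "writable"
  else
    echo "read-only"
  fi
}

check_writable "$HOME/.claude/settings.json"
```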

If you can write to the file and the change still doesn't last, check whether the change was [for one session only](#change-a-setting-for-one-session) or [a higher level sets the same key](#a-value-you-set-is-ignored). For the `model` key, [A new session starts on a different model than you picked](/docs/en/model-config#a-new-session-starts-on-a-different-model-than-you-picked) lists more causes.

#### A managed change hasn't reached you

Managed sources reach a running session on the schedule in the [delivery table](/docs/en/managed-settings#choose-a-delivery-mechanism), so restart the session first. If `/status` then names a different source than the one your administrator changed, a higher-priority source applies; [How Claude Code combines managed sources](/docs/en/managed-settings#how-claude-code-combines-managed-sources) gives the order.

#### A committed key doesn't reach teammates

Two things can keep a key in `.claude/settings.json` from applying to everyone who clones the repository:

* **Claude Code ignores the key in a repository file.** Check whether the [settings index](/docs/en/settings-reference#settings-index) gives the key a scope other than `Any file`. A repository file can still switch off a few such keys, and each one's entry says so on its Scope line.

  Inside the `env` key, the telemetry export variables don't apply from the shared file either, apart from a few values that turn them off; see [Variables Claude Code ignores in `env`](/docs/en/settings-reference#variables-claude-code-ignores-in-env).
* **The key waits for trust.** `permissions.allow` rules, `permissions.additionalDirectories`, `extraKnownMarketplaces`, and most [`env`](/docs/en/settings-reference#env) values apply only after each teammate [trusts the folder](/docs/en/permissions#project-allow-rules-and-workspace-trust). Until then they still see prompts and don't get plugins from a marketplace the file declares. `deny` and `ask` rules apply right away.
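
Before you commit a shared file, it can help to sort its keys by when they reach a teammate. This sketch covers only the keys named above and, as a simplification, treats the whole `env` block as waiting for trust. The helper `split_by_trust`, the sample rules, and `EXAMPLE_FLAG` are hypothetical.

```python
def split_by_trust(settings: dict) -> dict[str, list[str]]:
    """Hypothetical helper: group keys by when they apply for a teammate."""
    permissions = settings.get("permissions", {})
    after_trust = [
        f"permissions.{key}"
        for key in ("allow", "additionalDirectories")
        if key in permissions
    ]
    # Simplification: most env values wait for trust, so list the whole block here.
    after_trust += [key for key in ("extraKnownMarketplaces", "env") if key in settings]
    right_away = [f"permissions.{key}" for key in ("deny", "ask") if key in permissions]
    return {"after_trust": after_trust, "right_away": right_away}


# Hypothetical contents of a shared .claude/settings.json.
shared = {
    "permissions": {"allow": ["Bash(npm test)"], "deny": ["Read(./.env)"]},
    "env": {"EXAMPLE_FLAG": "1"},
}
print(split_by_trust(shared))
# {'after_trust': ['permissions.allow', 'env'], 'right_away': ['permissions.deny']}
```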

#### Permission rules combine differently than you expected

* **You chose "Yes, and don't ask again" on a permission prompt but still get prompted for the same tool.** That choice saved an `allow` rule to your local file, and an `allow` rule there doesn't outrank an `ask` rule from a project or managed file; [how permission rules combine](/docs/en/permissions#settings-precedence) explains the order. In the VS Code extension, the approval card lets you pick the destination file; picking the project's shared file changes the rule for everyone. In the CLI, Claude Code writes only to your local file.
* **Your organization's allow rules still apply alongside yours.** That's expected: Claude Code merges [`permissions.allow`](/docs/en/settings-reference#permissions-allow) across scopes. If your organization sets [`allowManagedPermissionRulesOnly`](/docs/en/settings-reference#allowmanagedpermissionrulesonly), that key limits which of your own rules apply.
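
Both cases make sense if you picture the rules from every file pooled together and then checked by kind. The following is a simplified model, not Claude Code's implementation: it assumes all three rule lists merge across files, checks `deny`, then `ask`, then `allow`, compares rules as exact strings, and ignores `allowManagedPermissionRulesOnly`. The function names and sample rules are hypothetical.

```python
RULE_ORDER = ("deny", "ask", "allow")  # Assumed order: the first match wins.


def merge_rules(*files: dict) -> dict[str, set[str]]:
    """Hypothetical helper: pool the rules from several settings files."""
    merged: dict[str, set[str]] = {kind: set() for kind in RULE_ORDER}
    for settings in files:
        for kind in RULE_ORDER:
            merged[kind].update(settings.get("permissions", {}).get(kind, []))
    return merged


def decide(rule: str, merged: dict[str, set[str]]) -> str:
    """Hypothetical helper: exact string match only, unlike real rule patterns."""
    for kind in RULE_ORDER:
        if rule in merged[kind]:
            return kind
    return "no matching rule"


# Hypothetical files.
managed = {"permissions": {"allow": ["Bash(git status)"]}}
project = {"permissions": {"ask": ["Bash(npm test)"]}}
local = {"permissions": {"allow": ["Bash(npm test)"]}}

rules = merge_rules(managed, project, local)
print(decide("Bash(npm test)", rules))    # ask
print(decide("Bash(git status)", rules))  # allow
```

In this model the kind of rule decides the outcome, so the local `allow` rule can't silence the project's `ask` rule.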

### Exceptions to managed settings precedence

For a few keys whose values restrict a session, Claude Code honors a restrictive value from a scope that otherwise couldn't override managed settings.

The following table shows the value Claude Code honors for each key, and from where:

| Key | Value Claude Code honors | Notes |
| :- | :- | :- |
| [`disableClaudeAiConnectors`](/docs/en/settings-reference#disableclaudeaiconnectors) | `true` from any scope | Honored even when a managed source sets `false` |
| [`disableRemoteControl`](/docs/en/settings-reference#disableremotecontrol) | `true` from any scope | Honored even when a managed source sets `false`. Requires Claude Code v2.1.339 or later |
| [`enableArtifact`](/docs/en/settings-reference#enableartifact) | `false` from any scope, and `disableArtifact: true` from any scope | Honored even when a managed source sets `true`; nothing turns the [Artifact tool](/docs/en/artifacts#disable-artifacts) back on. Requires Claude Code v2.1.242 or later |
| [`isolatePeerMachines`](/docs/en/settings-reference#isolatepeermachines) | `true` from `--settings`, `~/.claude/settings.json`, or `.claude/settings.local.json` | Honored even when a managed source sets `false` |
| [`permissions.blockReadsOutsideWorkingDirectories`](/docs/en/settings-reference#permissions-blockreadsoutsideworkingdirectories) | `true` from any scope | Honored even when a managed source sets `false`. Requires Claude Code v2.1.257 or later |
| [`permissions.blockWritesOutsideWorkingDirectories`](/docs/en/settings-reference#permissions-blockwritesoutsideworkingdirectories) | `true` from any scope | Honored even when a managed source sets `false`. Requires Claude Code v2.1.314 or later |
| [`permissions.denyInsteadOfPrompting`](/docs/en/settings-reference#permissions-denyinsteadofprompting) | `true` from `~/.claude/settings.json` or `--settings` | Honored even when a managed source sets `false`. Requires Claude Code v2.1.319 or later |
| [`sandbox.filesystem.disabled`](/docs/en/settings-reference#sandbox-filesystem-disabled) | `false` from `~/.claude/settings.json` or `--settings` | Honored even when a managed source sets `true`. Requires Claude Code v2.1.359 or later |
| [`sandbox.network.strictAllowlist`](/docs/en/settings-reference#sandbox-network-strictallowlist) | `true` from `~/.claude/settings.json` or `--settings` | Honored even when a managed source sets `false` |
| [`autoMode.classifyAllShell`](/docs/en/settings-reference#automode-classifyallshell) | `true` from `~/.claude/settings.json` or `--settings` | Honored even when a managed source sets `false` |
| [`remoteControlAtStartup`](/docs/en/settings-reference#remotecontrolatstartup) | `false` from `.claude/settings.json` or `.claude/settings.local.json` | Honored even when a managed source sets `true`; a project or local `true` is ignored. For a server-managed `true`, see [Enable Remote Control for all sessions](/docs/en/remote-control#enable-remote-control-for-all-sessions) |
| [`crossSessionInbound`](/docs/en/settings-reference#crosssessioninbound) | `hold` or `refuse` from `.claude/settings.local.json` | Honored over a managed, `--settings`, or user value that lets more messages through |
| [`useAutoModeDuringPlan`](/docs/en/settings-reference#useautomodeduringplan) | `false` from any managed source, `--settings`, `~/.claude/settings.json`, or `.claude/settings.local.json` | Honored even when the winning managed source sets `true`; a `false` in `.claude/settings.json` is ignored. See [the key's entry](/docs/en/settings-reference#useautomodeduringplan) for when a user or local `false` doesn't apply |
| [`syncClaudeAiSkills`](/docs/en/settings-reference#syncclaudeaiskills) | `false` from any managed source, `--settings`, `~/.claude/settings.json`, or `.claude/settings.local.json` | Honored even when the winning managed source sets `true`; a `false` in `.claude/settings.json` is ignored |
| [`syncClaudeAiPlugins`](/docs/en/settings-reference#syncclaudeaiplugins) | `false` from any managed source, `--settings`, `~/.claude/settings.json`, or `.claude/settings.local.json` | Honored even when the winning managed source sets `true`; a `false` in `.claude/settings.json` is ignored |
| [`maxEffortLevel`](/docs/en/settings-reference#maxeffortlevel) | A lower cap from any scope, including `--settings` | Honored even when the managed settings Claude Code applies set a higher cap; the lowest cap applies. Requires Claude Code v2.1.267 or later |
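
Most rows follow one pattern: a restrictive value from a listed scope wins, and otherwise the managed value stands. This sketch models that pattern for three keys when a managed source sets the key, plus the lowest-cap rule for `maxEffortLevel`. It's an illustration rather than Claude Code's implementation; the scope labels and helper names are hypothetical.

```python
# Hypothetical scope labels: "cli" stands for --settings, "user" for
# ~/.claude/settings.json, "project" for .claude/settings.json, and
# "local" for .claude/settings.local.json.
ANY_SCOPE = {"managed", "cli", "user", "project", "local"}

# Key -> (restrictive value, scopes it's honored from), taken from the table.
EXCEPTIONS = {
    "disableClaudeAiConnectors": (True, ANY_SCOPE),
    "isolatePeerMachines": (True, {"cli", "user", "local"}),
    "remoteControlAtStartup": (False, {"project", "local"}),
}

EFFORT_LEVELS = ["low", "medium", "high", "xhigh", "max"]  # Lowest first.


def effective_value(key: str, values: dict[str, bool]) -> bool:
    """Hypothetical helper: values maps scope to value and must include 'managed'."""
    restrictive, scopes = EXCEPTIONS[key]
    if any(values.get(scope) is restrictive for scope in scopes):
        return restrictive
    return values["managed"]


def effective_cap(caps: dict[str, str]) -> str:
    """Hypothetical helper: the lowest maxEffortLevel cap from any scope applies."""
    return min(caps.values(), key=EFFORT_LEVELS.index)


print(effective_value("isolatePeerMachines", {"managed": False, "user": True}))     # True
print(effective_value("isolatePeerMachines", {"managed": False, "project": True}))  # False
print(effective_cap({"managed": "high", "cli": "low"}))                             # low
```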

An app that runs Claude Code inside itself and sets [`CLAUDE_CODE_PROVIDER_MANAGED_BY_HOST`](/docs/en/env-vars) is also an exception. That app's model configuration takes precedence over the `model`, `fallbackModel`, `modelPicker`, and `modelOverrides` keys from every managed source, and over the model-selection variables in a managed `env` block, such as `ANTHROPIC_MODEL` and the `ANTHROPIC_DEFAULT_*_MODEL` family. A managed [`availableModels`](/docs/en/settings-reference#availablemodels) allowlist stays in force unless the app supplies its own.
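
One way to read that rule is sketched here: set aside the managed model keys and model-selection variables, then layer the app's configuration on top. The sketch covers only the case where the app sets each model key that the managed source sets, the variable list covers only the names above, and `apply_host_config` and the model names are hypothetical.

```python
from fnmatch import fnmatchcase

MODEL_KEYS = {"model", "fallbackModel", "modelPicker", "modelOverrides"}
# Only the variables named in the text; the real list may be longer.
MODEL_VARS = ("ANTHROPIC_MODEL", "ANTHROPIC_DEFAULT_*_MODEL")


def apply_host_config(managed: dict, host: dict) -> dict:
    """Hypothetical helper: host sets every model key that managed sets, and may add availableModels."""
    # The host's model configuration is taken over the managed model keys.
    result = {key: value for key, value in managed.items() if key not in MODEL_KEYS}
    if "env" in managed:
        result["env"] = {
            name: value
            for name, value in managed["env"].items()
            if not any(fnmatchcase(name, pattern) for pattern in MODEL_VARS)
        }
    # availableModels survives unless the host supplies its own list.
    result.update(host)
    return result


# Hypothetical model names.
managed = {
    "model": "model-a",
    "availableModels": ["model-a", "model-b"],
    "env": {"ANTHROPIC_MODEL": "model-a"},
}
print(apply_host_config(managed, {"model": "model-b"}))
# {'availableModels': ['model-a', 'model-b'], 'env': {}, 'model': 'model-b'}
```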

## Settings in cloud sessions

A [cloud session](/docs/en/claude-code-on-the-web) runs in a [cloud environment](/docs/en/cloud-environments) on a fresh clone of your repository. That changes which settings reach it:

* **Cloud threads in a project**: a cloud thread in a [project](/docs/en/claude-projects#what-threads-pick-up-from-your-repositories) doesn't apply the permission rules, hooks, or `env` from any repository's `.claude/settings.json`, however many repositories the project has. [What threads pick up from your repositories](/docs/en/claude-projects#what-threads-pick-up-from-your-repositories) lists what to use instead.
* **Shared project settings** (`.claude/settings.json`): read if the session started with one repository and none has been added since. Commit a setting there to apply it in those sessions. Some sessions, such as a project's threads, [load less of the file](/docs/en/cloud-environments#what-carries-over-from-your-setup).
* **Shared project settings with several repositories**: in an Anthropic-hosted environment, a session with several repositories starts above the clones and reads only the `enabledPlugins` and `extraKnownMarketplaces` keys from each repository's `.claude/settings.json`, not permission rules, hooks, `env`, or other keys. The marketplaces a repository declares still [aren't added in a cloud session](/docs/en/cloud-environments#what-carries-over-from-your-setup). For a self-hosted environment, see [which repository's settings apply](/docs/en/self-hosted-environments-configuration#repository-settings-in-sessions-with-several-repositories).
* **User and project local settings** (`~/.claude/settings.json` and `.claude/settings.local.json`): your copies aren't read in the cloud environment. Both stay on your machine, and the local file isn't in the clone.
* **Managed settings**: a `managed-settings.json` file or MDM profile on your device doesn't reach a cloud session. Your organization's [server-managed settings](/docs/en/server-managed-settings) do; [surface coverage](/docs/en/model-config#surface-coverage) lists which cloud sessions receive them. A [self-hosted environment](/docs/en/self-hosted-environments) also reads the managed settings file in its runner image. [How Claude Code combines managed sources](/docs/en/managed-settings#how-claude-code-combines-managed-sources) says when that file applies.
* **`/config`**: in your browser at claude.ai/code, this command opens **Settings > Code**. To change a setting for a cloud session, set an [environment variable](/docs/en/cloud-environments#set-environment-variables) on the environment. In a session that reads your repository's `.claude/settings.json`, you can instead commit the key to that file.

[What carries over from your setup](/docs/en/cloud-environments#what-carries-over-from-your-setup) lists the rest: `CLAUDE.md`, skills, MCP servers, plugins, and credentials.
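
To preview how much of a committed file survives when a session has several repositories, you can filter its top-level keys. This sketch covers only an Anthropic-hosted environment and two cases: a session with one repository throughout, assumed to read every key, and a session with several. It leaves out project threads and per-key scope limits, and `keys_read` and the sample file are hypothetical.

```python
# The only keys read from each repository in a session with several repositories.
MULTI_REPO_KEYS = {"enabledPlugins", "extraKnownMarketplaces"}


def keys_read(settings: dict, several_repositories: bool) -> list[str]:
    """Hypothetical helper: top-level keys a cloud session reads from a shared file."""
    if several_repositories:
        return sorted(MULTI_REPO_KEYS.intersection(settings))
    return sorted(settings)  # Assumption: a one-repository session reads every key.


# Hypothetical .claude/settings.json, with values left empty.
shared = {"permissions": {}, "hooks": {}, "env": {}, "enabledPlugins": {}}
print(keys_read(shared, several_repositories=False))
# ['enabledPlugins', 'env', 'hooks', 'permissions']
print(keys_read(shared, several_repositories=True))
# ['enabledPlugins']
```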

## What's next

* [All settings](/docs/en/settings-reference): every key, with where you set it and an example
* [Example settings files](/docs/en/settings-example): a personal file, a team file, and an organization's managed file
* [Configure permissions](/docs/en/permissions): allow, ask, and deny rules, and what Claude Code runs without asking
* [Environment variables](/docs/en/env-vars): the variables Claude Code reads and the `env` block
* [Debug your configuration](/docs/en/debug-your-config): when a setting doesn't apply
* [Claude directory reference](/docs/en/claude-directory): every file Claude Code reads, including subagents, MCP servers, plugins, and `CLAUDE.md`