# Example settings files
Source: https://code.claude.com/docs/en/settings-example

Realistic settings.json files for a developer, a team, and an organization: copy one, keep the keys you want, and change the values.

This page holds three example `settings.json` files, one for each place you save a setting:

* A developer's `~/.claude/settings.json`
* A team's `.claude/settings.json`, committed to the repository
* An organization's `managed-settings.json`

Each one is a plausible file for that reader, so you can see the shape and copy the parts you want. None of them is a recommended baseline. Every value comes from the key's entry in the [settings reference](/docs/en/settings-reference), which lists the key's type, its default, and where it can be set.

Each example has two tabs. **Copyable settings file** is the file as you'd save it. **What each key does** is the same file with a comment above each key; Claude Code doesn't accept comments in a settings file, so copy from the first tab.
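
After you delete keys or change values, a quick syntax check can catch a leftover comment or trailing comma. This is a minimal sketch that assumes `python3` is on your `PATH`; `check_settings` is a hypothetical helper, not a Claude Code command. It checks JSON syntax only, not whether the keys and values are ones Claude Code recognizes.

```shell
# Hypothetical helper: succeeds only if the file parses as JSON (assumes python3)
check_settings() {
  if python3 -m json.tool "$1" > /dev/null 2>&1; then
    echo "valid JSON: $1"
  else
    echo "not valid JSON: $1"
    return 1
  fi
}

# Two throwaway files: one plain, one with a comment left in
dir=$(mktemp -d)
printf '{ "editorMode": "vim" }\n' > "$dir/plain.json"
printf '{\n  // Vim keybindings\n  "editorMode": "vim"\n}\n' > "$dir/commented.json"

check_settings "$dir/plain.json"
check_settings "$dir/commented.json" || true
```

To check a real file, pass its path, such as `check_settings ~/.claude/settings.json`.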

## Your own settings

This file holds one developer's personal settings. It picks a model and effort level, adjusts the terminal, adds a status line, pre-approves one file read, and sets the update channel and how long local data is kept. Every key not listed keeps its default. A file like this goes in `~/.claude/settings.json`, where it applies to every project you open.

> [tab] Copyable settings file
>
> Save this as `~/.claude/settings.json`. It's valid JSON with no comments, so you can paste it as is and delete the keys you don't want.
>
> ```json ~/.claude/settings.json theme={null}
> {
>   "model": "claude-sonnet-5",
>   "modelSettings": {
>     "claude-sonnet-5": { "effortLevel": "xhigh" }
>   },
>   "editorMode": "vim",
>   "theme": "light-daltonized",
>   "statusLine": {
>     "type": "command",
>     "command": "jq -r '\"[\\(.model.display_name)] \\(.context_window.used_percentage // 0)% context\"'",
>     "padding": 2
>   },
>   "spinnerTipsEnabled": false,
>   "preferredNotifChannel": "terminal_bell",
>   "permissions": {
>     "allow": [
>       "Read(~/.zshrc)"
>     ]
>   },
>   "autoUpdatesChannel": "stable",
>   "cleanupPeriodDays": 20
> }
> ```

> [tab] What each key does
>
> The same file with a comment above each key. Read it here; copy from the other tab, because Claude Code doesn't accept comments in a settings file.
>
> ```jsonc ~/.claude/settings.json theme={null}
> {
>   // Start every session on Sonnet 5
>   "model": "claude-sonnet-5",
>   // Run Sonnet 5 at xhigh effort, above its default of high; /effort saves a level per model, and --effort sets one for a single session
>   "modelSettings": {
>     "claude-sonnet-5": { "effortLevel": "xhigh" }
>   },
>   // Vim keybindings in the prompt
>   "editorMode": "vim",
>   // The colorblind-friendly light theme
>   "theme": "light-daltonized",
>   // A status line below the prompt: model name and context used
>   "statusLine": {
>     "type": "command",
>     "command": "jq -r '\"[\\(.model.display_name)] \\(.context_window.used_percentage // 0)% context\"'",
>     "padding": 2
>   },
>   // Hide the tips that rotate under the spinner
>   "spinnerTipsEnabled": false,
>   // Ring the terminal bell for notifications, such as a finished task or a waiting permission prompt
>   "preferredNotifChannel": "terminal_bell",
>   // Let Claude Code read your .zshrc without asking
>   "permissions": {
>     "allow": [
>       "Read(~/.zshrc)"
>     ]
>   },
>   // Take updates from the stable channel
>   "autoUpdatesChannel": "stable",
>   // Delete session transcripts and other local session data older than 20 days
>   "cleanupPeriodDays": 20
> }
> ```
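
The `statusLine` command is hard to read through JSON escaping: each `\"` becomes `"` and each `\\(` becomes `\(` once the file is parsed. To preview what it prints, you can run the unescaped `jq` filter against sample input. This sketch assumes `jq` is installed; the sample values are made up and include only the two fields the filter reads.

```shell
# The statusLine jq filter with the JSON escaping removed
filter='"[\(.model.display_name)] \(.context_window.used_percentage // 0)% context"'

# Made-up input containing both fields the filter reads
with_usage=$(printf '%s' '{"model":{"display_name":"Sonnet 5"},"context_window":{"used_percentage":42}}' | jq -r "$filter")
echo "$with_usage"      # [Sonnet 5] 42% context

# Made-up input with no usage figure: "// 0" supplies the fallback
without_usage=$(printf '%s' '{"model":{"display_name":"Sonnet 5"}}' | jq -r "$filter")
echo "$without_usage"   # [Sonnet 5] 0% context
```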

## A team's shared settings

This file holds one team's shared settings. It's committed to the repository, so everyone who clones it gets the same permissions, hooks, plugin marketplace, and sandbox configuration. Save a file like this as `.claude/settings.json` at the top of the repository. What to know before you commit one:

* **Cloud sessions outside a [project](/docs/en/claude-projects#what-threads-pick-up-from-your-repositories)'s threads read it too.** A [cloud session](/docs/en/settings#settings-in-cloud-sessions) with one repository starts inside the clone, so the committed file applies there as well.
* **Telemetry goes in managed or personal settings.** Claude Code ignores the [OpenTelemetry exporter variables](/docs/en/settings-reference#variables-claude-code-ignores-in-env) in a repository's settings files, apart from some values that turn telemetry off. Set them in [managed settings](/docs/en/monitoring-usage#administrator-configuration) for your organization, or in each person's `~/.claude/settings.json`.
* **Allow rules wait for trust.** Allow rules and `extraKnownMarketplaces` entries take effect only after each person [trusts this folder itself](/docs/en/permissions#project-allow-rules-and-workspace-trust); trusting a parent folder isn't enough. Deny and ask rules apply in every session, trusted or not.
* **The hook is a script in the repo.** This file's hook runs `.claude/hooks/block-rm.sh`; [How a hook resolves](/docs/en/hooks#how-a-hook-resolves) walks through writing it.
* **Rules match the command and path as written.** `Bash(git push *)` doesn't match [`git -C . push`](/docs/en/permissions#bash-rule-limits), because that command doesn't start with `git push`. Some Bash commands [can still read a file that a `Read` deny rule covers](/docs/en/permissions#what-read-and-edit-rules-cover), such as `grep -r` run from the directory that contains the file.
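
Both limits on rule matching are easy to see in a terminal. This sketch uses a shell glob as a rough stand-in for the `Bash(git push *)` rule; `matches_rule` is a hypothetical helper, not Claude Code's matcher. The second half shows `grep -r` printing a line from `.env` even though the command never names that file.

```shell
# Hypothetical stand-in for Bash(git push *): compares the command text as written
matches_rule() {
  case "$1" in
    "git push "*) echo "match" ;;
    *) echo "no match" ;;
  esac
}

matches_rule "git push origin main"        # match
matches_rule "git -C . push origin main"   # no match

# A throwaway directory with a dummy .env file
demo=$(mktemp -d)
printf 'API_KEY=dummy\n' > "$demo/.env"

# The command names only ".", yet the recursive search reads .env
found=$(cd "$demo" && grep -r API_KEY .)
echo "$found"                              # ./.env:API_KEY=dummy
```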
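
Because telemetry variables don't belong in the committed file, each person could merge them into their own settings instead. This sketch assumes `jq` is installed. The `add_telemetry` helper is hypothetical, and the variable set and collector endpoint are assumptions; check them against the monitoring page and your own collector.

```shell
# Hypothetical helper: prints the settings file with telemetry variables merged into "env".
# The variables and endpoint below are assumed values; replace them with your own.
add_telemetry() {
  jq '.env += {
    "CLAUDE_CODE_ENABLE_TELEMETRY": "1",
    "OTEL_METRICS_EXPORTER": "otlp",
    "OTEL_EXPORTER_OTLP_PROTOCOL": "grpc",
    "OTEL_EXPORTER_OTLP_ENDPOINT": "http://localhost:4317"
  }' "$1"
}

# A throwaway settings file standing in for ~/.claude/settings.json
personal=$(mktemp)
printf '{ "editorMode": "vim" }\n' > "$personal"

# Existing keys are kept; "env" is created if it's missing
merged=$(add_telemetry "$personal")
echo "$merged"
```

Write the output to a new file and review it before replacing the original. Redirecting straight back to the input file would empty it before `jq` reads it.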

> [tab] Copyable settings file
>
> Save this as `.claude/settings.json` at the top of the repository and commit it. It's valid JSON with no comments, so you can paste it as is and delete the keys you don't want.
>
> ```json .claude/settings.json theme={null}
> {
>   "permissions": {
>     "allow": [
>       "Bash(npm run *)"
>     ],
>     "ask": [
>       "Bash(git push *)"
>     ],
>     "deny": [
>       "Read(./.env)",
>       "Read(./.env.*)",
>       "Read(./secrets/**)"
>     ]
>   },
>   "hooks": {
>     "PreToolUse": [
>       {
>         "matcher": "Bash",
>         "hooks": [
>           {
>             "type": "command",
>             "command": "\"${CLAUDE_PROJECT_DIR}\"/.claude/hooks/block-rm.sh"
>           }
>         ]
>       }
>     ]
>   },
>   "extraKnownMarketplaces": {
>     "acme-tools": {
>       "source": {
>         "source": "github",
>         "repo": "acme-corp/claude-plugins"
>       }
>     }
>   },
>   "enabledPlugins": {
>     "code-formatter@acme-tools": true
>   },
>   "sandbox": {
>     "enabled": true,
>     "filesystem": {
>       "allowWrite": [
>         "/tmp/build"
>       ]
>     },
>     "network": {
>       "allowedDomains": [
>         "registry.npmjs.org",
>         "*.example.com"
>       ]
>     }
>   },
>   "plansDirectory": "./plans"
> }
> ```

> [tab] What each key does
>
> The same file with a comment above each key. Read it here; copy from the other tab, because Claude Code doesn't accept comments in a settings file.
>
> ```jsonc .claude/settings.json theme={null}
> {
>   "permissions": {
>     // Run npm scripts without asking
>     "allow": [
>       "Bash(npm run *)"
>     ],
>     // Confirm before git push commands
>     "ask": [
>       "Bash(git push *)"
>     ],
>     // Deny reads of env files and the secrets folder by the file tools and file commands Claude Code recognizes, such as cat
>     "deny": [
>       "Read(./.env)",
>       "Read(./.env.*)",
>       "Read(./secrets/**)"
>     ]
>   },
>   // Before every Bash tool call, run a script in the repo that can block it
>   "hooks": {
>     "PreToolUse": [
>       {
>         "matcher": "Bash",
>         "hooks": [
>           {
>             "type": "command",
>             "command": "\"${CLAUDE_PROJECT_DIR}\"/.claude/hooks/block-rm.sh"
>           }
>         ]
>       }
>     ]
>   },
>   // Register the team's plugin marketplace on every clone
>   "extraKnownMarketplaces": {
>     "acme-tools": {
>       "source": {
>         "source": "github",
>         "repo": "acme-corp/claude-plugins"
>       }
>     }
>   },
>   // Enable one plugin from that marketplace; a plugin from an external source such as a GitHub repository still needs each person to install it once
>   "enabledPlugins": {
>     "code-formatter@acme-tools": true
>   },
>   // Sandbox commands: /tmp/build is writable, and the npm registry and *.example.com are pre-allowed
>   "sandbox": {
>     "enabled": true,
>     "filesystem": {
>       "allowWrite": [
>         "/tmp/build"
>       ]
>     },
>     "network": {
>       "allowedDomains": [
>         "registry.npmjs.org",
>         "*.example.com"
>       ]
>     }
>   },
>   // Keep plan files inside the repo
>   "plansDirectory": "./plans"
> }
> ```
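
The `hooks` entry needs a script at `.claude/hooks/block-rm.sh`. Here is one possible version, run from the top of the repository. It's a sketch that assumes `jq` is installed, that the hook receives JSON on stdin with the command at `.tool_input.command`, and that exit code 2 blocks the call; confirm these details on the hooks page.

```shell
# Create the script at the path the settings file points to
mkdir -p .claude/hooks
cat > .claude/hooks/block-rm.sh <<'EOF'
#!/bin/sh
# Assumption: hook input is JSON on stdin, with the command at .tool_input.command
cmd=$(jq -r '.tool_input.command // ""')

case "$cmd" in
  *"rm -rf"*)
    # Assumption: exit code 2 blocks the call; the reason goes to stderr
    echo "Blocked: rm -rf is not allowed in this repository" >&2
    exit 2
    ;;
esac
exit 0
EOF
chmod +x .claude/hooks/block-rm.sh

# Try it with made-up input
echo '{"tool_input":{"command":"ls"}}' | .claude/hooks/block-rm.sh && echo "allowed"
echo '{"tool_input":{"command":"rm -rf build"}}' | .claude/hooks/block-rm.sh || echo "exit code $?"
```

The check is a plain substring match, so variants such as `rm -fr` or `rm -r -f` get through. Commit the script alongside the settings file.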

## An organization's managed settings

This `managed-settings.json` file shows the shape of the managed keys, with one plausible value for each. It isn't a recommended policy: pick the keys that match your own requirements and set your own values. The example sets these keys:

* `forceLoginMethod` and `forceLoginOrgUUID` pin the login method and organization
* `availableModels` and `enforceAvailableModels` restrict which models sessions can use
* `permissions.deny` lists two [file read rules](/docs/en/permissions#read-and-edit) and denies `curl` commands [as Claude writes them](/docs/en/permissions#bash-rule-limits)
* `permissions.disableBypassPermissionsMode` removes the bypass-permissions mode
* [`allowManagedPermissionRulesOnly`](/docs/en/settings-reference#allowmanagedpermissionrulesonly) limits which permission rules from developers' settings apply, and [`allowManagedMcpServersOnly`](/docs/en/settings-reference#allowmanagedmcpserversonly) makes the managed MCP allowlist the only one that applies
* `allowedMcpServers` allows the GitHub MCP server, matched by URL
* `strictKnownMarketplaces` allows one plugin marketplace
* `sandbox` runs commands in the sandbox with a fixed network allowlist and no retry outside it. Its `failIfUnavailable` key [stops Claude Code from starting when the sandbox fails its startup check](/docs/en/sandbox-admin-config#enforce-sandboxing-with-managed-settings), except in an Anthropic-hosted environment
* `requiredMinimumVersion` sets a minimum Claude Code version
* `cleanupPeriodDays` shortens retention of session transcripts and some other local data to seven days
* `companyAnnouncements` shows a message at startup
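
Before you set `requiredMinimumVersion`, it can help to see which installed versions fall below it. This sketch assumes plain `major.minor.patch` version numbers compared field by field as integers; `meets_minimum` is a hypothetical helper, not Claude Code's own check, and the sample versions are made up.

```shell
# Hypothetical helper: succeeds if version $1 is at least version $2.
# Assumes major.minor.patch, sorted numerically one field at a time.
meets_minimum() {
  lowest=$(printf '%s\n%s\n' "$1" "$2" | sort -t. -k1,1n -k2,2n -k3,3n | head -n 1)
  [ "$lowest" = "$2" ]
}

minimum="2.1.285"

# Made-up versions; 2.1.30 is older than 2.1.285 because 30 < 285
for version in 2.1.30 2.1.285 2.2.0; do
  if meets_minimum "$version" "$minimum"; then
    echo "$version: ok"
  else
    echo "$version: too old"
  fi
done
```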

Administrators deploy a file like this as `managed-settings.json`, or deliver the same JSON through MDM or [server-managed settings](/docs/en/server-managed-settings). One deployed file applies to every machine or account it reaches. To give a group different values, deploy a different file or profile to that group. On an Enterprise plan, you can instead [give the group its own configuration](/docs/en/server-managed-settings#give-groups-different-settings) in server-managed settings.
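
One way to keep a group's file in step with the main one is to generate it from the main file and change only the keys that differ. This sketch assumes `jq` is installed; the `contractors` group and its values are hypothetical.

```shell
# A shortened base file in a throwaway directory
work=$(mktemp -d)
cat > "$work/managed-settings.json" <<'EOF'
{
  "availableModels": ["opus", "sonnet"],
  "enforceAvailableModels": true,
  "cleanupPeriodDays": 7
}
EOF

# Hypothetical group: Sonnet only, shorter retention; every other key carries over
mkdir -p "$work/contractors"
jq '.availableModels = ["sonnet"] | .cleanupPeriodDays = 3' \
  "$work/managed-settings.json" > "$work/contractors/managed-settings.json"

cat "$work/contractors/managed-settings.json"
```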

> [tab] Copyable settings file
>
> Deploy this as `managed-settings.json`, or deliver the same JSON through MDM or the claude.ai console. It's valid JSON with no comments. Replace the example organization UUID, server URL, and marketplace with your own, and delete the keys you don't want.
>
> ```json managed-settings.json theme={null}
> {
>   "forceLoginMethod": "claudeai",
>   "forceLoginOrgUUID": [
>     "xxxxxxxx-xxxx-xxxx-xxxx-xxxxxxxxxxxx"
>   ],
>   "availableModels": [
>     "opus",
>     "sonnet"
>   ],
>   "enforceAvailableModels": true,
>   "permissions": {
>     "deny": [
>       "Bash(curl *)",
>       "Read(./.env)",
>       "Read(./secrets/**)"
>     ],
>     "disableBypassPermissionsMode": "disable"
>   },
>   "allowManagedPermissionRulesOnly": true,
>   "allowedMcpServers": [
>     {
>       "serverUrl": "https://api.githubcopilot.com/*"
>     }
>   ],
>   "allowManagedMcpServersOnly": true,
>   "strictKnownMarketplaces": [
>     {
>       "source": "github",
>       "repo": "acme-corp/approved-plugins"
>     }
>   ],
>   "sandbox": {
>     "enabled": true,
>     "failIfUnavailable": true,
>     "allowUnsandboxedCommands": false,
>     "network": {
>       "allowedDomains": [
>         "registry.npmjs.org",
>         "github.com"
>       ],
>       "allowManagedDomainsOnly": true
>     }
>   },
>   "requiredMinimumVersion": "2.1.285",
>   "cleanupPeriodDays": 7,
>   "companyAnnouncements": [
>     "Welcome to Acme Corp! Review our code guidelines at docs.example.com"
>   ]
> }
> ```

> [tab] What each key does
>
> The same file with a comment above each key. Read it here; copy from the other tab, because Claude Code doesn't accept comments in a settings file.
>
> ```jsonc managed-settings.json theme={null}
> {
>   // Only claude.ai logins, and only in this organization
>   "forceLoginMethod": "claudeai",
>   "forceLoginOrgUUID": [
>     "xxxxxxxx-xxxx-xxxx-xxxx-xxxxxxxxxxxx"
>   ],
>   // Only Opus and Sonnet models; with enforceAvailableModels, the Default option obeys the list too
>   "availableModels": [
>     "opus",
>     "sonnet"
>   ],
>   "enforceAvailableModels": true,
>   "permissions": {
>     // On every machine, deny curl commands, and deny reads of the project's .env file and secrets folder by the file tools and file commands Claude Code recognizes
>     "deny": [
>       "Bash(curl *)",
>       "Read(./.env)",
>       "Read(./secrets/**)"
>     ],
>     // Remove the bypass-permissions mode from every session
>     "disableBypassPermissionsMode": "disable"
>   },
>   // Limit which permission rules from user, project, and local settings apply
>   "allowManagedPermissionRulesOnly": true,
>   // Only the GitHub MCP server, matched by URL rather than by name, since a user can
>   // name any server "github". User-added servers that don't match don't load, including
>   // every stdio server when the list has only URL entries. The allowManagedMcpServersOnly
>   // key below makes this managed list the only allowlist that applies
>   "allowedMcpServers": [
>     {
>       "serverUrl": "https://api.githubcopilot.com/*"
>     }
>   ],
>   "allowManagedMcpServersOnly": true,
>   // Plugins can come only from this marketplace
>   "strictKnownMarketplaces": [
>     {
>       "source": "github",
>       "repo": "acme-corp/approved-plugins"
>     }
>   ],
>   // Turn on the sandbox, refuse to start if it can't be set up, and never let a blocked
>   // command retry outside it. The network is limited to the npm registry and GitHub,
>   // and users can't add domains
>   "sandbox": {
>     "enabled": true,
>     "failIfUnavailable": true,
>     "allowUnsandboxedCommands": false,
>     "network": {
>       "allowedDomains": [
>         "registry.npmjs.org",
>         "github.com"
>       ],
>       "allowManagedDomainsOnly": true
>     }
>   },
>   // Refuse to start on versions older than 2.1.285
>   "requiredMinimumVersion": "2.1.285",
>   // Delete session transcripts and some other local data after 7 days
>   "cleanupPeriodDays": 7,
>   // A message every user sees at startup
>   "companyAnnouncements": [
>     "Welcome to Acme Corp! Review our code guidelines at docs.example.com"
>   ]
> }
> ```
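
Before you deploy, you may want to confirm that no example values from this file are left in yours. This is a minimal sketch; `find_placeholders` is a hypothetical helper that searches for the placeholder UUID and the Acme and `example.com` strings used above. It doesn't flag the MCP server URL, so review that by hand.

```shell
# Hypothetical helper: prints matching lines and succeeds if any example value remains
find_placeholders() {
  grep -nE 'xxxxxxxx-xxxx|acme-corp/|Acme Corp|example\.com' "$1"
}

# A throwaway file that still has the example UUID
draft=$(mktemp)
cat > "$draft" <<'EOF'
{
  "forceLoginMethod": "claudeai",
  "forceLoginOrgUUID": ["xxxxxxxx-xxxx-xxxx-xxxx-xxxxxxxxxxxx"]
}
EOF

if find_placeholders "$draft"; then
  echo "Replace the example values above before deploying"
else
  echo "No example values found"
fi
```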