# All settings
Source: https://code.claude.com/docs/en/settings-reference

Reference for Claude Code settings.json keys: where each one goes, its type and default, and a paste-ready example, with an index of keys.

This reference page lists each key Claude Code reads from a settings file, plus the [short group of keys](#global-config-settings) it keeps in `~/.claude.json` instead. To pick a file or check precedence, start with [Settings files and precedence](/docs/en/settings).

## Settings index

Every key below links to its entry. The Scope column lists the [files](/docs/en/settings#settings-files-and-who-they-affect) a key can go in: `User` is `~/.claude/settings.json`, `Project` is `.claude/settings.json`, `Local` is `.claude/settings.local.json`, and `Managed` is [what your organization deploys](/docs/en/managed-settings). `Any file` means all four, `User or managed` means the `User` and `Managed` files, and `Global config` means [`~/.claude.json`](#global-config-settings).
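
To see how a Scope label turns into concrete locations, here is a minimal lookup sketch for four keys from the index. The names `FILES`, `SCOPES`, `KEY_SCOPE`, and `locations` are hypothetical and aren't part of Claude Code. `<managed settings>` is a placeholder, because that location depends on how your organization deploys policy.

```python
# Hypothetical lookup tables for illustration; not a Claude Code API.
FILES = {
    "User": "~/.claude/settings.json",
    "Project": ".claude/settings.json",
    "Local": ".claude/settings.local.json",
    "Managed": "<managed settings>",  # placeholder: depends on your deployment
    "Global config": "~/.claude.json",
}

# Each Scope label expands to the locations it allows.
SCOPES = {
    "Any file": ["User", "Project", "Local", "Managed"],
    "User or managed": ["User", "Managed"],
    "Managed": ["Managed"],
    "Global config": ["Global config"],
}

# Four rows taken from the index, one per Scope label above.
KEY_SCOPE = {
    "model": "Any file",
    "autoMode": "User or managed",
    "deniedModels": "Managed",
    "diffTool": "Global config",
}


def locations(key: str) -> list[str]:
    """Return the places a key can go, based on its Scope label."""
    return [FILES[name] for name in SCOPES[KEY_SCOPE[key]]]


print(locations("diffTool"))  # ['~/.claude.json']
```

The lookup only tells you where a key can go. Which file wins when several set the same key is a question of [precedence](/docs/en/settings).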

`Host only` keys take effect only through the [`--settings` flag](/docs/en/cli-reference#cli-flags), the Agent SDK's [`settings` option](/docs/en/agent-sdk/typescript#options), or the SDK's [`applyFlagSettings()` method](/docs/en/agent-sdk/typescript#applyflagsettings).
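
As a sketch of the flag route, the snippet below builds a `claude --settings` command that carries the `Host only` key `permissions.blockReadsExemptPaths`. It assumes that a dotted name in the index is a nested JSON object, that `--settings` accepts an inline JSON string, and that the two keys take a boolean and a list of paths; check each key's entry for its actual type. The `nest` helper and the `/opt/shared-docs` path are hypothetical.

```python
import json
import shlex


def nest(flat: dict) -> dict:
    """Hypothetical helper: turn {"a.b": v} into {"a": {"b": v}}."""
    root: dict = {}
    for dotted, value in flat.items():
        *parents, leaf = dotted.split(".")
        node = root
        for name in parents:
            # Reuse the parent object when an earlier key already created it.
            node = node.setdefault(name, {})
        node[leaf] = value
    return root


settings = nest({
    # Assumption: this key takes a boolean.
    "permissions.blockReadsOutsideWorkingDirectories": True,
    # Assumption: this key takes a list of paths; the path is a made-up example.
    "permissions.blockReadsExemptPaths": ["/opt/shared-docs"],
})

# Assumption: --settings accepts inline JSON. This prints the command; it doesn't run it.
argv = ["claude", "--settings", json.dumps(settings)]
print(shlex.join(argv))
```

Both keys share the `permissions` parent, so they end up in one object. `shlex.join` quotes the JSON so a POSIX shell passes it as a single argument.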

| Key | Description | Topic | Scope |
| :- | :- | :- | :- |
| [`advisorModel`](#advisormodel) | Pick which model answers when Claude asks the [advisor tool](/docs/en/advisor); the advisor is deprecated and turns off starting in January 2027 | Model and responses | Any file |
| [`agent`](#agent) | Start sessions as a named [subagent](/docs/en/sub-agents) with its prompt, tools, and model | Agents, sessions, and worktrees | Any file |
| [`agentPushNotifEnabled`](#agentpushnotifenabled) | Let Claude send a [push notification to your phone](/docs/en/remote-control#mobile-push-notifications) when it decides to | Remote, desktop, and notifications | Any file |
| [`allowAllClaudeAiMcps`](#allowallclaudeaimcps) | Load the [claude.ai connectors](/docs/en/mcp#use-mcp-servers-from-claude-ai) Claude Code fetches itself alongside a deployed [`managed-mcp.json`](/docs/en/managed-mcp#exclusive-control-with-managed-mcp-json) | MCP | Managed |
| [`allowClaudeInChromeWithManagedMcp`](#allowclaudeinchromewithmanagedmcp) | Let the built-in [Claude in Chrome](/docs/en/chrome) server run alongside a deployed [`managed-mcp.json`](/docs/en/managed-mcp#exclusive-control-with-managed-mcp-json) | MCP | Managed |
| [`allowedAdminConsoleOrgUUIDs`](#allowedadminconsoleorguuids) | List the Enterprise Admin Console organizations whose settings a machine accepts | Authentication and providers | Managed |
| [`allowedChannelPlugins`](#allowedchannelplugins) | Replace the default allowlist of [channel plugins](/docs/en/channels#restrict-which-channel-plugins-can-run) that can push messages | Plugins and skills | Managed |
| [`allowedHttpHookUrls`](#allowedhttphookurls) | Limit which URLs [HTTP hooks](/docs/en/hooks) can target | Hooks and automation | Any file |
| [`allowedMcpConfigFlagServers`](#allowedmcpconfigflagservers) | Let an app such as Xcode pass an [MCP server](/docs/en/mcp) to Claude Code while the [`disableSideloadFlags`](#disablesideloadflags) setting is on | MCP | Managed |
| [`allowedMcpServers`](#allowedmcpservers) | Allowlist which [MCP servers](/docs/en/mcp) users can add | MCP | Any file |
| [`allowedProviders`](#allowedproviders) | Limit which [API providers](/docs/en/third-party-integrations) a machine may use | Authentication and providers | Managed |
| [`allowManagedHooksOnly`](#allowmanagedhooksonly) | Run only the [hooks](/docs/en/hooks) your organization deploys | Hooks and automation | Managed |
| [`allowManagedMcpServersOnly`](#allowmanagedmcpserversonly) | Make the managed [MCP](/docs/en/mcp) allowlist the only one that applies | MCP | Managed |
| [`allowManagedPermissionRulesOnly`](#allowmanagedpermissionrulesonly) | Limit which [permission rules](/docs/en/permissions#managed-settings) from developers' settings apply | Permission settings | Managed |
| [`allowMobileSimulatorToolsOutsideSandbox`](#allowmobilesimulatortoolsoutsidesandbox) | Let Claude use the [desktop](/docs/en/desktop) iOS Simulator pane where managed settings require the sandbox | Tools | Managed |
| [`allowNestedModelAccessUnderForceLogin`](#allownestedmodelaccessunderforcelogin) | Allow [`--nested-model-access`](/docs/en/self-hosted-environments-reference#runner-cli-flags) on a self-hosted runner host that restricts login | Authentication and providers | Managed |
| [`alwaysThinkingEnabled`](#alwaysthinkingenabled) | Turn [extended thinking](/docs/en/model-config#extended-thinking) off for every session | Model and responses | Any file |
| [`apiKeyHelper`](#apikeyhelper) | Generate the [API credential](/docs/en/authentication#credential-management) with your own command | Authentication and providers | Any file |
| [`appendPlugins`](#appendplugins) | Run your organization's [mods](/docs/en/plugins/mods/admin) after every mod a user installs | Plugins and skills | User or managed |
| [`askUserQuestionTimeout`](#askuserquestiontimeout) | Let an unanswered question [auto-continue](/docs/en/tools-reference#question-auto-continue-timeout) after idle time | Interface and terminal | User or managed |
| [`attribution`](#attribution) | Customize the attribution Claude Code adds to commits and pull requests | Git and attribution | Any file |
| [`attribution.commit`](#attribution-commit) | Change or hide the trailer Claude Code adds to commits | Git and attribution | Any file |
| [`attribution.pr`](#attribution-pr) | Change or hide the attribution line in pull request descriptions | Git and attribution | Any file |
| [`attribution.sessionUrl`](#attribution-sessionurl) | Omit the claude.ai session link from [cloud](/docs/en/claude-code-on-the-web) and [Remote Control](/docs/en/remote-control) commits | Git and attribution | Any file |
| [`attributionProject`](#attributionproject) | Name the claude.ai Project your usage is reported under | Privacy and telemetry | Any file |
| [`attributionProjectPolicy`](#attributionprojectpolicy) | Set your organization's default Project for usage reports | Privacy and telemetry | Managed |
| [`autoCompactEnabled`](#autocompactenabled) | Turn [automatic compaction](/docs/en/context-window) off or on | Memory and context | Any file |
| [`autoCompactWindow`](#autocompactwindow) | Set how full the context gets before Claude Code [compacts](/docs/en/context-window) | Memory and context | Any file |
| [`autoConnectIde`](#autoconnectide) | Connect to a running [VS Code](/docs/en/vs-code) or [JetBrains](/docs/en/jetbrains#from-external-terminals) IDE automatically from an external terminal | Global config settings | Global config |
| [`autoContinueAtUsageLimit`](#autocontinueatusagelimit) | Wait in the open session and [continue the task automatically](/docs/en/interactive-mode#wait-for-a-usage-limit-to-reset) after a claude.ai usage limit resets | Interface and terminal | User or managed |
| [`autoInstallIdeExtension`](#autoinstallideextension) | Let `/ide` install the [IDE extension](/docs/en/vs-code#install-the-extension) from an external terminal | Global config settings | Global config |
| [`autoMemoryDirectory`](#automemorydirectory) | Store [auto memory](/docs/en/memory#auto-memory) in a directory you choose | Memory and context | Any file |
| [`autoMemoryEnabled`](#automemoryenabled) | Turn [auto memory](/docs/en/memory#auto-memory) off or on | Memory and context | Any file |
| [`autoMode`](#automode) | Add your own allow and deny rules to the [auto mode](/docs/en/permission-modes#eliminate-prompts-with-auto-mode) classifier | Permission settings | User or managed |
| [`autoMode.classifyAllShell`](#automode-classifyallshell) | Turn off the Bash and PowerShell rules in your `permissions.allow` while the [auto mode classifier](/docs/en/permission-modes#what-the-classifier-blocks-by-default) reviews commands | Permission settings | User or managed |
| [`autoScrollEnabled`](#autoscrollenabled) | [Follow new output](/docs/en/fullscreen#auto-follow) to the bottom in fullscreen rendering | Interface and terminal | Any file |
| [`autoUpdatesChannel`](#autoupdateschannel) | Follow the stable [release channel](/docs/en/setup#configure-release-channel) instead of latest | Updates and versioning | Any file |
| [`availableModels`](#availablemodels) | [Restrict which models](/docs/en/model-config#restrict-model-selection) users can pick | Model and responses | Any file |
| [`availableModelsMatch`](#availablemodelsmatch) | Make each `availableModels` model ID entry [permit only the version it names](/docs/en/model-config#block-specific-models-or-versions) | Model and responses | Managed |
| [`awaySummaryEnabled`](#awaysummaryenabled) | Turn off the [session recap](/docs/en/interactive-mode#session-recap) shown when you come back to the terminal | Remote, desktop, and notifications | Any file |
| [`awsAuthRefresh`](#awsauthrefresh) | Refresh expired [Bedrock credentials](/docs/en/amazon-bedrock#advanced-credential-configuration) in `.aws` with your own command | Authentication and providers | Any file |
| [`awsCredentialExport`](#awscredentialexport) | Supply [Bedrock credentials](/docs/en/amazon-bedrock#advanced-credential-configuration) as JSON from your own command | Authentication and providers | Any file |
| [`axScreenReader`](#axscreenreader) | Render [screen-reader-friendly output](/docs/en/accessibility) | Interface and terminal | User or managed |
| [`bashEditDiffEnabled`](#basheditdiffenabled) | Record the [files that changed while a Bash command ran](/docs/en/hooks#bash) in every permission mode | Interface and terminal | User or managed |
| [`bashOutputMaxChars`](#bashoutputmaxchars) | Set how much of a successful command's [output](/docs/en/tools-reference#output-limits) Claude receives inline | Memory and context | Any file |
| [`blockedMarketplaces`](#blockedmarketplaces) | Block [plugin marketplace](/docs/en/plugins/overview) sources for your organization | Plugins and skills | Managed |
| [`browserExternalPageTools`](#browserexternalpagetools) | Keep Claude's tools off external pages in the [desktop](/docs/en/desktop) Browser pane | Tools | Managed |
| [`channelsEnabled`](#channelsenabled) | Allow [channels](/docs/en/channels#enable-channels-for-your-organization) for your organization | Plugins and skills | Managed |
| [`claudeInChromeDefaultEnabled`](#claudeinchromedefaultenabled) | Turn on [Chrome integration](/docs/en/chrome) when a session starts, in the interactive CLI and the VS Code extension | Global config settings | Global config |
| [`claudeMd`](#claudemd) | Inject organization-wide [CLAUDE.md](/docs/en/memory#deploy-organization-wide-claude-md) instructions from managed settings | Memory and context | Managed |
| [`claudeMdExcludes`](#claudemdexcludes) | Skip specific [CLAUDE.md](/docs/en/memory#exclude-specific-claude-md-files) files when memory loads | Memory and context | Any file |
| [`cleanupPeriodDays`](#cleanupperioddays) | Choose how many days Claude Code keeps [transcripts](/docs/en/data-usage#data-retention) before deleting them | Privacy and telemetry | Any file |
| [`companyAnnouncements`](#companyannouncements) | Show your organization's announcements at startup | Interface and terminal | Any file |
| [`copyFullResponse`](#copyfullresponse) | Make [`/copy`](/docs/en/commands) copy the full response without showing the picker | Global config settings | Global config |
| [`copyOnSelect`](#copyonselect) | Turn off automatic copying of text you select with the mouse in [fullscreen rendering](/docs/en/fullscreen#use-the-mouse) and agent view | Global config settings | Global config |
| [`crossSessionInbound`](#crosssessioninbound) | Choose whether Claude Code delivers [cross-session messages](/docs/en/cross-session-messaging#control-inbound-messages), shows a notice without delivering them, or refuses them | Agents, sessions, and worktrees | Any file |
| [`customHeadersHelper`](#customheadershelper) | Generate rotating HTTP headers for a [gateway](/docs/en/llm-gateway) with your own command | Authentication and providers | User or managed |
| [`defaultShell`](#defaultshell) | Choose whether Bash or PowerShell runs the shell commands you type with the [`!` prefix](/docs/en/interactive-mode#shell-mode-with-prefix) | Interface and terminal | Any file |
| [`defaultToAgentsView`](#defaulttoagentsview) | Open [agent view](/docs/en/agent-view) instead of a new conversation when you run `claude` with no arguments | Global config settings | Global config |
| [`deniedMcpServers`](#deniedmcpservers) | Block specific [MCP servers](/docs/en/mcp) by URL, command, or name | MCP | Any file |
| [`deniedModels`](#deniedmodels) | [Block specific models](/docs/en/model-config#block-specific-models-or-versions), even ones `availableModels` permits | Model and responses | Managed |
| [`desktopMcpServersListScope`](#desktopmcpserverslistscope) | Choose where the managed [MCP](/docs/en/mcp) lists apply to servers added in the [desktop app](/docs/en/desktop) | MCP | Managed |
| [`desktopSessionCleanupPeriodDays`](#desktopsessioncleanupperioddays) | Set an age limit in days for transcripts from Claude Desktop's Code tab | Privacy and telemetry | User or managed |
| [`dialogExpiry`](#dialogexpiry) | Set how long Claude Code waits for [Remote Control](/docs/en/remote-control) or an SDK host to answer a forwarded dialog before it cancels the dialog | Interface and terminal | User or managed |
| [`diffTool`](#difftool) | Choose whether Claude's proposed file changes open in the [VS Code](/docs/en/vs-code) or [JetBrains](/docs/en/jetbrains#features) diff viewer or stay in the terminal | Global config settings | Global config |
| [`disableAgentView`](#disableagentview) | Turn off background agents and [agent view](/docs/en/agent-view) | Agents, sessions, and worktrees | Any file |
| [`disableAllHooks`](#disableallhooks) | Turn off [hooks](/docs/en/hooks), a custom [status line](/docs/en/statusline), and a custom [`@` file suggestion](/docs/en/interactive-mode#quick-commands) command at once | Hooks and automation | Any file |
| [`disableArtifact`](#disableartifact) | Deprecated; use `enableArtifact` to turn the [Artifact tool](/docs/en/artifacts) off | Remote, desktop, and notifications | Any file |
| [`disableAutoMode`](#disableautomode) | Remove [auto mode](/docs/en/permission-modes#eliminate-prompts-with-auto-mode) from the permission mode cycle | Permission settings | Any file |
| [`disableBrowserExternalNavigation`](#disablebrowserexternalnavigation) | Limit the [desktop](/docs/en/desktop) Browser pane to localhost for both users and Claude | Tools | Managed |
| [`disableBundledSkills`](#disablebundledskills) | Turn off [bundled skills](/docs/en/skills#bundled-skills) and [bundled workflows](/docs/en/workflows#bundled-workflows) | Plugins and skills | Any file |
| [`disableClaudeAiConnectors`](#disableclaudeaiconnectors) | Turn off [claude.ai connectors](/docs/en/mcp#disable-claude-ai-connectors) so Claude Code doesn't fetch them | MCP | Any file |
| [`disableCommandPluginSources`](#disablecommandpluginsources) | Block [plugins](/docs/en/plugins/overview) that install by running a marketplace-declared command | Plugins and skills | Managed |
| [`disableDeepLinkRegistration`](#disabledeeplinkregistration) | Stop Claude Code from registering the [`claude-cli://` handler](/docs/en/deep-links) | Remote, desktop, and notifications | Any file |
| [`disableDesktopLocalSessions`](#disabledesktoplocalsessions) | Turn off [Desktop Code sessions](/docs/en/desktop#local-sessions-on-managed-devices) that run on the device, leaving cloud sessions and SSH sessions to other hosts available | Remote, desktop, and notifications | Managed |
| [`disableDirectMcpSkills`](#disabledirectmcpskills) | Turn [skills from MCP servers](/docs/en/mcp#turn-on-skills-for-an-organization) other than connectors on or off for your organization | MCP | Managed |
| [`disabledMcpjsonServers`](#disabledmcpjsonservers) | Reject specific servers from a project's [`.mcp.json`](/docs/en/mcp#project-scope) | MCP | Any file |
| [`disableMobileSimulatorTools`](#disablemobilesimulatortools) | Block Claude's tools in the [desktop](/docs/en/desktop) iOS Simulator pane | Tools | Managed |
| [`disableRemoteControl`](#disableremotecontrol) | Turn off [Remote Control](/docs/en/remote-control) | Remote, desktop, and notifications | Any file |
| [`disableRemotePreviewScripts`](#disableremotepreviewscripts) | Turn off scripts in HTML files that developers open in the [desktop](/docs/en/desktop#preview-html-files-in-ssh-and-wsl-sessions) app's SSH and WSL sessions | Remote, desktop, and notifications | Managed |
| [`disableSideloadFlags`](#disablesideloadflags) | Reject the CLI flags that sideload [plugins](/docs/en/plugins/overview), [subagents](/docs/en/sub-agents), and [MCP servers](/docs/en/mcp) | Enterprise and managed settings | Managed |
| [`disableSkillShellExecution`](#disableskillshellexecution) | Stop [skills](/docs/en/skills) and custom commands from running inline shell | Plugins and skills | Any file |
| [`disableWindowsBashCommandSplit`](#disablewindowsbashcommandsplit) | On Windows, stop Claude Code from splitting a long [Bash command](/docs/en/tools-reference#bash-tool-behavior) into multiple arguments | Enterprise and managed settings | Managed |
| [`disableWorkflows`](#disableworkflows) | Turn [dynamic workflows](/docs/en/workflows) off for everyone; use `enableWorkflows` for yourself | Hooks and automation | Any file |
| [`editorMode`](#editormode) | Use [vim key bindings](/docs/en/interactive-mode#vim-editor-mode) in the input prompt | Interface and terminal | Any file |
| [`effortLevel`](#effortlevel) | Set a default [effort level](/docs/en/model-config#adjust-effort-level) for models without a saved level of their own | Model and responses | Any file |
| [`emojiCompletionEnabled`](#emojicompletionenabled) | Turn off [`:shortcode:` emoji suggestions and replacement](/docs/en/interactive-mode#emoji-shortcodes) in the prompt input | Interface and terminal | Any file |
| [`enableAllProjectMcpServers`](#enableallprojectmcpservers) | Approve every server in project [`.mcp.json`](/docs/en/mcp#project-server-approvals-and-workspace-trust) files without a prompt | MCP | Any file |
| [`enableArtifact`](#enableartifact) | Turn the [Artifact tool](/docs/en/artifacts) off by setting `false` in any file; no other file can turn it back on | Remote, desktop, and notifications | Any file |
| [`enabledMcpjsonServers`](#enabledmcpjsonservers) | Approve specific servers from a project's [`.mcp.json`](/docs/en/mcp#project-server-approvals-and-workspace-trust) | MCP | Any file |
| [`enabledPlugins`](#enabledplugins) | Turn individual [plugins](/docs/en/plugins/overview) on or off per scope | Plugins and skills | Any file |
| [`enableWorkflows`](#enableworkflows) | Turn [dynamic workflows](/docs/en/workflows) on or off, overriding your plan's default | Hooks and automation | Any file |
| [`enforceAnthropicSignIn`](#enforceanthropicsignin) | Require a claude.ai login on Anthropic's API, or an Enterprise Admin Console sign-in | Authentication and providers | Managed |
| [`enforceAvailableModels`](#enforceavailablemodels) | Keep the [`/model` Default choice](/docs/en/model-config#enforce-the-allowlist-for-the-default-model) inside your `availableModels` allowlist | Model and responses | Any file |
| [`env`](#env) | Set [environment variables](/docs/en/env-vars#in-settings-files) for every session and its subprocesses | Memory and context | Any file |
| [`externalEditorContext`](#externaleditorcontext) | Show Claude's last response as comments when you press [Ctrl+G](/docs/en/interactive-mode#general-controls) to edit | Global config settings | Global config |
| [`extraKnownMarketplaces`](#extraknownmarketplaces) | Register [marketplaces](/docs/en/plugins/overview#get-plugins-from-a-marketplace) for a repository or an organization | Plugins and skills | Any file |
| [`fallbackModel`](#fallbackmodel) | Name [backup models](/docs/en/model-config#fallback-model-chains) for when the primary is overloaded | Model and responses | Any file |
| [`fastMode`](#fastmode) | Turn [fast mode](/docs/en/fast-mode) on for sessions where it's available | Model and responses | Any file |
| [`fastModePerSessionOptIn`](#fastmodepersessionoptin) | Require developers to turn [fast mode](/docs/en/fast-mode) on each session | Model and responses | Any file |
| [`feedbackDrafts`](#feedbackdrafts) | Removed on December 7, 2026, together with [Claude-drafted feedback](/docs/en/tools-reference#sendfeedback-tool-behavior) | Privacy and telemetry | User or managed |
| [`feedbackSurveyRate`](#feedbacksurveyrate) | Change how often the [session quality survey](/docs/en/data-usage#session-quality-surveys) appears | Privacy and telemetry | Any file |
| [`fileCheckpointingEnabled`](#filecheckpointingenabled) | Turn the file snapshots that [`/rewind`](/docs/en/checkpointing) restores off or on | Memory and context | Any file |
| [`fileSuggestion`](#filesuggestion) | Supply [`@` file autocomplete](/docs/en/interactive-mode#quick-commands) from your own command | Interface and terminal | Any file |
| [`footerLinksRegexes`](#footerlinksregexes) | Turn issue or review IDs in output into clickable links below the input box | Interface and terminal | User or managed |
| [`forceLoginGatewayUrl`](#forcelogingatewayurl) | Set the [gateway URL](/docs/en/claude-apps-gateway#set-the-gateway-url) the login screen connects to | Authentication and providers | User or managed |
| [`forceLoginMethod`](#forceloginmethod) | [Restrict login](/docs/en/authentication#restrict-login-to-your-organization) to claude.ai, Claude Console, or a [cloud gateway](/docs/en/claude-apps-gateway) | Authentication and providers | Any file |
| [`forceLoginOrgUUID`](#forceloginorguuid) | [Pin claude.ai logins to your organization](/docs/en/authentication#restrict-login-to-your-organization); only managed settings enforce it | Authentication and providers | Any file |
| [`forceRemoteSettingsRefresh`](#forceremotesettingsrefresh) | Block startup until [server-managed settings](/docs/en/server-managed-settings) are freshly fetched, in sessions that fetch them | Enterprise and managed settings | Managed |
| [`gatewayInternalNetworks`](#gatewayinternalnetworks) | Let `/login` reach a [cloud gateway](/docs/en/claude-apps-gateway#allow-a-gateway-on-public-address-space-you-own) on public IPv4 space your organization uses internally | Authentication and providers | Managed |
| [`gcpAuthRefresh`](#gcpauthrefresh) | Refresh [Google Cloud credentials](/docs/en/google-vertex-ai#advanced-credential-configuration) with your own command | Authentication and providers | Any file |
| [`hooks`](#hooks) | Run your own commands as [hooks](/docs/en/hooks) at points in Claude Code's lifecycle | Hooks and automation | Any file |
| [`httpHookAllowedEnvVars`](#httphookallowedenvvars) | Limit which environment variables [HTTP hooks](/docs/en/hooks#http-hook-fields) can put in headers | Hooks and automation | Any file |
| [`idleCompaction`](#idlecompaction) | Stop Claude Code from compacting a long conversation that you've stepped away from | Memory and context | Any file |
| [`includeCoAuthoredBy`](#includecoauthoredby) | Deprecated; use `attribution` to hide or change commit and PR attribution | Git and attribution | Any file |
| [`includeGitInstructions`](#includegitinstructions) | Remove the built-in commit and PR instructions from Claude's context | Git and attribution | Any file |
| [`inferenceIdpOidc`](#inferenceidpoidc) | Have developers sign in to your [LLM gateway](/docs/en/llm-gateway) with their company accounts | Authentication and providers | Managed |
| [`inputNeededNotifEnabled`](#inputneedednotifenabled) | Get a [push notification](/docs/en/remote-control#mobile-push-notifications) when Claude is waiting on you | Remote, desktop, and notifications | Any file |
| [`isolatePeerMachines`](#isolatepeermachines) | Require your approval before Claude [messages one of your sessions on another machine](/docs/en/cross-session-messaging#require-approval-for-cross-machine-messages) | Agents, sessions, and worktrees | Any file |
| [`keybindingFlavor`](#keybindingflavor) | Deprecated and has no effect; the word-editing shortcuts always [follow readline conventions](/docs/en/interactive-mode#make-ctrl-w-delete-back-to-whitespace) | Interface and terminal | Any file |
| [`language`](#language) | Have Claude respond in a language other than English | Model and responses | Any file |
| [`leftArrowOpensAgents`](#leftarrowopensagents) | Turn off the `←` shortcut that [backgrounds the session and opens agent view](/docs/en/agent-view#switch-sessions-without-leaving-the-terminal) | Global config settings | Global config |
| [`managedMcpServers`](#managedmcpservers) | Provide remote [MCP servers](/docs/en/managed-mcp#provide-servers-through-managed-settings) to every user alongside the ones they add | MCP | Managed |
| [`managedSourcesBehavior`](#managedsourcesbehavior) | Compose every [managed source](/docs/en/managed-settings#how-claude-code-combines-managed-sources) you deploy instead of using the highest-priority one alone | Enterprise and managed settings | Managed |
| [`maxEffortLevel`](#maxeffortlevel) | Cap the [effort level](/docs/en/model-config#adjust-effort-level) for every model or per model, on every provider | Model and responses | Any file |
| [`maxProseWidth`](#maxprosewidth) | Cap how wide the prose in Claude's responses runs in a wide terminal | Interface and terminal | Any file |
| [`minimumVersion`](#minimumversion) | Keep [auto-updates](/docs/en/setup#pin-a-minimum-version) from installing anything below a version | Updates and versioning | Any file |
| [`model`](#model) | Change the [model](/docs/en/model-config#setting-your-model) Claude Code starts with | Model and responses | Any file |
| [`modelOverrides`](#modeloverrides) | [Map model IDs](/docs/en/model-config#override-model-ids-per-version) to your provider's IDs, such as Bedrock ARNs | Model and responses | Any file |
| [`modelPicker`](#modelpicker) | Choose which models the [`/model` picker](/docs/en/model-config#setting-your-model) lists, in your own order and with your own labels | Model and responses | User or managed |
| [`modelPricing`](#modelpricing) | Report spend at your organization's contracted rates instead of list price | Model and responses | Managed |
| [`modelSettings`](#modelsettings) | Keep a saved [effort level](/docs/en/model-config#adjust-effort-level) or [auto-compact window](/docs/en/model-config#set-the-auto-compact-window) per model, or cap one model's effort | Model and responses | Any file |
| [`otelHeadersHelper`](#otelheadershelper) | Generate rotating [OpenTelemetry](/docs/en/monitoring-usage#dynamic-headers) headers with your own command | Authentication and providers | Any file |
| [`outputStyle`](#outputstyle) | Change Claude's role, tone, and output format with an [output style](/docs/en/output-styles) | Model and responses | Any file |
| [`parentSettingsBehavior`](#parentsettingsbehavior) | When you deploy [managed settings](/docs/en/managed-settings), apply or drop the restrictions that an [SDK or IDE host](/docs/en/managed-settings#let-an-embedding-host-add-policy) passes | Enterprise and managed settings | Managed |
| [`permissionExplainerEnabled`](#permissionexplainerenabled) | Removed in v2.1.257, together with the `Ctrl+E` command explanation on shell permission prompts | Global config settings | Global config |
| [`permissions`](#permissions) | Set allow, ask, and deny rules and the default [permission mode](/docs/en/permission-modes) | Permission settings | Any file |
| [`permissions.additionalDirectories`](#permissions-additionaldirectories) | Give Claude file access to [directories outside the current one](/docs/en/permissions#working-directories) | Permission settings | Any file |
| [`permissions.allow`](#permissions-allow) | Approve listed [tool uses](/docs/en/permissions#permission-rule-syntax) without a prompt | Permission settings | Any file |
| [`permissions.ask`](#permissions-ask) | Prompt before listed [tool uses](/docs/en/permissions#permission-rule-syntax) | Permission settings | Any file |
| [`permissions.blockReadsExemptPaths`](#permissions-blockreadsexemptpaths) | Exempt folders or files from the [block on reads outside the working directories](#permissions-blockreadsoutsideworkingdirectories) | Permission settings | Host only |
| [`permissions.blockReadsOutsideWorkingDirectories`](#permissions-blockreadsoutsideworkingdirectories) | Make the file tools refuse reads outside the [working directories](/docs/en/permissions#working-directories) in every permission mode | Permission settings | Any file |
| [`permissions.blockWritesOutsideWorkingDirectories`](#permissions-blockwritesoutsideworkingdirectories) | Make the `Write`, `Edit`, and `NotebookEdit` tools refuse paths outside the [working directories](/docs/en/permissions#working-directories) in every permission mode, apart from [some of Claude Code's own files](#what-the-write-block-refuses-and-what-stays-writable) | Permission settings | Any file |
| [`permissions.defaultMode`](#permissions-defaultmode) | Set the default [permission mode](/docs/en/permission-modes#which-mode-a-session-starts-in) for new sessions | Permission settings | Any file |
| [`permissions.deny`](#permissions-deny) | Block listed [tool uses](/docs/en/permissions#permission-rule-syntax) | Permission settings | Any file |
| [`permissions.denyInsteadOfPrompting`](#permissions-denyinsteadofprompting) | Deny tool calls that would wait on a [permission prompt](/docs/en/permissions#permission-system), so a session nobody is watching keeps working | Permission settings | User or managed |
| [`permissions.disableBypassPermissionsMode`](#permissions-disablebypasspermissionsmode) | Turn off [bypassPermissions mode](/docs/en/permission-modes#skip-all-checks-with-bypasspermissions-mode) | Permission settings | Any file |
| [`plansDirectory`](#plansdirectory) | Choose where [plan mode](/docs/en/permission-modes#analyze-before-you-edit-with-plan-mode) writes plan files | Memory and context | Any file |
| [`pluginConfigs`](#pluginconfigs) | Store the answers you gave a [plugin](/docs/en/plugins/overview)'s configuration dialog | Plugins and skills | User or managed |
| [`pluginSuggestionMarketplaces`](#pluginsuggestionmarketplaces) | Choose which [marketplaces](/docs/en/plugins/org#restrict-what-users-can-install) can surface plugin install suggestions in `/plugin` | Plugins and skills | Managed |
| [`pluginTrustMessage`](#plugintrustmessage) | Add your own text to the [plugin](/docs/en/plugins/overview) trust warning | Plugins and skills | Managed |
| [`policyHelper`](#policyhelper) | Run an executable that computes [managed settings](/docs/en/managed-settings#compute-the-policy-with-a-helper-program) at startup | Enterprise and managed settings | Managed |
| [`policyHelper.path`](#policyhelper-path) | Name the [helper executable](/docs/en/managed-settings#compute-the-policy-with-a-helper-program) Claude Code runs | Enterprise and managed settings | Managed |
| [`policyHelper.refreshIntervalMs`](#policyhelper-refreshintervalms) | Re-run the [helper](/docs/en/managed-settings#compute-the-policy-with-a-helper-program) in the background on an interval | Enterprise and managed settings | Managed |
| [`policyHelper.timeoutMs`](#policyhelper-timeoutms) | Set how long Claude Code waits for the [helper](/docs/en/managed-settings#compute-the-policy-with-a-helper-program) | Enterprise and managed settings | Managed |
| [`precomputeCompactionEnabled`](#precomputecompactionenabled) | Stop Claude Code from writing the [compaction](/docs/en/context-window) summary in the background before your context fills up | Memory and context | Any file |
| [`preferredNotifChannel`](#preferrednotifchannel) | Choose a [terminal bell or desktop notification](/docs/en/terminal-config#get-a-terminal-bell-or-notification) for task completion | Remote, desktop, and notifications | Any file |
| [`prefersReducedMotion`](#prefersreducedmotion) | [Reduce or turn off](/docs/en/accessibility#accessibility-settings) spinner, shimmer, and flash animations | Interface and terminal | Any file |
| [`prependPlugins`](#prependplugins) | Run your organization's [mods](/docs/en/plugins/mods/admin) before every mod a user installs | Plugins and skills | User or managed |
| [`processWrapper`](#processwrapper) | Run Claude Code's background processes through a [corporate launcher](/docs/en/corporate-launcher) on macOS and Linux | Agents, sessions, and worktrees | User or managed |
| [`promptCacheTtl`](#promptcachettl) | Choose the [prompt cache lifetime](/docs/en/prompt-caching#cache-lifetime) for the main conversation | Model and responses | Any file |
| [`promptSuggestionEnabled`](#promptsuggestionenabled) | Hide the grayed-out [prompt suggestions](/docs/en/interactive-mode#prompt-suggestions) in the input box | Interface and terminal | Any file |
| [`prStatusFooterEnabled`](#prstatusfooterenabled) | Turn off the prompt footer's [PR review status](/docs/en/interactive-mode#pr-review-status) badge and the pull request check behind it | Global config settings | Global config |
| [`prUrlTemplate`](#prurltemplate) | Point PR links at an internal code-review tool instead of github.com | Git and attribution | Any file |
| [`remote.defaultEnvironmentId`](#remote-defaultenvironmentid) | Pick the default [cloud environment](/docs/en/cloud-environments) for `claude --cloud`; a self-hosted `ccpool_` ID is read only from user and managed settings and `--settings` | Remote, desktop, and notifications | Any file |
| [`remoteControlAtStartup`](#remotecontrolatstartup) | Connect [Remote Control](/docs/en/remote-control#enable-remote-control-for-all-sessions) automatically when a session starts | Remote, desktop, and notifications | Any file |
| [`requiredMaximumVersion`](#requiredmaximumversion) | [Refuse to start](/docs/en/setup#pin-a-minimum-version) on a version newer than your organization allows | Updates and versioning | Managed |
| [`requiredMinimumVersion`](#requiredminimumversion) | [Refuse to start](/docs/en/setup#pin-a-minimum-version) on a version older than your organization requires | Updates and versioning | Managed |
| [`respectGitignore`](#respectgitignore) | Keep gitignored files out of the [`@` file picker](/docs/en/interactive-mode#quick-commands) | Interface and terminal | Any file |
| [`respondToBashCommands`](#respondtobashcommands) | Stop Claude from responding after a [`!` shell command](/docs/en/interactive-mode#shell-mode-with-prefix) runs | Interface and terminal | Any file |
| [`sandbox`](#sandbox) | [Isolate Bash commands](/docs/en/sandboxing) from your filesystem and network on macOS, Linux, and WSL2 | Sandbox settings | Any file |
| [`sandbox.allowAppleEvents`](#sandbox-allowappleevents) | Let [sandboxed](/docs/en/sandboxing) commands send Apple Events on macOS | Sandbox settings | User or managed |
| [`sandbox.allowNestedUserNamespaces`](#sandbox-allownestedusernamespaces) | Let [sandboxed](/docs/en/sandbox-troubleshooting#chromium-or-rootless-podman-fails-inside-the-sandbox-on-linux) commands create user namespaces on Linux and WSL2 | Sandbox settings | User or managed |
| [`sandbox.allowNewRepositories`](#sandbox-allownewrepositories) | Let [sandboxed](/docs/en/sandboxing) commands clone or create Git repositories in your working directory on macOS | Sandbox settings | User or managed |
| [`sandbox.allowUnsandboxedCommands`](#sandbox-allowunsandboxedcommands) | Let Claude retry a blocked command outside the [sandbox](/docs/en/sandbox-setup#the-unsandboxed-retry-escape-hatch), or forbid it | Sandbox settings | Any file |
| [`sandbox.autoAllowBashIfSandboxed`](#sandbox-autoallowbashifsandboxed) | Run [sandboxed](/docs/en/sandbox-setup#auto-allow-mode) commands without a permission prompt | Sandbox settings | Any file |
| [`sandbox.bwrapPath`](#sandbox-bwrappath) | Point the [sandbox](/docs/en/sandboxing) at a bubblewrap binary outside `PATH` | Sandbox settings | Managed |
| [`sandbox.credentials`](#sandbox-credentials) | Deny or mask credential files and variables for [sandboxed](/docs/en/sandbox-setup#protect-credentials) commands | Sandbox settings | Any file |
| [`sandbox.credentials.allowPlaintextInject`](#sandbox-credentials-allowplaintextinject) | Let [masked credentials](#sandbox-credentials) reach plain HTTP services on trusted test networks | Sandbox settings | User or managed |
| [`sandbox.credentials.awsPairs`](#sandbox-credentials-awspairs) | Link custom-named AWS key variables into one credential for re-signing | Sandbox settings | User or managed |
| [`sandbox.credentials.envVars`](#sandbox-credentials-envvars) | Deny or mask an environment variable for [sandboxed](/docs/en/sandboxing) commands | Sandbox settings | Any file |
| [`sandbox.credentials.files`](#sandbox-credentials-files) | Block or mask reads of a credential file inside the [sandbox](/docs/en/sandboxing) | Sandbox settings | Any file |
| [`sandbox.credentials.preset`](#sandbox-credentials-preset) | Choose whether the [sandbox](/docs/en/sandbox-reference#credentials-hidden-by-default) hides common credential locations such as `~/.ssh` and `~/.aws` | Sandbox settings | User or managed |
| [`sandbox.credentials.sigv4`](#sandbox-credentials-sigv4) | Choose whether streaming, presigned, or SigV4A AWS requests fail or pass through | Sandbox settings | User or managed |
| [`sandbox.enabled`](#sandbox-enabled) | Turn on [Bash sandboxing](/docs/en/sandbox-setup#get-started) on macOS, Linux, and WSL2 | Sandbox settings | Any file |
| [`sandbox.enableWeakerNestedSandbox`](#sandbox-enableweakernestedsandbox) | Run the Linux [sandbox](/docs/en/sandboxing) inside an unprivileged container | Sandbox settings | Any file |
| [`sandbox.enableWeakerNetworkIsolation`](#sandbox-enableweakernetworkisolation) | Let `gh`, `gcloud`, and `terraform` verify TLS behind a MITM proxy inside the [sandbox](/docs/en/sandbox-troubleshooting#go-based-clis-fail-tls-verification-on-macos) on macOS | Sandbox settings | Any file |
| [`sandbox.excludedCommands`](#sandbox-excludedcommands) | Name commands Claude Code can run outside the [sandbox](/docs/en/sandboxing) | Sandbox settings | Any file |
| [`sandbox.failIfUnavailable`](#sandbox-failifunavailable) | Refuse to start when the [sandbox](/docs/en/sandboxing) fails its startup check, except in an Anthropic-hosted environment | Sandbox settings | Any file |
| [`sandbox.filesystem`](#sandbox-filesystem) | Control which paths [sandboxed](/docs/en/sandbox-reference#filesystem-isolation) commands can read and write | Sandbox settings | Any file |
| [`sandbox.filesystem.allowManagedReadPathsOnly`](#sandbox-filesystem-allowmanagedreadpathsonly) | Honor `allowRead` entries only from [managed settings](/docs/en/sandbox-admin-config#keep-developers-from-widening-the-policy) | Sandbox settings | Managed |
| [`sandbox.filesystem.allowRead`](#sandbox-filesystem-allowread) | Restore read access inside a region that [`denyRead`](#sandbox-filesystem-denyread) blocks or that's hidden by default | Sandbox settings | Any file |
| [`sandbox.filesystem.allowWrite`](#sandbox-filesystem-allowwrite) | Add paths [sandboxed](/docs/en/sandboxing) commands can write to | Sandbox settings | Any file |
| [`sandbox.filesystem.ask`](#sandbox-filesystem-ask) | List paths to approve before [sandboxed](/docs/en/sandboxing) commands use them | Sandbox settings | Any file |
| [`sandbox.filesystem.denyRead`](#sandbox-filesystem-denyread) | Block [sandboxed](/docs/en/sandboxing) commands from reading specific paths | Sandbox settings | Any file |
| [`sandbox.filesystem.denyWrite`](#sandbox-filesystem-denywrite) | Block [sandboxed](/docs/en/sandboxing) commands from writing to specific paths | Sandbox settings | Any file |
| [`sandbox.filesystem.disabled`](#sandbox-filesystem-disabled) | Turn off filesystem isolation while keeping network isolation | Sandbox settings | User or managed |
| [`sandbox.ignoreViolations`](#sandbox-ignoreviolations) | Silence violation reports for paths a command is expected to probe | Sandbox settings | Any file |
| [`sandbox.network`](#sandbox-network) | Control which hosts, ports, and sockets [sandboxed](/docs/en/sandbox-setup#network-isolation) commands reach | Sandbox settings | Any file |
| [`sandbox.network.allowAllUnixSockets`](#sandbox-network-allowallunixsockets) | Let [sandboxed](/docs/en/sandboxing) commands connect to every Unix socket | Sandbox settings | Any file |
| [`sandbox.network.allowedDomains`](#sandbox-network-alloweddomains) | Pre-allow domains so [sandboxed](/docs/en/sandboxing) commands don't prompt for them | Sandbox settings | Any file |
| [`sandbox.network.allowLocalBinding`](#sandbox-network-allowlocalbinding) | Let [sandboxed](/docs/en/sandboxing) commands listen on network ports and connect to localhost on macOS | Sandbox settings | Any file |
| [`sandbox.network.allowMachLookup`](#sandbox-network-allowmachlookup) | Let [sandboxed](/docs/en/sandboxing) tools such as the iOS Simulator or Playwright reach their XPC services on macOS | Sandbox settings | Any file |
| [`sandbox.network.allowManagedDomainsOnly`](#sandbox-network-allowmanageddomainsonly) | Lock the network allowlist to [managed settings](/docs/en/sandbox-admin-config#keep-developers-from-widening-the-policy) | Sandbox settings | Managed |
| [`sandbox.network.allowUnixSockets`](#sandbox-network-allowunixsockets) | List Unix socket paths [sandboxed](/docs/en/sandboxing) commands can use on macOS | Sandbox settings | Any file |
| [`sandbox.network.deniedDomains`](#sandbox-network-denieddomains) | Block domains for [sandboxed](/docs/en/sandboxing) commands, even inside an allowed wildcard | Sandbox settings | Any file |
| [`sandbox.network.httpProxyPort`](#sandbox-network-httpproxyport) | Route [sandbox](/docs/en/sandboxing) HTTP traffic through your own proxy | Sandbox settings | Any file |
| [`sandbox.network.socksProxyPort`](#sandbox-network-socksproxyport) | Route [sandbox](/docs/en/sandboxing) SOCKS traffic through your own proxy | Sandbox settings | Any file |
| [`sandbox.network.strictAllowlist`](#sandbox-network-strictallowlist) | Deny hosts outside the [allowlist](/docs/en/sandbox-setup#network-isolation) instead of prompting | Sandbox settings | User or managed |
| [`sandbox.network.tlsTerminate`](#sandbox-network-tlsterminate) | Have the [sandbox](/docs/en/sandbox-setup#network-isolation) proxy terminate TLS so it can read HTTPS requests | Sandbox settings | User or managed |
| [`sandbox.ripgrep`](#sandbox-ripgrep) | Use your own ripgrep binary inside the [sandbox](/docs/en/sandboxing) | Sandbox settings | User or managed |
| [`sandbox.socatPath`](#sandbox-socatpath) | Point the [sandbox](/docs/en/sandboxing) proxy at a `socat` binary outside `PATH` | Sandbox settings | Managed |
| [`showClearContextOnPlanAccept`](#showclearcontextonplanaccept) | Show a "clear context" option on the [plan accept screen](/docs/en/permission-modes#review-and-approve-a-plan) | Interface and terminal | Any file |
| [`showNotificationPreviews`](#shownotificationpreviews) | Choose whether [desktop notifications](/docs/en/terminal-config#get-a-terminal-bell-or-notification) preview the conversation | Global config settings | Global config |
| [`showThinkingSummaries`](#showthinkingsummaries) | See summaries of Claude's [thinking](/docs/en/model-config#extended-thinking) instead of a collapsed stub | Model and responses | Any file |
| [`showTurnDuration`](#showturnduration) | Hide the "Cooked for" duration after each response | Interface and terminal | Any file |
| [`skillListingBudgetFraction`](#skilllistingbudgetfraction) | Reserve more or less context for the [skill listing](/docs/en/skills#skill-descriptions-are-cut-short) | Memory and context | Any file |
| [`skillListingMaxDescChars`](#skilllistingmaxdescchars) | Cap each skill's description length in the [skill listing](/docs/en/skills#skill-descriptions-are-cut-short) | Memory and context | Any file |
| [`skillOverrides`](#skilloverrides) | [Hide or collapse a skill](/docs/en/skills#override-skill-visibility-from-settings) without editing its `SKILL.md` | Plugins and skills | Any file |
| [`skipAutoPermissionPrompt`](#skipautopermissionprompt) | Does nothing in v2.1.353 and later | Permission settings | User or managed |
| [`skipDangerousModePermissionPrompt`](#skipdangerousmodepermissionprompt) | Skip the confirmation dialog before [bypassPermissions mode](/docs/en/permission-modes#skip-all-checks-with-bypasspermissions-mode) | Permission settings | User, local, or managed |
| [`skipWebFetchPreflight`](#skipwebfetchpreflight) | Skip the [WebFetch hostname check](/docs/en/tools-reference#webfetch-tool-behavior) when Anthropic is unreachable | Privacy and telemetry | Any file |
| [`spellcheck`](#spellcheck) | Underline misspelled words in the prompt input with a [spell checker](/docs/en/interactive-mode#check-spelling-as-you-type) you install | Interface and terminal | User or managed |
| [`spinnerTipsEnabled`](#spinnertipsenabled) | Hide tips in the spinner while Claude works | Interface and terminal | Any file |
| [`spinnerTipsOverride`](#spinnertipsoverride) | Add your own tips to the spinner rotation, or replace the built-in tips | Interface and terminal | Any file |
| [`spinnerVerbs`](#spinnerverbs) | Add or replace the verbs shown while a turn runs | Interface and terminal | Any file |
| [`sshConfigs`](#sshconfigs) | Add [SSH connections](/docs/en/desktop-ssh-admin#pre-configure-ssh-connections-for-your-team) to the Desktop environment selector | Remote, desktop, and notifications | User or managed |
| [`sshHostAllowlist`](#sshhostallowlist) | Limit which hosts [Desktop SSH sessions](/docs/en/desktop-ssh-admin#restrict-which-ssh-hosts-users-can-connect-to) can reach | Remote, desktop, and notifications | Managed |
| [`sshHostCommands`](#sshhostcommands) | Add [SSH connections whose host comes from a command](/docs/en/desktop-ssh-admin#create-an-ssh-connection-from-a-command) to the Desktop environment selector | Remote, desktop, and notifications | User or managed |
| [`statusLine`](#statusline) | Run your own command to render a [status line](/docs/en/statusline) below the prompt | Interface and terminal | Any file |
| [`strictKnownMarketplaces`](#strictknownmarketplaces) | Allowlist the [marketplace](/docs/en/plugins/overview) sources users can add and install from | Plugins and skills | Managed |
| [`strictPluginOnlyCustomization`](#strictpluginonlycustomization) | Block [skills](/docs/en/skills), [agents](/docs/en/sub-agents), [hooks](/docs/en/hooks), and [MCP servers](/docs/en/mcp) from user and project sources | Plugins and skills | Managed |
| [`strictPluginOnlyCustomization.agents`](#strictpluginonlycustomization-agents) | Block [agents](/docs/en/sub-agents) from user and project sources | Plugins and skills | Managed |
| [`strictPluginOnlyCustomization.hooks`](#strictpluginonlycustomization-hooks) | Block [hooks](/docs/en/hooks) from user and project sources | Plugins and skills | Managed |
| [`strictPluginOnlyCustomization.mcp`](#strictpluginonlycustomization-mcp) | Block [MCP servers](/docs/en/mcp) from user and project sources | Plugins and skills | Managed |
| [`strictPluginOnlyCustomization.skills`](#strictpluginonlycustomization-skills) | Block [skills](/docs/en/skills) from user and project sources | Plugins and skills | Managed |
| [`subagentPromptCacheTtl`](#subagentpromptcachettl) | Choose the [prompt cache lifetime](/docs/en/prompt-caching#cache-lifetime) for subagents and other requests outside the main conversation | Model and responses | Any file |
| [`switchModelsOnFlag`](#switchmodelsonflag) | Switch models automatically or pause when a [safety classifier](/docs/en/model-config#ask-before-switching) flags a request | Model and responses | Any file |
| [`syncClaudeAiPlugins`](#syncclaudeaiplugins) | In terminal sessions, stop loading the [plugins enabled on your claude.ai account](/docs/en/plugins/loading#synced-plugins) and stop downloading new ones | Plugins and skills | User, local, or managed |
| [`syncClaudeAiSkills`](#syncclaudeaiskills) | In terminal sessions, stop downloading the [skills enabled on your claude.ai account](/docs/en/skills#how-synced-skills-behave) | Plugins and skills | User, local, or managed |
| [`syntaxHighlightingDisabled`](#syntaxhighlightingdisabled) | Turn off syntax highlighting in diffs and code blocks | Interface and terminal | Any file |
| [`taskOutputMaxChars`](#taskoutputmaxchars) | Removed in v2.1.277, together with the `TaskOutput` tool it sized | Memory and context | Any file |
| [`teammateDefaultModel`](#teammatedefaultmodel) | Removed in v2.1.234; see [Specify teammates and models](/docs/en/agent-teams#specify-teammates-and-models) for how Claude Code picks a teammate's model | Global config settings | Global config |
| [`teammateMode`](#teammatemode) | Choose how [agent team teammates display](/docs/en/agent-teams#choose-a-display-mode) | Agents, sessions, and worktrees | Any file |
| [`terminalProgressBarEnabled`](#terminalprogressbarenabled) | Hide the terminal progress bar in terminals that support it | Interface and terminal | Any file |
| [`terminalTitleFromRename`](#terminaltitlefromrename) | Stop [`/rename`](/docs/en/sessions#name-your-sessions) and `--name` from changing the terminal tab title | Interface and terminal | Any file |
| [`theme`](#theme) | Pick the interface [color theme](/docs/en/terminal-config#match-the-color-theme), built-in or custom | Interface and terminal | Any file |
| [`timeFormat`](#timeformat) | Show interface times on a 12-hour or 24-hour clock, in UTC, or with a `strftime` pattern | Interface and terminal | Any file |
| [`timeZone`](#timezone) | Show interface times in a time zone other than your system's | Interface and terminal | Any file |
| [`tui`](#tui) | Choose the [fullscreen](/docs/en/fullscreen) or classic terminal renderer | Interface and terminal | Any file |
| [`ultracode`](#ultracode) | Have Claude plan a [workflow](/docs/en/workflows#let-claude-decide-with-ultracode) for each substantive task without being asked | Model and responses | Any file |
| [`useAutoModeDuringPlan`](#useautomodeduringplan) | Let the [auto mode](/docs/en/permission-modes#eliminate-prompts-with-auto-mode) classifier review shell commands in [plan mode](/docs/en/permission-modes#analyze-before-you-edit-with-plan-mode); set `false` to get prompts instead | Permission settings | User, local, or managed |
| [`verbose`](#verbose) | Show [full tool output](/docs/en/cli-reference#cli-flags) instead of truncated summaries; `viewMode` takes precedence when both are set | Interface and terminal | Any file |
| [`viewMode`](#viewmode) | Start every session in [default, verbose, or focus view](/docs/en/cli-reference#cli-flags) | Interface and terminal | Any file |
| [`vimInsertModeRemaps`](#viminsertmoderemaps) | Map a two-key [INSERT-mode sequence](/docs/en/interactive-mode#remap-insert-mode-key-sequences) such as `jj` to Escape | Interface and terminal | User or managed |
| [`voice`](#voice) | Turn on [voice dictation](/docs/en/voice-dictation) and pick hold or tap mode | Interface and terminal | Any file |
| [`voiceEnabled`](#voiceenabled) | Turn on [voice dictation](/docs/en/voice-dictation) with the older single-key form | Interface and terminal | Any file |
| [`wheelScrollAccelerationEnabled`](#wheelscrollaccelerationenabled) | Turn off [mouse-wheel acceleration](/docs/en/fullscreen#mouse-wheel-scrolling) in fullscreen rendering | Interface and terminal | Any file |
| [`workflowKeywordTriggerEnabled`](#workflowkeywordtriggerenabled) | Let the word `ultracode` in a prompt start a [workflow](/docs/en/workflows); set `false` to type it without starting one | Hooks and automation | Any file |
| [`workflowSizeGuideline`](#workflowsizeguideline) | Set the agent count Claude aims for in [dynamic workflows](/docs/en/workflows) | Hooks and automation | Any file |
| [`worktree`](#worktree) | Configure how Claude Code creates Git [worktrees](/docs/en/worktrees) | Agents, sessions, and worktrees | Any file |
| [`worktree.baseRef`](#worktree-baseref) | Branch new [worktrees](/docs/en/worktrees) from the remote default branch or your local HEAD | Agents, sessions, and worktrees | Any file |
| [`worktree.bgIsolation`](#worktree-bgisolation) | Let background sessions edit the working copy without a [worktree](/docs/en/worktrees) | Agents, sessions, and worktrees | Any file |
| [`worktree.location`](#worktree-location) | Choose where [Desktop SSH sessions](/docs/en/desktop-ssh) create their worktrees on a remote machine | Agents, sessions, and worktrees | User |
| [`worktree.sparsePaths`](#worktree-sparsepaths) | Check out only the directories you need in each [worktree](/docs/en/worktrees) | Agents, sessions, and worktrees | Any file |
| [`worktree.symlinkDirectories`](#worktree-symlinkdirectories) | Symlink large directories into each [worktree](/docs/en/worktrees) instead of duplicating them | Agents, sessions, and worktrees | Any file |
| [`wslInheritsWindowsSettings`](#wslinheritswindowssettings) | Have WSL read [managed settings](/docs/en/managed-settings) from the Windows policy chain | Enterprise and managed settings | Managed |
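
Dotted keys in the index, such as `sandbox.network.allowedDomains`, name a path through nested JSON objects. This minimal sketch shows how `sandbox.enabled`, `sandbox.filesystem.denyRead`, and `sandbox.network.allowedDomains` might sit together in one file. The path `~/secrets` and the domain `example.com` are hypothetical placeholders, so check each key's entry for the values it accepts:

```json settings.json theme={null}
{
  "sandbox": {
    "enabled": true,
    "filesystem": {
      "denyRead": ["~/secrets"]
    },
    "network": {
      "allowedDomains": ["example.com"]
    }
  }
}
```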

## Model and responses

Choose which models Claude Code uses and how it responds. For how these settings interact with the `/model` command and environment variables, see [Model configuration](/docs/en/model-config).

### `advisorModel`

The advisor is deprecated and turns off starting in January 2027. Pick which model answers when Claude calls the server-side [advisor tool](/docs/en/advisor). Unset this key to turn the advisor off. The advisor model must be at least as capable as your main model. See [Choose an advisor model](/docs/en/advisor#choose-an-advisor-model) for the accepted pairings and what happens when you pick one that isn't accepted.

You don't usually edit this key by hand. Run `/advisor` to open a picker that shows the current choice, the models that can advise, and **No advisor**. Claude Code saves your pick to this key in `~/.claude/settings.json`. If you pick from a [Remote Control](/docs/en/remote-control) client or in a session attached to a remote worker, the pick applies to that session only and doesn't change this key.

If your account requires the [usage-credits consent](/docs/en/advisor#fable-advisor-and-usage-credits), accept it first by running `/model fable`. Until you do, picking Fable in `/advisor` saves nothing and Claude Code tells you to run `/model fable` first.

* **Scope**: [`Any file`](#scopes)
* **Type**: string, one of the aliases `"fable"`, `"opus"`, or `"sonnet"`, which resolve to Claude Code's current default version of that model family, or a full model ID such as `"claude-opus-5-5"`
* **Default**: unset, so the advisor is off
* **Per-session overrides**: `--advisor` takes precedence over this key for one session. [`CLAUDE_CODE_DISABLE_ADVISOR_TOOL`](/docs/en/env-vars) turns the advisor off, and this key can't turn it back on

```json settings.json theme={null}
{
  "advisorModel": "opus"
}
```

The key has no effect on providers where the advisor [isn't available](/docs/en/advisor#requirements), such as Amazon Bedrock. On Claude Platform on AWS or [Claude Models on Google Cloud (Anthropic managed)](/docs/en/claude-models-on-google-cloud-anthropic-managed), the key requires Claude Code v2.1.300 or later. `"fable"` requires [Fable access](/docs/en/advisor#choose-an-advisor-model).
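
An alias follows Claude Code's current default version of that model family. As a minimal sketch, assuming this model is available on your account and is an accepted pairing for your main model, a full model ID keeps the advisor on one version instead:

```json settings.json theme={null}
{
  "advisorModel": "claude-opus-5-5"
}
```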

### `alwaysThinkingEnabled`

Turn [extended thinking](/docs/en/model-config#extended-thinking) off for every session by setting this to `false`. Thinking is on by default, so `true` changes nothing. Most people set this through `/config` rather than by editing the file.

On models that always think, such as Opus 5.5, Sonnet 5.5, Haiku 5.5, and the Fable models, `false` has no effect. On [third-party providers](/docs/en/third-party-integrations), Claude Code omits the `thinking` parameter instead of turning thinking off, so adaptive-reasoning models may still think. On the Anthropic API with thinking turned off, Claude Code caps effort at `high` for models it knows [don't accept a higher level without thinking](/docs/en/errors#effort-isnt-available-with-thinking-turned-off), such as Opus 5.

* **Scope**: [`Any file`](#scopes)
* **Type**: Boolean
  * `true`: no effect; thinking is already on
  * `false`: Claude Code turns extended thinking off for every session
* **Default**: unset, so thinking is on for models that support it
* **Per-session overrides**: [`MAX_THINKING_TOKENS`](/docs/en/env-vars) takes precedence over this key for one session: `0` turns thinking off, under the same model and provider limits as `false`, and a positive value turns thinking on even when this key is `false`. On adaptive-reasoning models the number itself is ignored

```json settings.json theme={null}
{
  "alwaysThinkingEnabled": false
}
```

### `availableModels`

Restrict which models users can select for the main session, [subagents](/docs/en/sub-agents), [skills](/docs/en/skills), and the [advisor](/docs/en/advisor). When you set the list in managed settings, Claude Code applies it to `/model`, `--model`, and the `model` key in a developer's own files. With the default prefix matching, the Default option can still resolve to a model outside the list. To restrict the Default option too, see [`enforceAvailableModels`](#enforceavailablemodels).

* **Scope**: [`Any file`](#scopes). Deploy it in managed settings to enforce it for an organization.
* **Type**: array of model aliases or IDs
* **Default**: unset, so every model is available

This example lets users select only Sonnet and Haiku models:

```json settings.json theme={null}
{
  "availableModels": ["sonnet", "haiku"]
}
```

A model ID entry such as `"claude-opus-5"` also permits later versions that extend it, such as Opus 5.5. To block one of those versions, use [`deniedModels`](#deniedmodels). To make each model ID entry permit only the version it names, use [`availableModelsMatch`](#availablemodelsmatch). See [Restrict model selection](/docs/en/model-config#restrict-model-selection). For third-party provider IDs, see [Pin models for third-party deployments](/docs/en/model-config#pin-models-for-third-party-deployments).
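
As a minimal sketch of mixing the two entry types, assuming the default prefix matching and no `deniedModels` list, this managed file should permit Opus 5, later versions that extend its ID such as Opus 5.5, and the Haiku family:

```json managed-settings.json theme={null}
{
  "availableModels": ["claude-opus-5", "haiku"]
}
```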

### `availableModelsMatch`

Choose how [`availableModels`](#availablemodels) entries match model IDs. By default a model ID entry also permits later versions that extend it, so `"claude-opus-5"` permits Opus 5.5. Requires Claude Code v2.1.283 or later.

* **Scope**: [`Managed`](#scopes). Claude Code ignores the key in user, project, and local settings and in `--settings`, with a warning
* **Type**: string, one of:
  * `"prefix"`: a model ID entry permits its version and any model ID that extends it with another segment
  * `"exact"`: a model ID entry permits only the version it names, so `"claude-opus-5"` permits Opus 5 but not `claude-opus-5-5`
* **Default**: `"prefix"`

This example permits Opus 5 and Sonnet 5 and no later release of either:

```json managed-settings.json theme={null}
{
  "availableModels": ["claude-opus-5", "claude-sonnet-5"],
  "availableModelsMatch": "exact"
}
```

With `"exact"`, common entries and the Default option work as follows:

* **Dated IDs**: an entry such as `"claude-opus-4-5"` also permits its dated Anthropic model ID `claude-opus-4-5-20251101`
* **Family aliases**: an alias such as `"opus"` still permits the whole family unless [another entry names a model in that family](/docs/en/model-config#merge-behavior)
* **Ignored entries**: Claude Code ignores `best`, `opusplan`, and `default`
* **Default option**: it's [limited to the listed models](/docs/en/model-config#block-specific-models-or-versions) whenever the list names at least one model or family
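
These rules can be combined in one list. As a minimal sketch, assuming no other settings source names a Sonnet model, this file should permit Opus 4.5 (including `claude-opus-4-5-20251101`) and the whole Sonnet family, but no other Opus version:

```json managed-settings.json theme={null}
{
  "availableModels": ["claude-opus-4-5", "sonnet"],
  "availableModelsMatch": "exact"
}
```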

### `deniedModels`

Block specific models, even ones that an [`availableModels`](#availablemodels) allowlist permits. The key also works with no allowlist. Claude Code hides a blocked model from the `/model` picker and rejects it as a selection. The Default option [skips that model too](/docs/en/model-config#block-specific-models-or-versions). Requires Claude Code v2.1.283 or later.

* **Scope**: [`Managed`](#scopes). Claude Code ignores the key in user, project, and local settings and in `--settings`, with a warning
* **Type**: array of model aliases or IDs
  * A family alias such as `"opus"` blocks every model in that family
  * A model ID such as `"claude-opus-5-5"` blocks that version in every spelling, including dated and provider-specific IDs
  * A model ID with no minor version, such as `"claude-opus-5"`, also blocks later minor versions such as Opus 5.5. Write `"claude-opus-5-0"` to block Opus 5 alone
  * `best`, `opusplan`, and `default` entries are ignored
* **Default**: unset, so no model is blocked

This example permits Opus and Sonnet models and blocks Opus 5.5:

```json managed-settings.json theme={null}
{
  "availableModels": ["opus", "sonnet"],
  "deniedModels": ["claude-opus-5-5"]
}
```
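
The key also works without an allowlist. As a minimal sketch, assuming `availableModels` is unset, this file should block Opus 5 alone and leave Opus 5.5 and other models selectable, because the entry names the minor version:

```json managed-settings.json theme={null}
{
  "deniedModels": ["claude-opus-5-0"]
}
```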

See [Block specific models or versions](/docs/en/model-config#block-specific-models-or-versions).

### `effortLevel`

Set a default [effort level](/docs/en/model-config#adjust-effort-level) for models you haven't saved a level for. Lower levels are faster and cheaper on straightforward tasks, and higher levels reason more deeply on complex problems.

When you run `/effort low`, `medium`, `high`, or `xhigh` in an interactive session on your machine, Claude Code saves the level for the active model under [`modelSettings`](#modelsettings) rather than writing this key. Before v2.1.251, `/effort` wrote this key.

Within the same settings file, Claude Code uses a model's saved level rather than this key. [`modelSettings`](#modelsettings) states the cross-file precedence.

In a session attached to a remote worker, in a `-p` run, and in the Agent SDK, `/effort` applies to that session only. [Adjust effort level](/docs/en/model-config#adjust-effort-level) lists the interactive picks that also apply to that session only. The message that `/effort` prints tells you whether the level was saved or applied to the current session only.

* **Scope**: [`Any file`](#scopes)
* **Type**: string, one of:
  * `"low"`: the least reasoning, for short, scoped, latency-sensitive tasks that aren't intelligence-sensitive
  * `"medium"`: reduces token usage for cost-sensitive work that can trade off some intelligence
  * `"high"`: balances token usage and intelligence
  * `"xhigh"`: deeper reasoning at higher token spend
* **Default**: unset
* **Per-session overrides**: `--effort` takes precedence over this key for one session, and [`CLAUDE_CODE_EFFORT_LEVEL`](/docs/en/env-vars) takes precedence over both

```json settings.json theme={null}
{
  "effortLevel": "xhigh"
}
```

To set a default effort level for every model, add the `effortLevel` key to project, local, or managed settings, or to the settings you pass with the `--settings` flag. In your user settings file, `~/.claude/settings.json`, Claude Code ignores this key for Opus 5.5, Sonnet 5.5, Haiku 5.5, Fable 5.2, and newer models.
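
As a minimal sketch, assuming no `--effort` flag, `CLAUDE_CODE_EFFORT_LEVEL` variable, or higher-precedence setting overrides it, placing the key in the project file should give every model, including the newer ones, a `medium` default in that project:

```json .claude/settings.json theme={null}
{
  "effortLevel": "medium"
}
```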

### `enforceAvailableModels`

The `/model` picker has a **Default** option; see the [`default` model setting](/docs/en/model-config#default-model-setting) for the model it resolves to. An [`availableModels`](#availablemodels) allowlist limits the models you can name, but with the default [prefix matching](#availablemodelsmatch), **Default** can still resolve to a model outside the list. To restrict **Default** too, set this key to `true`.

When your organization deploys any managed settings, Claude Code reads this key from the managed source alone and ignores it in your other files.

For how this key applies to the startup model checks, see [Amazon Bedrock](/docs/en/amazon-bedrock#when-your-organization-enforces-a-model-allowlist) and [Google Cloud's Agent Platform](/docs/en/google-vertex-ai#when-your-organization-enforces-a-model-allowlist).

* **Scope**: [`Any file`](#scopes)
* **Type**: Boolean
  * `true`: a non-empty `availableModels` list [applies to **Default** too](/docs/en/model-config#enforce-the-allowlist-for-the-default-model)
  * `false`: this key doesn't change how **Default** resolves
* **Default**: `false`

This example restricts named selections to Sonnet and Haiku models and makes **Default** resolve to the first of them that is available:

```json settings.json theme={null}
{
  "availableModels": ["sonnet", "haiku"],
  "enforceAvailableModels": true
}
```

This key has no effect when `availableModels` is unset or empty. See [Enforce the allowlist for the Default model](/docs/en/model-config#enforce-the-allowlist-for-the-default-model). For [Claude apps gateway](/docs/en/claude-apps-gateway) sessions, see [Start sessions on a model the policy allows](/docs/en/claude-apps-gateway-config#start-sessions-on-a-model-the-policy-allows) instead. Requires Claude Code v2.1.175 or later.

### `fallbackModel`

Name backup models for Claude Code to try, in order, when your primary model is overloaded or unavailable. Claude Code switches to the next available backup model for the rest of the turn.

A switch means one turn with a cold [prompt cache](/docs/en/prompt-caching#switching-models) on the fallback model; your next message tries the primary model first again.

* **Scope**: [`Any file`](#scopes)
* **Type**: array of model aliases or IDs; `"default"` expands to the default model
* **Default**: unset
* **Per-session overrides**: `--fallback-model` takes precedence over this key for one session

This example tries Sonnet 5 first, then Haiku 5.5, when your primary model fails:

```json settings.json theme={null}
{
  "fallbackModel": ["claude-sonnet-5", "claude-haiku-5-5"]
}
```

Unlike most array settings, this key doesn't merge across settings files: the highest-precedence file that defines it supplies the whole chain. If your project file sets `["claude-sonnet-5"]` and your user file sets `["claude-haiku-4-5"]`, the chain is `["claude-sonnet-5"]` only. Claude Code keeps at most three distinct allowed models from the list and ignores the rest. See [Fallback model chains](/docs/en/model-config#fallback-model-chains).
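
To keep both of those models in the chain, you can list them together in the higher-precedence file. This minimal sketch for the project file, `.claude/settings.json`, assumes no higher-precedence source defines the key and that both models are allowed for you:

```json settings.json theme={null}
{
  "fallbackModel": ["claude-sonnet-5", "claude-haiku-4-5"]
}
```

With this in place, any `fallbackModel` value in your user file has no effect inside the project.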

### `fastMode`

Turn [fast mode](/docs/en/fast-mode) on for sessions where it's available. Use it for interactive work, such as rapid iteration or live debugging, where you want speed at a higher cost per token. Running `/fast` writes `fastMode: true` to `~/.claude/settings.json`, and running it again to turn fast mode off removes the key.

On [Google Cloud's Agent Platform](/docs/en/fast-mode#use-fast-mode-on-agent-platform) and [Claude Models on Google Cloud (Anthropic managed)](/docs/en/fast-mode#use-fast-mode-on-claude-models-on-google-cloud-anthropic-managed), `/fast` doesn't write this key, and Claude Code ignores a saved `true`.

* **Scope**: [`Any file`](#scopes)
* **Type**: Boolean
  * `true`: Claude Code turns fast mode on for sessions where it's available. For a saved `true` on Fable 5.2, you must also [run `/fast` while using Fable 5.2](/docs/en/fast-mode#switch-models-while-fast-mode-is-on)
  * `false`: fast mode stays off
* **Default**: unset, so fast mode is off
* **Per-session overrides**: [`CLAUDE_CODE_DISABLE_FAST_MODE`](/docs/en/env-vars) turns fast mode off for one session, and this key can't turn it back on

```json settings.json theme={null}
{
  "fastMode": true
}
```

### `fastModePerSessionOptIn`

Normally, running `/fast` saves [`fastMode`](#fastmode) to a person's user settings, so new sessions on a supported model start with fast mode on. On Fable 5.2, that happens only if they [turned it on while using Fable 5.2](/docs/en/fast-mode#switch-models-while-fast-mode-is-on). To require each person to run `/fast` in every session where they want fast mode, set this key to `true`. Claude Code leaves `fastMode` in their file, so the saved value takes effect again when you turn this key off.

Owners on Team or Enterprise plans can deploy this key organization-wide through [server-managed settings](/docs/en/server-managed-settings). When managed settings set the key, Claude Code refuses `/fast on` outside interactive terminal sessions and reports that your organization has disabled fast mode. The refusal covers [non-interactive mode](/docs/en/headless), the [VS Code extension](/docs/en/vs-code), and [cloud sessions](/docs/en/claude-code-on-the-web).

* **Scope**: [`Any file`](#scopes)
* **Type**: Boolean
  * `true`: a saved `fastMode: true` no longer turns fast mode on at session start, so each person runs `/fast` in each session they want it; a `fastMode: true` passed with `--settings` still counts for that session unless managed settings set this key
  * `false`: a saved `fastMode: true` works as [`fastMode`](#fastmode) describes
* **Default**: `false`

```json settings.json theme={null}
{
  "fastModePerSessionOptIn": true
}
```

See [Require per-session opt-in](/docs/en/fast-mode#require-per-session-opt-in).

### `language`

Have Claude respond in a language other than English by default. There is no fixed list for responses: Claude Code passes the value verbatim to Claude as an instruction to always respond in that language, so any language name Claude can read works. Claude Code doesn't check the value, so a misspelled name reaches Claude as written rather than producing an error.

The same value sets the language for auto-generated session titles and for [voice dictation](/docs/en/voice-dictation#change-the-dictation-language), which does have a fixed list of [supported dictation languages](/docs/en/voice-dictation#change-the-dictation-language).

* **Scope**: [`Any file`](#scopes)
* **Type**: string, any language name, such as `"japanese"`, `"spanish"`, or `"french"`; Claude Code doesn't validate it
* **Default**: unset; session titles then match the language of your conversation

```json settings.json theme={null}
{
  "language": "japanese"
}
```

### `maxEffortLevel`

Cap the [effort level](/docs/en/model-config#adjust-effort-level) a session can use, leaving lower levels available. Requires Claude Code v2.1.267 or later.

Claude Code applies the cap on the client, so some requests can run above it. Apart from those, a request for a higher level runs at the cap on every provider, including Amazon Bedrock, Google Cloud's Agent Platform, and Microsoft Foundry. The cap applies whether the level comes from `/effort`, the `/model` picker, `--effort`, [`CLAUDE_CODE_EFFORT_LEVEL`](/docs/en/env-vars), a skill's or subagent's `effort` frontmatter, or the model's own default.

* **Scope**: [`Any file`](#scopes). Deploy it in managed settings to enforce it for an organization. When several scopes set a cap, the lowest applies
* **Type**: string, one of `"low"`, `"medium"`, `"high"`, `"xhigh"`, or `"max"`. A `"max"` value sets no cap
* **Default**: unset, so no cap applies
* **Per-model caps**: add `maxEffortLevel` to a model's [`modelSettings`](#modelsettings) entry. That entry replaces this key for the model only within the settings source that sets both, such as your user settings or one [managed source](/docs/en/managed-settings#how-claude-code-combines-managed-sources). Set `"max"` there to exempt the model from that source's cap; Claude Code still applies caps from other sources

This example caps every model at `medium` and exempts Sonnet 4.6:

```json settings.json theme={null}
{
  "maxEffortLevel": "medium",
  "modelSettings": {
    "claude-sonnet-4-6": {
      "maxEffortLevel": "max"
    }
  }
}
```

When your organization also sets an [effort limit](/docs/en/model-config#organization-effort-limits) for a model, the lower of the two caps applies.
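
A per-model exemption only lifts the cap from the source that sets it. As a sketch, assume the `medium` example above is in your user settings, no organization effort limit applies, and your admin deploys this illustrative managed cap:

```json managed-settings.json theme={null}
{
  "maxEffortLevel": "high"
}
```

Under those assumptions, Sonnet 4.6 should be capped at `high`, because its `"max"` entry exempts it from the user file's cap but not from the managed one. Every other model should stay capped at `medium`, the lower of the two.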

### `model`

Set the model every new session uses, so you don't have to pick one with `/model` each time. You can still switch models mid-session. If your admin set an [organization default model](/docs/en/model-config#organization-default-model) that overrides user selection, you get that model even when you set this key in user, project, or local settings.

* **Scope**: [`Any file`](#scopes)
* **Type**: string, a model alias or full model ID
* **Default**: unset, so Claude Code uses your account's default model
* **Per-session overrides**: `--model` takes precedence over [`ANTHROPIC_MODEL`](/docs/en/env-vars), and both take precedence over this key for one session, including over a managed `model`; an [`availableModels`](#availablemodels) list still applies to the pick

```json settings.json theme={null}
{
  "model": "claude-sonnet-5"
}
```

A value here outranks [`ANTHROPIC_DEFAULT_MODEL`](/docs/en/model-config#set-a-default-model-for-new-sessions), which Claude Code uses only when nothing else selects a model.
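
Because `--model` and `ANTHROPIC_MODEL` outrank even a managed `model`, this key alone doesn't restrict which model a session runs. A minimal sketch that pairs it with an allowlist, assuming an organization that wants Sonnet by default and Haiku as the only alternative:

```json managed-settings.json theme={null}
{
  "model": "sonnet",
  "availableModels": ["sonnet", "haiku"],
  "enforceAvailableModels": true
}
```

Here `model` picks the starting point, while [`availableModels`](#availablemodels) and [`enforceAvailableModels`](#enforceavailablemodels) limit named picks and **Default**.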

### `modelOverrides`

Map Anthropic model IDs to provider-specific model IDs, such as Amazon Bedrock inference profile ARNs. Each model picker entry then uses its mapped value when calling the provider API. Administrators use this on [Amazon Bedrock, Google Cloud's Agent Platform, and Microsoft Foundry](/docs/en/model-config#override-model-ids-per-version) to route each model version to a specific inference profile, version name, or deployment for governance, cost allocation, or regional routing.

* **Scope**: [`Any file`](#scopes)
* **Type**: object mapping model ID to provider model ID
* **Default**: unset

This example routes every call for Opus 4.6 to the named Bedrock inference profile:

```json settings.json theme={null}
{
  "modelOverrides": {
    "claude-opus-4-6": "arn:aws:bedrock:us-east-1:123456789012:inference-profile/example"
  }
}
```

See [Override model IDs per version](/docs/en/model-config#override-model-ids-per-version).

### `modelPicker`

List the models the `/model` picker offers, in your order and under your labels, either after the built-in lineup or instead of it. Use it so the picker shows the models your organization runs. Claude Code takes each row's `model` verbatim, so it accepts anything `--model` accepts: an alias such as `opus`, an Anthropic model ID, or a provider-format ID for Amazon Bedrock, Google Cloud's Agent Platform, Microsoft Foundry, or an LLM gateway. Requires Claude Code v2.1.242 or later.

* **Scope**: [`User or managed`](#scopes). Claude Code reads the key from managed settings, `--settings`, and user settings, and ignores it in project and local settings so a repository you clone can't relabel the picker. The highest-precedence of those three sources that sets the key supplies the whole lineup, and Claude Code never combines lineups from two sources.
* **Type**: object with an `options` array of rows and an optional `replaceBuiltInOptions` Boolean
* **Default**: unset, so the picker shows the built-in lineup

This example adds two Bedrock deployments after the built-in lineup, under names your team recognizes:

```json managed-settings.json theme={null}
{
  "modelPicker": {
    "options": [
      { "model": "us.anthropic.claude-opus-4-8", "label": "Opus (production)" },
      {
        "model": "us.anthropic.claude-sonnet-4-6",
        "label": "Sonnet (production)",
        "description": "Day-to-day work"
      }
    ]
  }
}
```

#### Fields for `modelPicker`

The key takes two fields, one for the rows themselves and one for whether they replace the built-in lineup or add to it.

| Field | Type | What it does |
| :- | :- | :- |
| `options` | array of rows, each with a required `model` and optional `label`, `description`, and `behavesAs` | The rows the picker shows, in this order, except that a grayed-out row moves to the bottom. Without a `label`, Claude Code titles the row with the built-in name for a model it knows, or the model ID otherwise, and without a `description` it writes a generic second line |
| `replaceBuiltInOptions` | Boolean, default `false` | Set it to `true` to show only these rows, **Default**, and a row for the model the session is already using. Leave it unset to add these rows after the built-in lineup |

An entry in `options` can also carry an optional `behavesAs` string beside its `model`, which requires v2.1.257 or later. Set it to the ID of a model your Claude Code version already knows, such as `claude-opus-4-8`, on an entry whose `model` is newer than your version. Claude Code then applies that known model's capabilities and effort defaults to the entry instead of treating its model as unknown. The entry's label and the model ID Claude Code sends in requests don't change.
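
A minimal sketch of such a row. The ID `hypothetical-newer-opus` and the label are placeholders for a model your Claude Code version doesn't know yet:

```json managed-settings.json theme={null}
{
  "modelPicker": {
    "options": [
      {
        "model": "hypothetical-newer-opus",
        "label": "Opus (hypothetical preview)",
        "behavesAs": "claude-opus-4-8"
      }
    ]
  }
}
```

Requests still go out as `hypothetical-newer-opus`; only the capabilities and effort defaults come from `claude-opus-4-8`.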

With `replaceBuiltInOptions` on, Claude Code hides every other row: the built-in lineup, the rows it adds for [`availableModels`](#availablemodels) entries, the models [gateway discovery](/docs/en/llm-gateway-protocol#model-discovery) found, and [`ANTHROPIC_CUSTOM_MODEL_OPTION`](/docs/en/model-config#add-a-custom-model-option). With it off, Claude Code skips a listed model that the built-in lineup already covers. A label changes what the picker shows, not which model Claude Code runs.
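
This sketch reuses the two Bedrock deployments from the earlier example, assuming your organization has access to both, and replaces the built-in lineup with them:

```json managed-settings.json theme={null}
{
  "modelPicker": {
    "replaceBuiltInOptions": true,
    "options": [
      { "model": "us.anthropic.claude-opus-4-8", "label": "Opus (production)" },
      { "model": "us.anthropic.claude-sonnet-4-6", "label": "Sonnet (production)" }
    ]
  }
}
```

The picker should then show these two rows, **Default**, and a row for the model the session is already using.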

An [`availableModels`](#availablemodels) allowlist still applies to these rows. Before you add a listed model to the allowlist, read [Merge behavior](/docs/en/model-config#merge-behavior): a specific model ID narrows its family's wildcard entry. Claude Code also checks each row against the session before it shows the picker:

* **Dropped**: a row Claude Code can't serve, such as a retired model or a model your organization has no access to
* **Grayed out**: a row you can't select yet, shown with the reason
* **No row survives**: Claude Code keeps the built-in lineup, filtered by the allowlist as usual

Claude Code drops a row it can't parse and keeps the rest. See [Fix a broken settings file](/docs/en/settings#fix-a-broken-settings-file).

### `modelPricing`

Report spend at the rates your organization pays instead of list price. Set it when your organization has contracted rates, so the dollar figures developers see match your bill. Claude Code applies the rates in `/usage`, the [status line](/docs/en/statusline), the Agent SDK's `total_cost_usd`, the [`--max-budget-usd`](/docs/en/cli-reference) limit, and the [OpenTelemetry](/docs/en/monitoring-usage) cost metric and events. You supply the rates: Claude Code doesn't read them from your contract or the Claude Console. Requires Claude Code v2.1.242 or later.

* **Scope**: [`Managed`](#scopes). Deploy the key through server-managed settings, an MDM policy, a `managed-settings.json` file, or a [policy helper](/docs/en/managed-settings#compute-the-policy-with-a-helper-program). Claude Code ignores it in user, project, and local settings, in `--settings`, and on Windows in the user-writable [HKCU registry](/docs/en/managed-settings#where-each-mechanism-stores-the-policy). With server-managed settings, each session reports costs at list price until that session's [settings fetch](/docs/en/server-managed-settings#fetch-and-caching-behavior) has confirmed the setting. A host application that embeds Claude Code and sets [`CLAUDE_CODE_PROVIDER_MANAGED_BY_HOST`](/docs/en/env-vars) can supply a table of its own through the SDK [`managedSettings`](/docs/en/agent-sdk/typescript#options) option, which Claude Code uses only when no managed source sets the key and only in Claude Code v2.1.246 or later.
* **Type**: object with an optional `multiplier` and an optional `overrides` map
* **Default**: unset, so Claude Code reports list price unless a host application supplies a table

Set `multiplier` alone for a flat discount or markup, `overrides` alone for per-model rates, or both.

This example sets contracted rates for Sonnet 4.6, using the legacy `cacheWrite` field for both cache write rates, and then reduces every figure, the Sonnet row included, by 15%:

```json managed-settings.json theme={null}
{
  "modelPricing": {
    "multiplier": 0.85,
    "overrides": {
      "claude-sonnet-4-6": {
        "input": 2.4,
        "output": 12,
        "cacheRead": 0.24,
        "cacheWrite": 3
      }
    }
  }
}
```

Set `multiplier` above 1, up to 10, to mark every figure up. A markup requires Claude Code v2.1.271 or later. Earlier versions ignore a `multiplier` above 1 with a warning and keep the rest of the setting.
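
A minimal markup sketch, assuming an illustrative 10% markup and Claude Code v2.1.271 or later:

```json managed-settings.json theme={null}
{
  "modelPricing": {
    "multiplier": 1.1
  }
}
```

With no `overrides`, the multiplier scales list price, so 10.00 USD of usage at list price would report as 11.00 USD.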

For the steps, including how to confirm the setting loaded, see [Report spend at your contracted rates](/docs/en/costs#report-spend-at-your-contracted-rates).

#### Fields for `modelPricing`

The `modelPricing` key takes two fields:

| Field | Type | What it does |
| :- | :- | :- |
| `multiplier` | number greater than 0 and at most 10 | Scales every cost Claude Code computes, whether or not an `overrides` row covers it. Below 1 is a discount, above 1 a markup |
| `overrides` | map of model ID to a rate object with `input`, `output`, `cacheRead`, `cacheWrite5m`, and `cacheWrite1h`, each 0 to 10000 | The USD-per-million-token rates for that model. See [Which models a row applies to](#which-models-a-modelpricing-row-applies-to) |

Each `overrides` row needs all five rates, except that the legacy `cacheWrite` fills in whichever cache write rate isn't set. Versions before v2.1.334 require `cacheWrite`.
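
This sketch shows a row with all five rates, assuming every machine runs v2.1.334 or later. The figures are placeholders for your contracted rates, not published prices:

```json managed-settings.json theme={null}
{
  "modelPricing": {
    "overrides": {
      "claude-sonnet-4-6": {
        "input": 2.4,
        "output": 12,
        "cacheRead": 0.24,
        "cacheWrite5m": 3,
        "cacheWrite1h": 4.8
      }
    }
  }
}
```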

To set Haiku 5.5's [long-prompt rates](/docs/en/model-config#haiku-5-5-context-window-and-pricing), add a `longPrompt` object to its row, containing `abovePromptTokens: 100000`, `input`, `output`, `cacheRead`, `cacheWrite5m`, and `cacheWrite1h`. Requires v2.1.334 or later.
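
A minimal sketch of that shape, assuming `claude-haiku-5-5` as the row key. Every rate here is a placeholder, not a published price:

```json managed-settings.json theme={null}
{
  "modelPricing": {
    "overrides": {
      "claude-haiku-5-5": {
        "input": 1,
        "output": 5,
        "cacheRead": 0.1,
        "cacheWrite5m": 1.25,
        "cacheWrite1h": 2,
        "longPrompt": {
          "abovePromptTokens": 100000,
          "input": 2,
          "output": 10,
          "cacheRead": 0.2,
          "cacheWrite5m": 2.5,
          "cacheWrite1h": 4
        }
      }
    }
  }
}
```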

Claude Code uses a row's rates exactly as you wrote them, without adding the fast-mode surcharge or the [US-only-inference rate](https://platform.claude.com/docs/en/about-claude/pricing). If you also set `multiplier`, Claude Code applies it on top of the row's rates. If Claude Code can't parse a rate, it drops that row; if it can't parse `multiplier`, it drops the multiplier. Either way it keeps the rest; see [Fix a broken settings file](/docs/en/settings#fix-a-broken-settings-file).
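
As a rough sketch of that arithmetic, assume a request's cost is the sum over token types of token count times rate, scaled by the multiplier. The symbols are introduced here for illustration: `m` is `multiplier`, `t_k` is the token count for type `k`, and `r_k` is the row's USD-per-million-token rate for that type.

$$
\text{cost} = m \sum_{k} \frac{t_k}{10^{6}} \, r_k
$$

With the Sonnet 4.6 `input` and `output` rates and the `0.85` multiplier from the 15% discount example, and a hypothetical 200,000 input tokens, 50,000 output tokens, and no cache traffic:

$$
0.85 \times (0.2 \times 2.4 + 0.05 \times 12) = 0.85 \times 1.08 = 0.918 \text{ USD}
$$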

#### Which models a `modelPricing` row applies to

Claude Code decides which models a row applies to from the row's key:

* **A built-in model's ID**: a key Claude Code itself uses for a built-in model, whether that key is the model's own ID, such as `claude-sonnet-4-6`, or its Bedrock, Agent Platform, or Foundry ID. Claude Code applies the row to every dated snapshot ID and provider-specific ID of that model.
* **Any other key**: a key that isn't a built-in model's ID, such as a gateway model alias. Claude Code applies the row to that one ID only. When a model ID matches one of your keys exactly and also falls under a row keyed by a built-in model's ID, Claude Code uses the exact match.
* **A Bedrock application inference profile**: once Claude Code has resolved the profile to the model it routes to, through your [`modelOverrides`](#modeloverrides) map or the [`bedrock:GetInferenceProfile` lookup](/docs/en/amazon-bedrock#iam-configuration), Claude Code applies that model's row to the profile.
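
The first two rules can be sketched with one row of each kind. The key `hypothetical-gateway-model` stands in for a gateway alias, and all rates are placeholders:

```json managed-settings.json theme={null}
{
  "modelPricing": {
    "overrides": {
      "claude-sonnet-4-6": {
        "input": 2.4,
        "output": 12,
        "cacheRead": 0.24,
        "cacheWrite": 3
      },
      "hypothetical-gateway-model": {
        "input": 2,
        "output": 10,
        "cacheRead": 0.2,
        "cacheWrite": 2.5
      }
    }
  }
}
```

The first row should cover every dated snapshot ID and provider-specific ID of Sonnet 4.6, while the second applies only to requests that use that exact ID.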

### `modelSettings`

Save an [effort level](/docs/en/model-config#adjust-effort-level) for each model you use. Claude Code writes `low`, `medium`, `high`, or `xhigh` here, under the model you're using, when you do either of these:

* Save the level as your default with `/effort` or the `/model` picker's effort slider in an interactive session on your machine
* Pick the level in the [VS Code extension's model picker](/docs/en/vs-code#use-the-prompt-box)

The [`effortLevel`](#effortlevel) entry lists the sessions where `/effort` applies to that session only.

* **Scope**: [`Any file`](#scopes)
* **Type**: object mapping a model name to an object with any of these fields:
  * `effortLevel`: one of `"low"`, `"medium"`, `"high"`, or `"xhigh"`
  * [`maxEffortLevel`](#maxeffortlevel): the highest effort level the model may run at
  * `autoCompactWindow`: a token count of `100000` or more, or `"auto"` for the window tuned for the model. [`/autocompact`](/docs/en/model-config#set-the-auto-compact-window) saves here. For that model, the value takes precedence over a top-level [`autoCompactWindow`](#autocompactwindow) in the same settings file. Requires Claude Code v2.1.288 or later
* **Default**: unset

Claude Code writes each entry under the model's canonical name, such as `claude-opus-5-5`, and matches that model's alias, date-suffixed, `[1m]`, and recognized provider-specific IDs to the same entry.

This example keeps Opus 5.5 at `high` while other models use their own saved or default levels:

```json settings.json theme={null}
{
  "modelSettings": {
    "claude-opus-5-5": {
      "effortLevel": "high"
    }
  }
}
```

Run `/effort auto` to clear your saved level for the model you're using. Claude Code leaves the other entries and any top-level `effortLevel` in place. To change or remove a level you saved for another model, edit its entry.
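
An entry can combine the fields. This sketch uses illustrative values and assumes Claude Code v2.1.288 or later for `autoCompactWindow`:

```json settings.json theme={null}
{
  "modelSettings": {
    "claude-opus-5-5": {
      "effortLevel": "high",
      "maxEffortLevel": "xhigh",
      "autoCompactWindow": 200000
    },
    "claude-sonnet-4-6": {
      "effortLevel": "medium",
      "autoCompactWindow": "auto"
    }
  }
}
```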

#### Effort level precedence across settings files

A model's `effortLevel` in `modelSettings` takes precedence over the top-level [`effortLevel`](#effortlevel) in the same settings file.

Across files, Claude Code resolves each model separately. It uses the highest-precedence [settings file](/docs/en/settings#settings-precedence) that sets either an `effortLevel` for that model or a top-level `effortLevel` that [applies to that model](#effortlevel). For example, an `effortLevel` in managed settings outranks a level you saved in user settings. [Adjust effort level](/docs/en/model-config#adjust-effort-level) lists what else can override a saved level, such as the `--effort` flag.
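
As a sketch of both rules, assume your user settings save `high` for Sonnet 4.6, no local or managed file sets an effort level, and the project's `.claude/settings.json` contains these illustrative values:

```json settings.json theme={null}
{
  "effortLevel": "medium",
  "modelSettings": {
    "claude-opus-5-5": {
      "effortLevel": "xhigh"
    }
  }
}
```

Opus 5.5 should resolve to `xhigh`, because its entry outranks the top-level key in the same file. Sonnet 4.6 should resolve to `medium`, because the project file's top-level key outranks the level saved in user settings.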

### `outputStyle`

Select an [output style](/docs/en/output-styles) by name. An output style is a saved set of instructions that changes Claude's role, tone, and output format, such as the built-in Explanatory and Learning styles or one you wrote yourself.

If you change this key during a session, Claude uses the new style starting with your next message. For what that message costs in prompt caching, see [Changing output style](/docs/en/prompt-caching#changing-output-style).

* **Scope**: [`Any file`](#scopes)
* **Type**: string, the name of a [built-in](/docs/en/output-styles#built-in-output-styles) or [custom](/docs/en/output-styles#create-a-custom-output-style) output style
* **Default**: unset, so Claude Code uses the default style

This example selects the built-in Explanatory style, which adds educational insights between tasks:

```json settings.json theme={null}
{
  "outputStyle": "Explanatory"
}
```

### `promptCacheTtl`

Choose how long the [prompt cache](/docs/en/prompt-caching) holds the main conversation. This key applies to your interactive, `-p`, and Agent SDK turns, together with the helpers Claude Code runs inline with them. The one-hour lifetime keeps the cache warm across longer breaks, and the API [bills each cache write at a higher rate](https://platform.claude.com/docs/en/build-with-claude/prompt-caching#pricing) than at the five-minute lifetime. Requires Claude Code v2.1.242 or later.

* **Scope**: [`Any file`](#scopes)
* **Type**: string, one of:
  * `"5m"`: the cache holds for five minutes
  * `"1h"`: the cache holds for an hour
* **Default**: unset, so each main-conversation request gets [its default lifetime](/docs/en/prompt-caching#which-ttl-each-request-gets)
* **Per-session overrides**: [`FORCE_PROMPT_CACHING_5M`](/docs/en/env-vars) takes precedence over everything else, then [`CLAUDE_CODE_PROMPT_CACHE_TTL`](/docs/en/env-vars), then this key, and last [`ENABLE_PROMPT_CACHING_1H`](/docs/en/env-vars)

This example keeps the main conversation on the one-hour lifetime and leaves subagents on five minutes:

```json settings.json theme={null}
{
  "promptCacheTtl": "1h",
  "subagentPromptCacheTtl": "5m"
}
```

For what each lifetime costs, see [Cache lifetime](/docs/en/prompt-caching#cache-lifetime).

### `showThinkingSummaries`

See summaries of Claude's [extended thinking](/docs/en/model-config#extended-thinking) in interactive sessions. Set it to `true` if you want the full summaries when you expand thinking with `Ctrl+O`. When it's unset or `false`, the Anthropic API redacts thinking blocks and Claude Code shows a collapsed stub.

* **Scope**: [`Any file`](#scopes)
* **Type**: Boolean
  * `true`: you see full thinking summaries when you expand thinking with `Ctrl+O`
  * `false`: the Anthropic API redacts thinking blocks and Claude Code shows a collapsed stub
* **Default**: `false`

```json settings.json theme={null}
{
  "showThinkingSummaries": true
}
```

Redaction changes only what you see, not what the model generates. To reduce thinking spend, [lower the budget or disable thinking](/docs/en/model-config#extended-thinking) instead.

### `subagentPromptCacheTtl`

Choose how long the [prompt cache](/docs/en/prompt-caching) holds the requests Claude Code makes outside the main conversation. This key applies to [subagents](/docs/en/sub-agents), [workflows](/docs/en/workflows), and Claude Code's own background and helper requests, such as compaction and session titles. The one-hour lifetime keeps the cache warm across longer breaks, and the API [bills each cache write at a higher rate](https://platform.claude.com/docs/en/build-with-claude/prompt-caching#pricing) than at the five-minute lifetime. Requires Claude Code v2.1.242 or later.

* **Scope**: [`Any file`](#scopes)
* **Type**: string, one of:
  * `"5m"`: the cache holds for five minutes
  * `"1h"`: the cache holds for an hour
* **Default**: unset, so each of these requests gets [its default lifetime](/docs/en/prompt-caching#which-ttl-each-request-gets)
* **Per-session overrides**: [`FORCE_PROMPT_CACHING_5M`](/docs/en/env-vars) takes precedence over everything else, then [`CLAUDE_CODE_SUBAGENT_PROMPT_CACHE_TTL`](/docs/en/env-vars), then this key, then [`ENABLE_PROMPT_CACHING_1H`](/docs/en/env-vars), which asks for the one-hour lifetime on every request. For where a subagent's own frontmatter value ranks, see [Choose the TTL yourself](/docs/en/prompt-caching#choose-the-ttl-yourself)

This example gives subagents and the other requests outside the main conversation the one-hour lifetime:

```json settings.json theme={null}
{
  "subagentPromptCacheTtl": "1h"
}
```

This key covers the requests [`promptCacheTtl`](#promptcachettl) doesn't, so set both to choose a lifetime for every request Claude Code makes. For how a subagent's cache differs from the main conversation's, see [Subagents and the cache](/docs/en/prompt-caching#subagents-and-the-cache).

### `switchModelsOnFlag`

Choose what happens when a [safety classifier flags a request](/docs/en/model-config#automatic-model-fallback): switch to the fallback model and continue, or pause so you can choose between switching and editing the prompt.

* **Scope**: [`Any file`](#scopes). Appears in `/config` as **Switch models when a message is flagged**, with the options **Switch automatically** and **Ask each time**.
* **Type**: Boolean
  * `true`: Claude Code switches to the fallback model and continues
  * `false`: in an interactive session Claude Code pauses so you can choose between switching and editing the prompt; where no dialog can show, such as a `-p` run, the flagged request ends as an error
* **Default**: unset. Claude Code switches automatically, though it may [ask first](/docs/en/model-config#ask-before-switching) in an interactive session

```json settings.json theme={null}
{
  "switchModelsOnFlag": false
}
```

See [Ask before switching](/docs/en/model-config#ask-before-switching).

### `ultracode`

Start sessions with [ultracode](/docs/en/workflows#let-claude-decide-with-ultracode) on. With it on, Claude plans a workflow for each substantive task instead of waiting for you to ask. Claude plans workflows only when [dynamic workflows](/docs/en/workflows) are enabled for you and your model supports `xhigh` effort. The key doesn't change the session's effort level: ultracode runs at whichever level the session uses. Claude Code reads this key but never writes it: `/effort ultracode` turns ultracode on for the current session only.

* **Scope**: [`Any file`](#scopes)
* **Type**: Boolean
  * `true`: sessions start with ultracode on when dynamic workflows are enabled for you and your model supports `xhigh`
  * `false`: sessions start with ultracode off
* **Default**: unset, so ultracode is off
* **Per-session overrides**: `/effort ultracode` turns ultracode on for one session without this key, and `/effort ultracode off` turns it off for one session when this key is `true`. The `--effort ultracode` flag also turns it on for one session, at `xhigh` effort

```json settings.json theme={null}
{
  "ultracode": true
}
```

The session's effort level comes from [`effortLevel`](#effortlevel), [`modelSettings`](#modelsettings), and the other [effort sources](/docs/en/model-config#adjust-effort-level). An [effort cap](/docs/en/model-config#organization-effort-limits) such as [`maxEffortLevel`](#maxeffortlevel) lowers that level without turning ultracode off. This behavior and the `/effort ultracode off` form require Claude Code v2.1.284 or later. Before v2.1.284, `ultracode: true` ran the session at `xhigh` effort, and an effort cap below `xhigh` kept ultracode off. An Agent SDK `apply_flag_settings` control request also accepts the key.
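
A minimal sketch of ultracode under a cap, assuming dynamic workflows are enabled for you and your model supports `xhigh`; the `high` cap is illustrative:

```json settings.json theme={null}
{
  "ultracode": true,
  "maxEffortLevel": "high"
}
```

On v2.1.284 or later, sessions should start with ultracode on at `high` effort or below.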

## Permission settings

Decide what Claude can do without asking, the default permission mode for new sessions, and what auto mode's classifier allows. For rule syntax and the permission model, see [Configure permissions](/docs/en/permissions).

### `allowManagedPermissionRulesOnly`

Limit which permission rules from user, project, local, and `--settings` files and from `--allowedTools` apply. The key covers allow, ask, and deny rules, so move the ones you rely on into managed settings.

When the sandbox is on, a developer's `Edit` and `WebFetch(domain:...)` allow rules in those files can still widen what shell commands can write to and connect to. For the settings you can lock, see [Limit which sandbox settings developers can change](/docs/en/sandbox-admin-config#keep-developers-from-widening-the-policy).

When [parent settings from an embedding host](/docs/en/managed-settings#let-an-embedding-host-add-policy) apply, Claude Code treats them as part of the managed tier. It drops their `allow` rules and `additionalDirectories`, and keeps their `deny` and `ask` rules except `Read` and `Edit` rules whose pattern starts with `!`. A host can't carve paths out of the managed rules with a `!` rule, whether or not you set this key.

`--disallowedTools` rules and the current session's `deny` and `ask` rules still apply, including after Claude Code reloads settings mid-session. They only restrict, so they can't widen what the managed rules grant. Before v2.1.257, Claude Code dropped those command-line and session rules at the first settings reload.

For what a `!` pattern in a `--disallowedTools` or session rule can carve out, see [Read and Edit rules](/docs/en/permissions#read-and-edit).

When you set this key, Claude Code v2.1.282 or later also ignores the [`allowed-tools`](/docs/en/skills#pre-approve-tools-for-a-skill) frontmatter in skills and `.claude/commands/` files from these sources:

* A repository's `.claude/` directory
* Your `~/.claude/skills/` and `~/.claude/commands/` directories, including [skills synced from claude.ai](/docs/en/skills#where-synced-skills-load)
* An `--add-dir` directory
* [Plugins declared with a `.claude-plugin` manifest](/docs/en/plugins/loading#plugins-shared-through-a-repository) inside `~/.claude/skills/` or the project's `.claude/skills/`
* Plugins installed from a marketplace or synced from claude.ai, apart from [exempt sources](/docs/en/plugins/org#exempt-plugins-from-managed-only-rules). Requires Claude Code v2.1.284 or later
* Plugins loaded for one session only, whose IDs end in [`@inline`](/docs/en/plugins/loading#find-where-a-plugin-came-from), when all of these hold:
  * The session is a [Code session](/docs/en/desktop#environment-configuration) or [Cowork session](/docs/en/managed-settings#where-and-when-a-policy-applies), other than a cloud session, for which the Claude Desktop app itself starts Claude Code
  * Your managed settings set the key, not only an embedding host's [parent settings](/docs/en/managed-settings#let-an-embedding-host-add-policy)
  * The session runs Claude Code v2.1.305 or later

Skills from managed settings and bundled skills keep their `allowed-tools`. `@inline` plugins outside those Desktop sessions keep theirs too, except one named [`anthropic-skills`](/docs/en/skills#names-reserved-for-synced-skills). A skill's `disallowed-tools` still applies. For what a developer sees when Claude Code ignores the field, see [When only managed permission rules apply](/docs/en/skills#when-only-managed-permission-rules-apply).

* **Scope**: [`Managed`](#scopes)
* **Type**: Boolean
  * `true`: Claude Code limits which permission rules from user, project, local, and `--settings` files apply
  * `false`: Claude Code applies permission rules from user, project, local, and `--settings` files in addition to the managed ones
* **Default**: unset, so Claude Code applies permission rules from user, project, and local settings and from `--settings`, in addition to the managed ones

```json managed-settings.json theme={null}
{
  "allowManagedPermissionRulesOnly": true
}
```

This key doesn't lock down the MCP server allowlist; for that, set [`allowManagedMcpServersOnly`](#allowmanagedmcpserversonly). See [Managed-only settings](/docs/en/managed-settings#managed-only-settings).

### `autoMode`

Add your own rules to what the [auto mode](/docs/en/permission-modes#eliminate-prompts-with-auto-mode) classifier blocks and allows. Use it to tell the classifier which repos, buckets, and domains your organization trusts, so it stops blocking routine internal operations.

To add your rules to the classifier's [built-in rules](/docs/en/auto-mode-config#inspect-the-defaults-and-your-effective-config), include the literal string `"$defaults"` in every array you set. If you omit it, your rules [can replace the built-in ones](/docs/en/auto-mode-config#override-the-block-and-allow-rules).

* **Scope**: [`User or managed`](#scopes)
* **Type**: object with `environment`, `allow`, `soft_deny`, and `hard_deny` arrays of prose rules, plus the [`classifyAllShell`](#automode-classifyallshell) Boolean
* **Default**: unset, so the classifier uses only its [built-in rules](/docs/en/auto-mode-config#inspect-the-defaults-and-your-effective-config)

This example keeps the built-in `soft_deny` rules and adds a rule against `terraform apply` that an explicit user request can override:

```json settings.json theme={null}
{
  "autoMode": {
    "soft_deny": ["$defaults", "Never run terraform apply"]
  }
}
```

When user and managed settings set the same array, Claude Code concatenates the entries. For the rule format and how each array is applied, see [Configure auto mode](/docs/en/auto-mode-config).
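
If a script generates your settings, the shell can expand `$defaults` as a variable before it reaches the file. This minimal sketch prints an `autoMode` block from a quoted heredoc, which keeps the string literal. The function name, the organization, the bucket, and the wording of the rules are hypothetical, and the sketch assumes trusted infrastructure belongs in `environment`.

```bash theme={null}
# Hypothetical helper: print an autoMode block to merge into a settings file.
# Quoting 'EOF' stops the shell from expanding $defaults.
# The organization and bucket names are hypothetical placeholders.
print_auto_mode_block() {
  cat <<'EOF'
{
  "autoMode": {
    "environment": [
      "$defaults",
      "Trusted source control: github.com/example-org",
      "Trusted bucket: s3://example-build-artifacts"
    ]
  }
}
EOF
}

print_auto_mode_block
```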

### `autoMode.classifyAllShell`

Turn off the Bash and PowerShell rules in your `permissions.allow` while the auto mode classifier reviews commands. Requires Claude Code v2.1.193 or later.

* **Scope**: [`User or managed`](#scopes). Read wherever [`autoMode`](#automode) is read.
* **Type**: Boolean
  * `true`: Claude Code turns off shell allow rules for the commands Claude runs while the classifier reviews them
  * `false`: auto mode turns off some allow rules that could run arbitrary code, including tool-wide rules such as `Bash(*)` and interpreter or shell-wrapper prefixes such as `Bash(python *)`. A command that matches a shell allow rule that auto mode leaves on, such as `Bash(git push *)`, can skip the classifier. A destructive argument the rule's prefix didn't anticipate can then run without review.
* **Default**: `false`

This example turns off your shell allow rules in auto mode, so a command that Claude runs doesn't skip the classifier by matching one of those rules:

```json settings.json theme={null}
{
  "autoMode": {
    "classifyAllShell": true
  }
}
```

This key works differently in a Code Mode session. See [Suspend shell allow rules](/docs/en/auto-mode-config#route-all-shell-commands-through-the-classifier).
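
The effect of the key on a prefix rule can be sketched with a shell glob. This simplified model isn't Claude Code's matcher: it assumes `Bash(git push *)` is the only allow rule and that every other command goes to the classifier. `route` is a hypothetical helper.

```bash theme={null}
# Hypothetical model: $1 is the classifyAllShell value, $2 is the command.
# Assumption: Bash(git push *) is the only shell allow rule.
route() {
  if [ "$1" = true ]; then
    echo classifier             # shell allow rules are turned off
    return
  fi
  case "$2" in
    "git push "*) echo "allow rule" ;;   # any arguments match the prefix
    *) echo classifier ;;
  esac
}

route false "git push --force origin main"   # allow rule
route true "git push --force origin main"    # classifier
```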

### `disableAutoMode`

Remove [auto mode](/docs/en/permission-modes#eliminate-prompts-with-auto-mode) from the `Shift+Tab` cycle. Any session that would otherwise [start in auto mode](/docs/en/permission-modes#which-mode-a-session-starts-in), whether from `--permission-mode auto`, a settings file, or the built-in default, starts in `default` instead. Administrators set it in managed settings to prevent developers in their organization from using auto mode.

* **Scope**: [`Any file`](#scopes). Most useful in [managed settings](/docs/en/managed-settings), where users can't override it. Also accepted under `permissions` as `permissions.disableAutoMode`.
* **Type**: the string `"disable"`
* **Default**: unset

```json settings.json theme={null}
{
  "disableAutoMode": "disable"
}
```

### `permissions`

Control which tools Claude can use without asking, which ones prompt, and which ones are blocked. Also set the default [permission mode](/docs/en/permission-modes) for new sessions. Every `permissions.*` key below nests under this object.

* **Scope**: [`Any file`](#scopes)
* **Type**: object with keys such as `allow`, `ask`, `deny`, `additionalDirectories`, `blockReadsOutsideWorkingDirectories`, `blockWritesOutsideWorkingDirectories`, `defaultMode`, `denyInsteadOfPrompting`, `disableBypassPermissionsMode`, and `disableAutoMode`
* **Default**: unset

This example approves `npm run` commands without asking, prompts before `git push`, blocks reads of `.env`, and starts sessions in `acceptEdits`:

```json settings.json theme={null}
{
  "permissions": {
    "allow": ["Bash(npm run *)"],
    "ask": ["Bash(git push *)"],
    "deny": ["Read(./.env)"],
    "defaultMode": "acceptEdits"
  }
}
```

The three rule arrays share one syntax; see [Permission rule syntax](#permission-rule-syntax) under `permissions.allow`. For how permission rules from different files combine, see [how permission rules merge across scopes](/docs/en/permissions#settings-precedence).

### `useAutoModeDuringPlan`

Choose whether Claude Code uses the auto mode classifier to review shell commands in plan mode. Appears in `/config` as **Use auto mode during plan**.

* **Scope**: [`User, local, or managed`](#scopes)
  * A `false` in managed settings or `--settings` turns the classifier review off
  * A `false` in a user or local file can also turn it off, unless you exclude that file with an option such as [`--setting-sources`](/docs/en/cli-reference#cli-flags). Ignoring an excluded file requires Claude Code v2.1.314 or later
  * [Cloud sessions](/docs/en/settings#settings-in-cloud-sessions) can ignore a `false` in a user or local file
* **Type**: Boolean
  * `true`: the same as unset; when auto mode is available, the classifier [can review shell commands during planning](/docs/en/permission-modes#analyze-before-you-edit-with-plan-mode)
  * `false`: you get a permission prompt for every command outside the built-in read-only set
* **Default**: `true`

```json settings.json theme={null}
{
  "useAutoModeDuringPlan": false
}
```

### `permissions.allow`

List the tool uses Claude Code approves without asking you. In an MCP rule, `*` can appear only in the tool name after the `mcp__<server>__` prefix, such as `mcp__github__get_*`; it can't appear in the server name.

* **Scope**: [`Any file`](#scopes)
* **Type**: array of permission rule strings
* **Default**: unset
* **Per-session overrides**: `--allowedTools` adds allow rules for one session, but a deny rule from any settings file still blocks a tool it names

This example lets Claude Code read your `.zshrc` without asking:

```json settings.json theme={null}
{
  "permissions": {
    "allow": ["Read(~/.zshrc)"]
  }
}
```

Claude Code applies `allow` rules from a project's `.claude/settings.json` only after you accept the [workspace trust dialog](/docs/en/permissions#project-allow-rules-and-workspace-trust) for that folder.
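
The wildcard limit on MCP allow rules can be checked with a small lint. This is a sketch, not Claude Code's parser: `check_mcp_allow_rule` and the `get_issue` tool name are hypothetical, and it assumes the server name contains no `__`.

```bash theme={null}
# Hypothetical lint: flag an MCP allow rule with * in its server name.
# Assumption: the server name ends at the first __ after the mcp__ prefix.
check_mcp_allow_rule() {
  rest=${1#mcp__}        # drop the mcp__ prefix
  server=${rest%%__*}    # keep the text before the next __
  case "$server" in
    *'*'*) echo invalid ;;
    *) echo ok ;;
  esac
}

check_mcp_allow_rule 'mcp__github__get_*'     # ok
check_mcp_allow_rule 'mcp__git*__get_issue'   # invalid (hypothetical tool name)
```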

#### Permission rule syntax

Permission rules follow the format `Tool` or `Tool(specifier)`. Claude Code evaluates `deny` rules first, then `ask`, then `allow`, and the first match decides regardless of how specific each rule is; see the [permission rule evaluation order](/docs/en/permissions#manage-permissions).

Each row shows one rule shape and what it matches.

| Rule | What it matches |
| :- | :- |
| `Bash` | Every Bash command |
| `Bash(npm run *)` | Commands starting with `npm run` |
| `Read(./.env)` | Reads of the `.env` file |
| `WebFetch(domain:example.com)` | Fetch requests to example.com |

For the complete rule syntax, including wildcard behavior, tool-specific patterns for Read, Edit, WebFetch, MCP, and Agent rules, and the security limitations of Bash patterns, see [Permission rule syntax](/docs/en/permissions#permission-rule-syntax).
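
The evaluation order can be sketched as three checks where the first match wins. This model uses shell globs in place of Claude Code's own matching, and both `decide` and the narrow `Bash(git push origin *)` allow rule are hypothetical.

```bash theme={null}
# Hypothetical model of deny, then ask, then allow. First match decides.
decide() {
  # deny: Bash(curl *)
  case "$1" in "curl "*) echo deny; return ;; esac
  # ask: Bash(git push *)
  case "$1" in "git push "*) echo ask; return ;; esac
  # allow: Bash(npm run *) and a hypothetical Bash(git push origin *)
  case "$1" in "npm run "*|"git push origin "*) echo allow; return ;; esac
  echo "no rule matched"
}

decide "npm run test"           # allow
decide "git push origin main"   # ask
```

In this model the narrower allow rule never applies to `git push origin main`, because the broader ask rule is checked first.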

### `permissions.ask`

List the tool uses that prompt you for confirmation even in a permission mode that would otherwise approve them, such as `acceptEdits` or `bypassPermissions`. In `dontAsk` mode Claude Code denies a matching tool use instead of prompting.

A matching tool use can still run without your approval if a [`PermissionRequest` hook](/docs/en/hooks#permissionrequest) or a [mod](/docs/en/plugins/mods/overview#what-a-mod-can-reach) allows it. With [sandbox auto-allow](/docs/en/permissions#how-permissions-interact-with-sandboxing), sandboxed commands can skip a bare `Bash` ask rule.

* **Scope**: [`Any file`](#scopes)
* **Type**: array of permission rule strings
* **Default**: unset

```json settings.json theme={null}
{
  "permissions": {
    "ask": ["Bash(git push *)"]
  }
}
```

### `permissions.deny`

List the tool uses Claude Code blocks. Use it for files that hold API keys, secrets, or environment values: Claude Code excludes matching files from file discovery and search results, denies reads of them, and blocks the [Edit and Write tools](/docs/en/permissions#read-and-edit) on the matching paths.

Read and Edit deny rules apply to Claude's built-in file tools and to [some Bash commands](/docs/en/permissions#what-read-and-edit-rules-cover), such as `cat .env`. Other commands can still reach matching files unless the sandbox blocks them. These include a script that opens files itself and a command that reads files without naming them, such as `grep -r pattern .`. For OS-level enforcement, [enable the sandbox](/docs/en/sandboxing).

* **Scope**: [`Any file`](#scopes)
* **Type**: array of permission rule strings
* **Default**: unset
* **Per-session overrides**: `--disallowedTools` adds deny rules for one session alongside this key

This example denies reads of `.env` files, the `secrets` directory, and a credentials file, and blocks `curl` commands:

```json settings.json theme={null}
{
  "permissions": {
    "deny": [
      "Read(./.env)",
      "Read(./.env.*)",
      "Read(./secrets/**)",
      "Read(./config/credentials.json)",
      "Bash(curl *)"
    ]
  }
}
```

Tool names accept glob patterns, so `"*"` denies every tool and `"mcp__*"` denies every MCP tool. Claude Code ignores a deny rule for the [`EndConversation`](/docs/en/tools-reference#endconversation-tool-behavior) tool as long as any other tool is still available to Claude.

A `Bash` deny rule matches the command as Claude writes it, so `Bash(curl *)` doesn't stop `/usr/bin/curl` or `sh -c 'curl …'`; see [what a Bash rule doesn't match](/docs/en/permissions#bash-rule-limits).

This key replaces the deprecated `ignorePatterns` configuration.
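
Both gaps in deny rules come from matching the command's text instead of its effect. This sketch illustrates them under stated assumptions: `curl_rule` is a hypothetical glob stand-in for `Bash(curl *)`, and the `.env` contents are a placeholder in a temporary directory.

```bash theme={null}
# Hypothetical stand-in for Bash(curl *): a prefix match on the command text.
curl_rule() {
  case "$1" in
    "curl "*) echo denied ;;
    *) echo "not matched" ;;
  esac
}

curl_rule "curl https://example.com"            # denied
curl_rule "/usr/bin/curl https://example.com"   # not matched

# A recursive grep reads .env although the command never names the file.
demo=$(mktemp -d)
printf 'API_KEY=placeholder\n' > "$demo/.env"   # placeholder value
found=$(cd "$demo" && grep -r API_KEY .)
echo "$found"
rm -rf "$demo"
```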

### `permissions.additionalDirectories`

Give Claude file access to directories outside the one you started in, as additional [working directories](/docs/en/permissions#working-directories). Most `.claude/` configuration is [not discovered](/docs/en/permissions#additional-directories-grant-file-access-not-configuration) from these directories.

* **Scope**: [`Any file`](#scopes), with [limits on the sandbox write access](/docs/en/sandbox-admin-config#repository-settings-under-an-admin-required-sandbox) granted by project and local entries
* **Type**: array of directory paths
* **Default**: unset
* **Per-session overrides**: `--add-dir` and `/add-dir` add directories for one session alongside this key

```json settings.json theme={null}
{
  "permissions": {
    "additionalDirectories": ["../docs/"]
  }
}
```

Like `allow` rules, entries in a project's `.claude/settings.json` take effect only after you accept the [workspace trust dialog](/docs/en/permissions#project-allow-rules-and-workspace-trust) for that folder.

### `permissions.blockReadsOutsideWorkingDirectories`

Make Claude's file tools refuse reads outside your [working directories](/docs/en/permissions#working-directories) in every permission mode, including `bypassPermissions`. Claude Code denies `Read`, `Grep`, `Glob`, and `LSP` calls on those paths and tells Claude to ask you to add the directory with `/add-dir`. Files Claude Code itself needs stay readable, such as your skills, plugins, rules, agents, commands, and the `CLAUDE.md` memory file under `~/.claude/`. Requires Claude Code v2.1.257 or later.

Claude Code doesn't refuse shell commands the same way:

* [Actions no mode auto-approves](/docs/en/permission-modes#actions-no-mode-auto-approves) covers when a shell command that reads such a path prompts you
* [Sandboxed commands under the block](#sandboxed-commands-under-the-block) covers what a sandboxed command can read

A Bash command that the shell parser can't trace, such as one that changes directory more than once or runs a subshell, triggers a permission prompt even in `bypassPermissions` mode. That includes commands that name only paths inside your working directories. Claude Code skips this prompt when the command runs in the [sandbox](/docs/en/sandboxing) and the sandbox enforces the block.

In auto mode or plan mode on a direct connection to the Anthropic API, the [auto mode classifier](/docs/en/permission-modes#how-the-classifier-evaluates-actions) can review [shell commands that would otherwise prompt you](/docs/en/permission-modes#actions-no-mode-auto-approves).

* **Scope**: [`Any file`](#scopes). A `true` in any file applies, so a repository can turn the block on for itself but can't lift yours.
* **Type**: Boolean
  * `true`: Claude's file tools refuse reads outside the working directories
  * `false`: the same as unset; the block still applies if another file sets `true`
* **Default**: unset, so reads outside the working directories follow your [permission mode](/docs/en/permission-modes)

```json settings.json theme={null}
{
  "permissions": {
    "blockReadsOutsideWorkingDirectories": true
  }
}
```

To lift the block, remove the key from every settings file that sets it, then restart each running session.
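
One way to find those files is a text search, sketched here with a hypothetical `files_with_key` helper. It checks the user, project, and local files from the project root. It doesn't cover managed settings or `--settings` values, and it reports a file whether the key is `true` or `false`.

```bash theme={null}
# Hypothetical helper: print each existing file that mentions the quoted key.
files_with_key() {
  key=$1
  shift
  for f in "$@"; do
    if [ -f "$f" ] && grep -qF "\"$key\"" "$f"; then
      echo "$f"
    fi
  done
}

files_with_key blockReadsOutsideWorkingDirectories \
  "$HOME/.claude/settings.json" .claude/settings.json .claude/settings.local.json
```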

Directories you add with `--add-dir`, `/add-dir`, or `additionalDirectories` in your user or managed settings count as working directories for the block. Directories added only in repository settings don't count. Repository settings are `.claude/settings.json` and, unless git reports the file as untracked, `.claude/settings.local.json`. Claude Code therefore treats `.claude/settings.local.json` as repository settings when git tracks it or when the directory isn't a git repository. In those cases, put directories you want to keep readable in your user settings instead.
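
To estimate how your local file is classified, you can ask git directly. This sketch approximates the rule above and isn't Claude Code's own check; `local_settings_kind` is a hypothetical helper, and it assumes any file missing from the git index counts as untracked.

```bash theme={null}
# Hypothetical helper: $1 is the project directory.
# Assumption: "not in the git index" means untracked.
local_settings_kind() {
  if ! git -C "$1" rev-parse --is-inside-work-tree >/dev/null 2>&1; then
    echo repository   # not a git repository
  elif git -C "$1" ls-files --error-unmatch .claude/settings.local.json >/dev/null 2>&1; then
    echo repository   # git tracks the file
  else
    echo untracked
  fi
}

local_settings_kind .
```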

#### Sandboxed commands under the block

When [sandboxing](/docs/en/sandboxing) is on, the block also covers sandboxed commands. Claude Code denies them read access to your home directory and to the other roots that hold user files: `/Users`, `/home`, `/root`, `/Volumes`, `/mnt`, `/media`, `/run/media`, and `/srv`. It then re-opens the working directories, [worktrees](/docs/en/worktrees) Claude Code creates in the session, the session temp directory, and the parts of `~/.claude` that commands need, such as skills and plugins. While the block is in force, `allowRead` and `allowWrite` entries from repository settings don't count.

When the session's working directory is a linked [git worktree](/docs/en/worktrees), including one Claude Code entered mid-session, the repository's common `.git` directory stays readable and writable to sandboxed commands, so git keeps working there.

In these cases the block doesn't reach sandboxed commands, while Claude's file tools keep enforcing it:

* Filesystem isolation is off through [`sandbox.filesystem.disabled`](#sandbox-filesystem-disabled)
* [`allowManagedReadPathsOnly`](#sandbox-filesystem-allowmanagedreadpathsonly) is set
* The path of the directory you started Claude Code in contains a glob character such as `*`, `?`, or `[`
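
The path case is easy to miss, so a quick check before you start a session can help. This sketch uses a hypothetical `has_glob_char` helper and tests only the three characters named above, although others may count too.

```bash theme={null}
# Hypothetical helper: succeed when the path contains *, ?, or [.
# The quotes make each character literal inside the case pattern.
has_glob_char() {
  case "$1" in
    *'*'*|*'?'*|*'['*) return 0 ;;
    *) return 1 ;;
  esac
}

if has_glob_char "$PWD"; then
  echo "the block may not reach sandboxed commands started from $PWD"
fi
```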

Under the block, Claude Code re-opens your global git configuration files to sandboxed commands so `git` keeps your identity and settings:

* `~/.gitconfig`
* The `config`, `ignore`, and `attributes` files under `$XDG_CONFIG_HOME/git`, which defaults to `~/.config/git`
* Files your global git configuration names through `[include]`, `[includeIf]`, `core.excludesFile`, or `core.attributesFile`

Claude Code evaluates each file separately. When a configuration file sits in a location a sandboxed command can write to, directly or through a symlink, Claude Code doesn't re-open the files that configuration file names.

On Linux and WSL2, a configuration file that is a symlink can stay unreadable at its own path, and `git` then runs without it. `~/.git-credentials` and `$XDG_CONFIG_HOME/git/credentials` stay blocked.

If a re-opened file holds a secret, such as an `http.extraHeader` token, add its path to [`sandbox.filesystem.denyRead`](#sandbox-filesystem-denyread). A `denyRead` entry that covers a file always takes precedence over this re-open.
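
To see which file holds such a header, you can ask git for the origin of the key without printing its value. This is a minimal sketch with a hypothetical `find_extra_headers` wrapper. It looks only for `extraHeader`, and `[includeIf]` files appear only when their condition matches the directory you run it in.

```bash theme={null}
# Hypothetical wrapper: print the file and key name for each extraHeader entry.
# --includes follows [include] files, --name-only keeps the token off screen.
# git lowercases the variable name before matching the regex.
find_extra_headers() {
  git config --global --includes --show-origin --name-only \
    --get-regexp 'extraheader$' 2>/dev/null || true
}

find_extra_headers
```

Each path the command prints is a candidate for a `denyRead` entry.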

### `permissions.blockReadsExemptPaths`

Exempt folders or files from the [`blockReadsOutsideWorkingDirectories`](#permissions-blockreadsoutsideworkingdirectories) block without making them working directories. Your permission rules and mode then apply when the file tools read a listed path. The key doesn't change what a [sandboxed command](#sandboxed-commands-under-the-block) can read. Requires Claude Code v2.1.315 or later.

* **Scope**: [`Host only`](#scopes). The key has no effect with the [`--restricted` flag](/docs/en/cli-reference#cli-flags), or in a [background session](/docs/en/agent-view) on v2.1.323 or later.
* **Type**: array of absolute paths to local files or folders. For a symlink, list both the link and its target
* **Default**: unset

This command turns the read block on and exempts `/opt/shared/reference-docs`:

```bash theme={null}
claude --settings '{"permissions":{"blockReadsOutsideWorkingDirectories":true,"blockReadsExemptPaths":["/opt/shared/reference-docs"]}}'
```
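
When the folder is a symlink, both the link and its target belong in the list. This sketch builds the `--settings` value with a hypothetical `exempt_settings` helper. It assumes you pass an absolute path to a folder and that neither path contains a quote or backslash, because it doesn't escape JSON.

```bash theme={null}
# Hypothetical helper: print settings JSON that exempts a link and its target.
# Assumption: $1 is an absolute folder path that needs no JSON escaping.
exempt_settings() {
  link=$1
  target=$(cd -P "$link" && pwd -P) || return 1   # resolve symlinks
  printf '{"permissions":{"blockReadsOutsideWorkingDirectories":true,"blockReadsExemptPaths":["%s","%s"]}}\n' \
    "$link" "$target"
}
```

You could then start a session with `claude --settings "$(exempt_settings /opt/shared/reference-docs)"`.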

### `permissions.blockWritesOutsideWorkingDirectories`

Make the `Write`, `Edit`, and `NotebookEdit` tools refuse paths outside your [working directories](/docs/en/permissions#working-directories) in every permission mode, including `bypassPermissions`, apart from [some of Claude Code's own files](#what-the-write-block-refuses-and-what-stays-writable). The key doesn't limit shell commands, MCP tools, or the programs hooks run. To limit where shell commands write, turn on [sandboxing](/docs/en/sandboxing). Requires Claude Code v2.1.314 or later.

Once the key is on, Claude Code also removes the `EnterWorktree` and `ExitWorktree` tools or refuses calls to them. To keep working in worktrees, follow [Claude has no `EnterWorktree` tool](/docs/en/worktrees#claude-has-no-enterworktree-tool).

* **Scope**: [`Any file`](#scopes). A `true` in any file the session loads applies, so a repository can turn the block on for itself but can't lift yours. In a [cloud session](/docs/en/claude-code-on-the-web), Claude Code might not apply the key, because the file tools run in a container that is itself the boundary.
* **Type**: Boolean
  * `true`: turns the block on
  * `false`: the same as unset; the block still applies if another file sets `true`
* **Default**: unset, so writes outside the working directories follow your [permission mode](/docs/en/permission-modes). The block is also on while Claude Code can't read the `permissions` object in your [managed settings](/docs/en/managed-settings#keys-that-fail-closed).

```json settings.json theme={null}
{
  "permissions": {
    "blockWritesOutsideWorkingDirectories": true
  }
}
```

To test the block, ask Claude to use the Write tool to create a file outside your working directories, such as `~/block-test.txt` if your home directory isn't one of them. Claude Code refuses the call, and the refusal says the [setting blocks writes outside the working directories](/docs/en/errors#setting-blocks-writes-outside-the-working-directories).

To lift the block, remove the key from every settings file that sets it, then restart Claude Code.

#### What the write block refuses and what stays writable

Some of Claude Code's own files stay writable, such as plan files, the [scratchpad](/docs/en/claude-directory#session-scratchpad-directory), a [background session](/docs/en/agent-view)'s `tmp` directory, and `.md` files in this project's [auto memory](/docs/en/memory#storage-location).

Along with your own files outside the working directories, the block refuses writes to:

* **Claude Code settings files**: Claude Code [refuses these writes](/docs/en/errors#writes-to-claude-code-settings-files-are-blocked) inside the working directories too, because a settings file can lift the block. Edit settings files yourself.
* **A directory that only repository settings add**: one that [`additionalDirectories`](#permissions-additionaldirectories) lists only in `.claude/settings.json`, or in `.claude/settings.local.json` unless git reports that file as untracked
* **A subagent's worktree**: an [`isolation: worktree`](/docs/en/worktrees#isolate-subagents-with-worktrees) subagent's file edits are refused when its worktree sits outside the working directories
* **Auto memory in a directory the repository chose**: a directory that [`autoMemoryDirectory`](#automemorydirectory) names in repository settings

Writes to settings files stay refused no matter which directories you add. To let a write through in any of the other cases, [add a working directory](#let-one-directory-through-the-read-or-write-block). `/add-dir` needs a directory that already exists, so for subagent worktrees add the `.claude/worktrees` directory at the repository root.
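
If that directory doesn't exist yet, you can create it first. In this sketch, `ensure_worktrees_dir` is a hypothetical helper, and you supply the repository root yourself.

```bash theme={null}
# Hypothetical helper: create <root>/.claude/worktrees and print its path.
# mkdir -p succeeds when the directory already exists.
ensure_worktrees_dir() {
  dir="$1/.claude/worktrees"
  mkdir -p "$dir" && printf '%s\n' "$dir"
}
```

Pass the printed path to `/add-dir` in the session, or to `--add-dir` when you start Claude Code.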

#### Let one directory through the read or write block

To let Claude reach one directory outside the project while `blockReadsOutsideWorkingDirectories` or `blockWritesOutsideWorkingDirectories` is `true`, add it as a working directory. Run `/add-dir <directory>` in the session, pass `--add-dir <directory>` when you start Claude Code, or list it under `additionalDirectories` in your user or managed settings. No [allow rule](/docs/en/permissions#read-and-edit) lets Claude's file tools through either block.

### `permissions.defaultMode`

Set the default [permission mode](/docs/en/permission-modes) for new sessions. When you leave it unset, the [built-in default](/docs/en/permission-modes#which-mode-a-session-starts-in) for your surface applies.

* **Scope**: [`Any file`](#scopes). `auto` and `bypassPermissions` don't take effect from project or local settings, so set them in `~/.claude/settings.json` instead. Before v2.1.257, `bypassPermissions` took effect from any file. For conversations the VS Code extension starts, Claude Code reads only user, managed, and `--settings` values.
* **Type**: string, one of:
  * `"default"`: Claude Code runs file reads inside your working directories and [some other actions](/docs/en/permission-modes#available-modes) without asking
  * `"acceptEdits"`: Claude Code also runs file edits and common filesystem commands such as `mkdir` and `mv` without asking
  * `"plan"`: Claude Code reads and plans; see [plan mode](/docs/en/permission-modes#analyze-before-you-edit-with-plan-mode) for what runs during planning
  * `"auto"`: Claude Code runs without routine prompts; before actions such as shell commands and network requests run, a background classifier checks that they align with your request
  * `"dontAsk"`: Claude Code auto-denies every call that would otherwise prompt, though a [mod](/docs/en/plugins/mods/overview) you installed can still approve [some of those calls](/docs/en/permissions#precedence-among-rules-hooks-and-mods). File reads inside your working directories, other actions that need no approval, and pre-approved tools still run, apart from reads from [network paths](/docs/en/permissions#network-paths)
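  * `"bypassPermissions"`: Claude Code runs tool calls without asking, apart from calls that match a `deny` or `ask` rule and [actions no mode auto-approves](/docs/en/permission-modes#actions-no-mode-auto-approves)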
  * `"manual"`: an alias for `"default"`
* **Default**: unset
* **Per-session overrides**: `--permission-mode` takes precedence over this key for one session, as does `--dangerously-skip-permissions`, its equivalent for `bypassPermissions`

```json settings.json theme={null}
{
  "permissions": {
    "defaultMode": "acceptEdits"
  }
}
```

Permission rules layer on top of every mode: `deny` rules block in every mode, including `bypassPermissions`. See [Permission modes](/docs/en/permission-modes). In cloud sessions, Claude Code honors only `acceptEdits`, `plan`, `default`, and `auto` from this key. For conversations the VS Code extension starts, see [which setting the extension reads for the starting permission mode](/docs/en/permission-modes#switch-permission-modes).

### `permissions.denyInsteadOfPrompting`

Set this to `true` to keep a session running when nobody is there to answer a permission prompt. Claude Code denies a tool call that would otherwise wait on a prompt, and the turn continues. Requires Claude Code v2.1.319 or later.

A call goes ahead if an allow rule, your [permission mode](/docs/en/permission-modes), or auto mode's classifier approves it. To allow most calls that would otherwise prompt, answer from a [`PermissionRequest` hook](/docs/en/hooks#permissionrequest).

* **Scope**: [`User or managed`](#scopes), and `--settings`. A repository can't set it for you.
* **Type**: Boolean
  * `true`: Claude Code denies calls that would otherwise prompt
  * `false`: the same as unset; calls are still denied if another of these sources sets `true`
* **Default**: unset, so a call that needs approval prompts you

In `~/.claude/settings.json`, this example starts sessions in auto mode and denies whatever would still fall back to a prompt:

```json settings.json theme={null}
{
  "permissions": {
    "defaultMode": "auto",
    "denyInsteadOfPrompting": true
  }
}
```

The key applies in `-p` runs, interactive terminal sessions, the [VS Code extension](/docs/en/vs-code), local sessions and [SSH sessions](/docs/en/desktop-ssh) in the [Desktop app](/docs/en/desktop), [subagents](/docs/en/sub-agents), and [agent teams](/docs/en/agent-teams). To deny what would prompt in a single [non-interactive](/docs/en/headless) run instead, pass [`--permission-prompts none`](/docs/en/headless#turn-off-permission-prompts-in-unattended-runs) with `-p`.

#### What else `denyInsteadOfPrompting` stops

With the setting on, Claude Code also stops these requests for an answer:

* **Question and plan tools**: Claude Code leaves out [`AskUserQuestion`](/docs/en/tools-reference#askuserquestion-tool-behavior), `EnterPlanMode`, and `ExitPlanMode`, so a session in plan mode can't leave it on its own. A teammate in an agent team keeps `EnterPlanMode` and `ExitPlanMode`
* **MCP elicitation**: Claude Code cancels an [elicitation request](/docs/en/mcp#respond-to-mcp-elicitation-requests) unless an [`Elicitation` hook](/docs/en/hooks#elicitation) answers it
* **Permission hosts**: Claude Code doesn't ask your [`canUseTool` callback](/docs/en/agent-sdk/user-input) or [`--permission-prompt-tool`](/docs/en/cli-reference#cli-flags). To approve calls from code, answer from a `PermissionRequest` hook. Some calls are denied before any hook is asked, such as [`rm -rf ~`](/docs/en/permission-modes#critical-path-removals-in-each-permission-mode) in `auto` mode when no ask rule covers it
* **Classifier billing notice**: where the [notice about billed classifier requests](/docs/en/auto-mode-classifier-billing) would open a dialog, Claude Code doesn't show it and denies the actions that need those requests

A session can still wait on the [workspace trust dialog](/docs/en/permissions#project-allow-rules-and-workspace-trust) and on [project MCP server approval](/docs/en/mcp#project-server-approvals-and-workspace-trust). Answer both before you leave the session running.

#### Messages from `denyInsteadOfPrompting`

These messages report refused calls. They aren't prompts, so nothing waits for your answer.

The denial Claude reads can open with this text:

```text theme={null}
Permission for this tool use was denied. It requires approval, and this session has no approval surface
```

In `stream-json` output, [the runs that emit a `permission_denied` message](/docs/en/agent-sdk/typescript#sdkpermissiondeniedmessage) report this `decision_reason`:

```text theme={null}
no approval surface in this session; permission request denied automatically
```

In auto mode with the setting on, the turn ends after 20 calls in a row that the classifier blocked or a [safety check refused](/docs/en/errors#auto-mode-cannot-determine-the-safety-of-an-action), and you see this message:

```text theme={null}
20 actions were refused and no work went ahead in between, so Claude stopped.
```

A `-p` run reports that turn as `error_during_execution`.
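
An unattended script can watch for that value to flag the run for review. This sketch assumes the value appears as a quoted string in the run's JSON output. The `ended_with_execution_error` helper and the sample line are hypothetical, and other failures may report the same value.

```bash theme={null}
# Hypothetical helper: succeed when stdin contains the quoted status value.
ended_with_execution_error() {
  grep -qF '"error_during_execution"'
}

# Hypothetical sample, not captured output; the field names are an assumption.
sample='{"type":"result","subtype":"error_during_execution"}'
if printf '%s\n' "$sample" | ended_with_execution_error; then
  echo "run needs review"
fi
```

In a real job, pipe the output of `claude -p` with `--output-format json` into the helper in place of the sample.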

### `permissions.disableBypassPermissionsMode`

Turn off [`bypassPermissions` mode](/docs/en/permission-modes#skip-all-checks-with-bypasspermissions-mode).

* **Scope**: [`Any file`](#scopes). Typically set in [managed settings](/docs/en/managed-settings) to enforce organizational policy.
* **Type**: the string `"disable"`
* **Default**: unset
* **Per-session overrides**: while this key is set, Claude Code ignores the `--dangerously-skip-permissions` flag and opens the session in another permission mode, such as the one in the [`permissions.defaultMode`](#permissions-defaultmode) setting

```json settings.json theme={null}
{
  "permissions": {
    "disableBypassPermissionsMode": "disable"
  }
}
```

### `skipAutoPermissionPrompt`

The `skipAutoPermissionPrompt` setting does nothing in v2.1.353 and later. Claude Code still accepts the key, so you can leave it in your settings file.

On v2.1.352 or earlier, set the key to `true` to skip the one-time terminal notice that you see after you or your organization turns on [auto mode](/docs/en/permission-modes#eliminate-prompts-with-auto-mode).

* **Scope**: [`User or managed`](#scopes). A repository can't set it for you.
* **Type**: Boolean
* **Default**: unset

```json settings.json theme={null}
{
  "skipAutoPermissionPrompt": true
}
```

### `skipDangerousModePermissionPrompt`

Skip the confirmation dialog Claude Code shows before a session enters `bypassPermissions` mode, whether from `--dangerously-skip-permissions` or from `defaultMode: "bypassPermissions"`. Claude Code writes `true` here in your user settings when you accept that dialog once.

* **Scope**: [`User, local, or managed`](#scopes), and files passed with `--settings`. [Background sessions](/docs/en/permission-modes#bypass-permissions-ignored-in-a-background-session) count only user and managed settings. An untrusted repository can't skip the dialog for you.
* **Type**: Boolean
  * `true`: Claude Code skips the confirmation dialog before a session enters `bypassPermissions` mode
  * `false`: the same as unset; the dialog appears unless another of these files sets `true`
* **Default**: unset, so the dialog appears

```json settings.json theme={null}
{
  "skipDangerousModePermissionPrompt": true
}
```

## Sandbox settings

Isolate the commands Claude runs from your filesystem, your network, and your credentials. For how sandboxing works and platform requirements, see [Sandboxing](/docs/en/sandboxing).

### `sandbox`

Isolate the Bash commands Claude runs from your filesystem and network with [sandboxing](/docs/en/sandboxing). Turn the sandbox on with `enabled`, then narrow or widen what sandboxed commands can touch with the `filesystem`, `network`, and `credentials` sub-objects. The sandbox runs on macOS, Linux, and WSL2.

* **Scope**: [`Any file`](#scopes)
* **Type**: object with `enabled`, `failIfUnavailable`, `autoAllowBashIfSandboxed`, `excludedCommands`, `allowUnsandboxedCommands`, `enableWeakerNestedSandbox`, `enableWeakerNetworkIsolation`, `allowAppleEvents`, `allowNestedUserNamespaces`, `bwrapPath`, `socatPath`, `ignoreViolations`, and `ripgrep`, plus the `filesystem`, `network`, and `credentials` objects
* **Default**: unset, so [`enabled`](#sandbox-enabled) is `false`

This example turns the sandbox on, skips most permission prompts for sandboxed commands, and runs `docker compose` outside the sandbox. It also opens two extra write paths, hides your PostgreSQL password file, and pre-allows GitHub and npm:

```json settings.json theme={null}
{
  "sandbox": {
    "enabled": true,
    "autoAllowBashIfSandboxed": true,
    "excludedCommands": ["docker compose *"],
    "filesystem": {
      "allowWrite": ["/tmp/build", "~/.kube"],
      "denyRead": ["~/.pgpass"]
    },
    "network": {
      "allowedDomains": ["github.com", "*.npmjs.org"]
    }
  }
}
```

If you set the `enabled` or `failIfUnavailable` key in managed settings, the managed value applies. Claude Code merges array keys across the settings scopes the session loads, so a developer can append entries; see [Limit which sandbox settings developers can change](/docs/en/sandbox-admin-config#keep-developers-from-widening-the-policy) for the managed-only locks. To require Bash sandboxing for an organization, see [Deploy a Bash sandboxing policy](/docs/en/sandbox-admin-config#enforce-sandboxing-with-managed-settings).
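
As a minimal sketch of these two rules, assume a managed file and a user file that both have a `sandbox` block, with no managed-only locks set. The managed file turns the sandbox on and allows GitHub:

```json managed-settings.json theme={null}
{
  "sandbox": {
    "enabled": true,
    "network": {
      "allowedDomains": ["github.com"]
    }
  }
}
```

The user file tries to turn the sandbox off and appends a domain:

```json settings.json theme={null}
{
  "sandbox": {
    "enabled": false,
    "network": {
      "allowedDomains": ["*.npmjs.org"]
    }
  }
}
```

Under those assumptions, the sandbox should stay on because the managed `enabled` value applies, and both domains should end up in the merged list.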

### `sandbox.enabled`

Turn on [sandboxing](/docs/en/sandboxing) for Bash commands. When you pick a mode in the `/sandbox` panel, Claude Code writes this key to `.claude/settings.local.json` for the current project; set it in `~/.claude/settings.json` to sandbox every project.

* **Scope**: [`Any file`](#scopes), with [limits on project and local settings](/docs/en/sandbox-admin-config#repository-settings-under-an-admin-required-sandbox)
* **Type**: Boolean
  * `true`: Claude Code sandboxes Bash commands
  * `false`: Bash commands run unsandboxed by default. On Linux and WSL2, some filesystem limits still apply while [`CLAUDE_CODE_SUBPROCESS_ENV_SCRUB`](/docs/en/env-vars#what-the-subprocess-environment-scrub-removes) is set to `1`
* **Default**: `false`

```json settings.json theme={null}
{
  "sandbox": {
    "enabled": true
  }
}
```

On Linux and WSL2, the sandbox needs `bubblewrap` and `socat`; see [Set up Linux and WSL2](/docs/en/sandbox-setup#set-up-linux-and-wsl2). When the sandbox can't start, Claude Code runs commands unsandboxed unless you also set [`failIfUnavailable`](#sandbox-failifunavailable).

### `sandbox.failIfUnavailable`

Make Claude Code exit with an error at startup when `sandbox.enabled` is `true` but the sandbox can't start, either because the platform doesn't support it or because the dependency check fails. Without this key, Claude Code runs commands unsandboxed in that case. Use it in managed deployments that require sandboxing.

With this key on, Claude Code doesn't start on a platform the sandbox doesn't support. See [Choose a rollout option for Windows computers](/docs/en/sandbox-admin-config#plan-for-native-windows).

* **Scope**: [`Any file`](#scopes), with [limits on project and local settings](/docs/en/sandbox-admin-config#repository-settings-under-an-admin-required-sandbox)
* **Type**: Boolean
  * `true`: Claude Code exits with an error when `sandbox.enabled` is `true` but the sandbox fails its startup check for platform support and dependencies
    * In an [Anthropic-hosted environment](/docs/en/cloud-environments), Claude Code can start anyway and run commands unsandboxed
    * If the sandbox passes that check and then fails to initialize, the session runs and Claude Code [refuses each sandboxed command](/docs/en/sandbox-troubleshooting#commands-refused-with-sandbox-is-required)
  * `false`: Claude Code can run commands unsandboxed when the sandbox can't start. On native Windows in strict sandbox mode, it [refuses PowerShell commands](/docs/en/sandbox-admin-config#plan-for-native-windows), except for some excluded ones
* **Default**: `false`

This turns the sandbox on for managed machines and sets `failIfUnavailable` to `true`:

```json managed-settings.json theme={null}
{
  "sandbox": {
    "enabled": true,
    "failIfUnavailable": true
  }
}
```

### `sandbox.autoAllowBashIfSandboxed`

Let Claude Code run sandboxed Bash commands without a permission prompt. Commands that can't run in the sandbox still go through the regular permission flow. Outside plan mode and auto mode, sandboxed commands can skip a bare `Bash` ask rule. To set this key to `true` in managed settings, add it to the `sandbox` block of your [highest-ranked managed source](/docs/en/managed-settings#how-claude-code-combines-managed-sources).

* **Scope**: [`Any file`](#scopes)
* **Type**: Boolean
  * `true`: Claude Code runs most sandboxed Bash commands without a permission prompt, as [Auto-allow mode](/docs/en/sandbox-setup#auto-allow-mode) describes; `CLAUDE_CODE_SUBPROCESS_ENV_SCRUB` turns auto-allow off
  * `false`: sandboxed commands go through the regular permission flow, so your allow rules and permission mode decide. The `/sandbox` **Mode** tab calls this regular permissions mode
* **Default**: `false`. Before v2.1.324, the default was `true`

To keep the sandbox on and run sandboxed commands without a permission prompt, set both keys in your `sandbox` block:

```json settings.json theme={null}
{
  "sandbox": {
    "enabled": true,
    "autoAllowBashIfSandboxed": true
  }
}
```

In Claude Code v2.1.345 and later, the setting doesn't approve commands in [auto mode](/docs/en/permission-modes#eliminate-prompts-with-auto-mode). If [`permissions.blockReadsOutsideWorkingDirectories`](#permissions-blockreadsoutsideworkingdirectories) is also on, the `sandbox.autoAllowBashIfSandboxed` setting can change [whether you or the auto mode classifier reviews](/docs/en/permission-modes#actions-no-mode-auto-approves) a command that reads outside your working directories.

### `sandbox.excludedCommands`

Name commands that Claude Code runs outside the sandbox, such as tools that don't work under it. Each entry uses the same syntax as the content of a `Bash(...)` [permission rule](/docs/en/permissions#permission-rule-syntax): an exact command, a prefix such as `docker *`, or a wildcard pattern. A pattern with no wildcard is an exact match, so `docker` matches only `docker` with no arguments.

Your entries take a Bash call out of the sandbox only when they cover every command in it, and some call shapes stay sandboxed even then. A `docker *` entry alone doesn't take `npm ci && docker build .` out of the sandbox.

* **Scope**: [`Any file`](#scopes). Entries combine into one list. Claude Code ignores entries in `.claude/settings.json` and `.claude/settings.local.json` when [certain managed or `--settings` keys](/docs/en/sandbox-admin-config#repository-settings-under-an-admin-required-sandbox) are set. On Linux and WSL2, it ignores the whole list while [`CLAUDE_CODE_SUBPROCESS_ENV_SCRUB`](/docs/en/env-vars#variables) is set to `1`.
* **Type**: array of command patterns
* **Default**: unset, so no command is excluded

```json settings.json theme={null}
{
  "sandbox": {
    "excludedCommands": ["docker compose *"]
  }
}
```

Claude Code can keep a Bash call sandboxed when it has one of these shapes, among others:

* A full path or a `make` target, such as `/usr/local/bin/docker ps` or `make up`, under a `docker *` entry
* A command starting with `sudo`, `eval`, `xargs`, or `unshare`
* A `cd`, `pushd`, or `popd`, wherever it appears in the call
* A command substitution, a subshell, or a control-flow block such as `if` or `for`
* A redirection, such as `docker build . > build.log` or a `<<EOF` heredoc, other than one that only duplicates a file descriptor, as `2>&1` does
* A command name that comes from a variable
* A `git clone`, `git init`, `git worktree add`, `git worktree move`, or `git bundle create` with a path argument that is absolute, starts with `~`, or contains a `..` segment

For example, `cd build && docker compose up` stays sandboxed under a `docker *` entry, and adding a `cd` entry doesn't change that. Under a `git *` entry, `git clone <url> vendor/lib` runs outside the sandbox, but `git clone <url> ~/tools` stays sandboxed. A clone writes a whole tree of files, possibly executable ones, wherever its destination path points.
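
Because entries must cover every command in a call, each command in a chained call needs to match an entry. A minimal sketch for `npm ci && docker build .`, assuming the call has none of the shapes that stay sandboxed:

```json settings.json theme={null}
{
  "sandbox": {
    "excludedCommands": ["npm ci", "docker *"]
  }
}
```

The `npm ci` entry has no wildcard, so it matches only that exact command and doesn't cover `npm ci` with extra arguments.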

Excluded commands still go through the regular permission flow. The `excludedCommands` list isn't a security boundary: an excluded command [can run unsandboxed](/docs/en/sandbox-setup#run-commands-outside-the-sandbox-with-excludedcommands), with the same access to files, credentials, and hosts that you have. When a tool only needs to write somewhere specific, [`filesystem.allowWrite`](#sandbox-filesystem-allowwrite) keeps it sandboxed.

### `sandbox.allowUnsandboxedCommands`

Let Claude retry a command outside the sandbox with the `dangerouslyDisableSandbox` parameter, such as after the sandbox blocks it. To turn off these retries from `/sandbox`, select **Strict sandbox mode** on the **Overrides** tab.

* **Scope**: [`Any file`](#scopes). If you set `false` in user settings, `--settings`, or managed settings, it overrides a project's `true`. For user settings, this requires v2.1.285 or later. With `false` in managed settings or `--settings`, Claude Code can also [ignore some repository settings](/docs/en/sandbox-admin-config#repository-settings-under-an-admin-required-sandbox).
* **Type**: Boolean
  * `true`: Claude can retry a command outside the sandbox with the `dangerouslyDisableSandbox` parameter
  * `false`: Claude Code ignores the `dangerouslyDisableSandbox` parameter when the value in effect comes from user settings, `--settings`, or managed settings, and by default also when it comes from a project or local file. While the sandbox is running, every command Claude runs is then sandboxed unless it matches an [`excludedCommands`](#sandbox-excludedcommands) entry
* **Default**: `true`

[Whether you see a prompt for a retry](/docs/en/sandbox-setup#the-unsandboxed-retry-escape-hatch) depends on your permission mode and permission rules. To be prompted on Bash retries in auto mode and `bypassPermissions` mode, add an [ask rule](/docs/en/permissions#match-by-input-parameter) for `Bash(dangerouslyDisableSandbox:true)`.
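
A minimal sketch of that ask rule, assuming you leave retries on and want to approve each one:

```json settings.json theme={null}
{
  "permissions": {
    "ask": ["Bash(dangerouslyDisableSandbox:true)"]
  },
  "sandbox": {
    "enabled": true,
    "allowUnsandboxedCommands": true
  }
}
```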

This turns on strict sandbox mode in managed settings:

```json managed-settings.json theme={null}
{
  "sandbox": {
    "enabled": true,
    "allowUnsandboxedCommands": false
  }
}
```
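
Strict mode still honors `excludedCommands`. One possible policy, assuming `docker compose` is the only tool your developers need outside the sandbox, pairs the two keys:

```json managed-settings.json theme={null}
{
  "sandbox": {
    "enabled": true,
    "allowUnsandboxedCommands": false,
    "excludedCommands": ["docker compose *"]
  }
}
```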

Commands you type at the [`!` shell-mode prompt](/docs/en/interactive-mode#shell-mode-with-prefix) run [outside the sandbox](/docs/en/sandbox-reference#what-runs-outside-the-sandbox) in most sessions, whether `allowUnsandboxedCommands` is `true` or `false`.

When you set this key to `false` and `sandbox.enabled` to `true` in managed settings, Claude's iOS Simulator tools can be off on Claude Desktop v5.1231.0 or later. To find out when the tools are off and how to turn them back on, see [Keep simulator tools on with a required sandbox](/docs/en/desktop-ios-simulator#keep-simulator-tools-on-with-a-required-sandbox).

### `sandbox.filesystem`

Control which paths sandboxed commands can read and write. By default they can read most of the filesystem, including credential files that aren't [hidden by default](/docs/en/sandbox-reference#credentials-hidden-by-default), and write to paths such as these:

* The working directory and the per-user temp directory
* Directories you add with `--add-dir`, `/add-dir`, or `permissions.additionalDirectories`
* `/tmp/claude`

Widen or narrow that access with the arrays of paths under **Type**, or turn filesystem isolation off with the `disabled` key.

* **Scope**: [`Any file`](#scopes)
* **Type**: object with `allowWrite`, `denyWrite`, `denyRead`, `allowRead`, and `ask` arrays, plus the `allowManagedReadPathsOnly` and `disabled` Booleans
* **Default**: unset, so the default read and write limits apply

This example lets sandboxed commands write to a build directory and your kubeconfig, and hides your PostgreSQL password file:

```json settings.json theme={null}
{
  "sandbox": {
    "filesystem": {
      "allowWrite": ["/tmp/build", "~/.kube"],
      "denyRead": ["~/.pgpass"]
    }
  }
}
```

Claude Code enforces these lists at the OS sandbox boundary, so they apply to every subprocess a sandboxed command starts, such as `kubectl`, `terraform`, or `npm`. It also adds the paths and domains from [permission rules](/docs/en/sandboxing#permission-rules) in your settings to the sandbox lists:

* `Edit` allow rules go to `allowWrite`, and `Edit` deny rules go to `denyWrite`
* `Read` deny rules go to `denyRead`
* `WebFetch(domain:...)` allow and deny rules go to the [`network`](#sandbox-network) domain lists

Claude Code merges these lists across the settings files the session loads, apart from locked and excluded sources:

* **Managed-only locks**: the [`allowManagedReadPathsOnly`](#sandbox-filesystem-allowmanagedreadpathsonly) setting limits `allowRead` to entries from managed settings, and [`allowManagedDomainsOnly`](#sandbox-network-allowmanageddomainsonly) does the same for allowed domains
* **Repository entries**: if you set `allowManagedDomainsOnly` to `true`, or set `allowUnsandboxedCommands` to `false` in managed settings or `--settings`, Claude Code can [ignore some entries](/docs/en/sandbox-admin-config#repository-settings-under-an-admin-required-sandbox) in a repository's settings files
* **Excluded sources**: if you exclude a source with [`--setting-sources`](/docs/en/cli-reference) or the Agent SDK's [`settingSources`](/docs/en/agent-sdk/claude-code-features#control-filesystem-settings-with-settingsources) option, its `filesystem` entries, `Edit` rules, and `Read` deny rules don't apply to the sandbox

When you edit a list during a session, Claude Code [applies the change to the running session](/docs/en/settings#when-edits-take-effect).
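
Because permission rules feed the sandbox lists, a `permissions` block alone can change what sandboxed commands reach. A minimal sketch for user settings, assuming no managed lock or excluded source drops these rules:

```json settings.json theme={null}
{
  "permissions": {
    "allow": ["Edit(//tmp/build/**)", "WebFetch(domain:github.com)"],
    "deny": ["Edit(//etc/**)", "Read(~/.pgpass)"]
  },
  "sandbox": {
    "enabled": true
  }
}
```

Under those assumptions, `/tmp/build` should join `allowWrite`, `/etc` should join `denyWrite`, `~/.pgpass` should join `denyRead`, and `github.com` should join the allowed domains. The rules write absolute paths as `//path` because they use permission rule syntax.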

#### Sandbox path prefixes

Paths in the `sandbox.filesystem` lists and in [`credentials.files`](#sandbox-credentials-files) resolve by their prefix:

| Prefix | Meaning | Example |
| :- | :- | :- |
| `/` | Absolute path from filesystem root | `/tmp/build` stays `/tmp/build` |
| `~/` | Relative to home directory | `~/.kube` becomes `$HOME/.kube` |
| `./` or no prefix | Relative to the project root for project settings, or to `~/.claude` for user settings | `./output` in `.claude/settings.json` resolves to `<project-root>/output` |

The `//path` prefix for absolute paths also works. This syntax differs from [Read and Edit permission rules](/docs/en/permissions#read-and-edit), which use `//path` for absolute paths and `/path` for project-relative paths. Sandbox filesystem paths follow standard conventions, so `/tmp/build` is an absolute path. If you wrote `/path` expecting it to resolve relative to the project, switch to `./path`.

In the `sandbox.filesystem` lists, Claude Code strips a trailing slash from a directory path, so `~/.aws` and `~/.aws/` match the same directory.
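
A minimal sketch that uses each prefix once, assuming it lives in a project's `.claude/settings.json` and no stricter setting ignores the repository's entries:

```json settings.json theme={null}
{
  "sandbox": {
    "filesystem": {
      "allowWrite": ["/tmp/build", "~/.kube", "./output"]
    }
  }
}
```

If you move this block to `~/.claude/settings.json`, the first two entries keep their meaning, but `./output` resolves to `~/.claude/output` instead of `<project-root>/output`.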

##### Where wildcards work in sandbox paths

On macOS, the wildcards `*`, `?`, and `**` work in all of the following path lists. On Linux and WSL2, they work in fewer places:

| `sandbox.filesystem` list | What works on Linux and WSL2 | Example that doesn't work on Linux and WSL2 | What to write instead |
| :- | :- | :- | :- |
| `denyRead`, `allowRead`, and [`ask`](#sandbox-filesystem-ask) for reads | A trailing `/**` works, so `~/build/**` covers the same directory as `~/build`. Any other wildcard works only after the first directory name of the entry's [full path](#sandbox-path-prefixes). | `/**/*.pem` in `denyRead` covers nothing, so it blocks no reads | `/srv/**/*.pem`, with one entry for each top-level directory |
| `allowWrite`, `denyWrite`, and `ask` for writes | Only a trailing `/**` works, so `~/build/**` covers the same directory as `~/build` | `./src/*` covers only a file or directory in `src` that is itself named `*`, and nothing when there is none | `./src`, which covers everything under `src`, or one entry for each path |

In `~/keys/*.pem`, the wildcard comes after the first directory name, which is `home` for a home directory of `/home/alice`:

```text theme={null}
~/keys/*.pem              the entry
/home/alice/keys/*.pem    its full path
 ^^^^                     the first directory name, home
```
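
A minimal sketch of entries that should work on macOS, Linux, and WSL2 alike, assuming project settings and that your keys live under `/srv` and `~/keys`. Each read wildcard comes after the first directory name, and the write entry uses no wildcard:

```json settings.json theme={null}
{
  "sandbox": {
    "filesystem": {
      "denyRead": ["/srv/**/*.pem", "~/keys/*.pem"],
      "denyWrite": ["./src"]
    }
  }
}
```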

On Linux and WSL2, the **Config** tab of `/sandbox` in a session warns about `Edit` permission rules that contain a wildcard other than a trailing `/**`. Those wildcards don't work for sandboxed commands. Add each path the rule should cover, or the directory that holds them, to `allowWrite` for an allow rule or `denyWrite` for a deny rule.
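
As a sketch for project settings, assume a deny rule for YAML files in a hypothetical `example-config` directory at the project root. The matching `denyWrite` entry names the directory that holds them:

```json settings.json theme={null}
{
  "permissions": {
    "deny": ["Edit(/example-config/*.yaml)"]
  },
  "sandbox": {
    "filesystem": {
      "denyWrite": ["./example-config"]
    }
  }
}
```

The `denyWrite` entry is broader than the rule because it blocks writes to everything in the directory. List individual files instead if sandboxed commands need to write other files there.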

##### Directory names with brackets, braces, or parentheses

To allow or block a directory whose name contains brackets, write the name as it is, such as `./app/[slug]`. In that entry, `[slug]` is the directory's real name, brackets included:

```text theme={null}
app/
└── [slug]/
    └── page.tsx
```

That entry covers everything under the directory, so leave off a trailing `/**`. On macOS, Linux, and WSL2, the `app/[slug]` directory has to exist when the sandboxed command starts.

* **Brackets such as `[slug]`**: in every list on macOS, and in `denyRead` and `allowRead` on Linux and WSL2, the brackets in `./app/[slug]` are also a pattern. The entry then also matches any path under `app` whose name is a single character from `slug`, such as `app/s` or `app/g`. With that entry in `allowRead`, or in `allowWrite` on macOS, sandboxed commands can reach those paths as well. Rename any of those paths that they shouldn't reach.
* **Brackets such as `[user-id]` or `[post-id]`, where the character before the hyphen sorts after the character that follows it**: `./app/[user-id]` covers only the directory with exactly that name, in every list on every platform.
* **Braces and parentheses**: these are ordinary characters, so `~/data/{keys,tokens}` covers one directory named `{keys,tokens}`, not two alternatives. To cover `~/data/keys` and `~/data/tokens`, add each as its own entry.
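
A minimal sketch for project settings that applies these rules, assuming `app/[slug]` already exists. It writes the bracketed name as is and lists the two `~/data` directories separately instead of using braces:

```json settings.json theme={null}
{
  "sandbox": {
    "filesystem": {
      "denyWrite": ["./app/[slug]"],
      "denyRead": ["~/data/keys", "~/data/tokens"]
    }
  }
}
```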

### `sandbox.filesystem.allowWrite`

Add paths where sandboxed commands can write, beyond the working directory, the per-user temp directory, and the directories you've added with `--add-dir`, `/add-dir`, or `permissions.additionalDirectories`. Use it when a subprocess such as `kubectl` or a build tool needs to write outside the project.

Avoid directories on `$PATH`, system configuration, and shell startup files, because code written there can run outside the sandbox later.

* **Scope**: [`Any file`](#scopes), with [limits on project and local settings](/docs/en/sandbox-admin-config#repository-settings-under-an-admin-required-sandbox)
* **Type**: array of path strings, using the [sandbox path prefixes](#sandbox-path-prefixes)
* **Default**: unset, so sandboxed commands have the [default write access](#sandbox-filesystem)

This lets a build write under `/tmp/build` and lets `kubectl` update your kubeconfig:

```json settings.json theme={null}
{
  "sandbox": {
    "filesystem": {
      "allowWrite": ["/tmp/build", "~/.kube"]
    }
  }
}
```

On Linux and WSL2, an entry for a path that doesn't exist yet has no effect, so create the path first. To change a file at a [protected path](/docs/en/sandbox-reference#protected-paths), edit it yourself.

Claude Code merges this key's entries across the settings files that the session loads, and adds the paths from `Edit(...)` allow rules that [apply to the sandbox](/docs/en/sandbox-reference#permission-rules).

A stricter setting can make Claude Code ignore the entries in a repository's settings, for example:

* The [`permissions.blockReadsOutsideWorkingDirectories`](#sandboxed-commands-under-the-block) setting, when it covers sandboxed commands. Claude Code then ignores the repository's `Edit(...)` rule paths too.
* [Certain keys](/docs/en/sandbox-admin-config#repository-settings-under-an-admin-required-sandbox) or a read deny, such as a `denyRead` entry, in managed settings or `--settings`.

### `sandbox.filesystem.denyWrite`

Block sandboxed commands from writing to specific paths, including paths inside a directory that is otherwise writable.

* **Scope**: [`Any file`](#scopes)
* **Type**: array of path strings, using the [sandbox path prefixes](#sandbox-path-prefixes)
* **Default**: unset

This keeps sandboxed commands from changing system configuration or installing binaries:

```json settings.json theme={null}
{
  "sandbox": {
    "filesystem": {
      "denyWrite": ["/etc", "/usr/local/bin"]
    }
  }
}
```

Claude Code merges entries across every settings scope the session loads.
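
To protect one path inside a writable directory, pair the two lists. A minimal sketch, where `example-release` is a hypothetical subdirectory and both paths are assumed to exist already:

```json settings.json theme={null}
{
  "sandbox": {
    "filesystem": {
      "allowWrite": ["/tmp/build"],
      "denyWrite": ["/tmp/build/example-release"]
    }
  }
}
```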

### `sandbox.filesystem.denyRead`

Block sandboxed commands from reading specific paths, such as credential files that the default read policy would otherwise expose. To protect a credential file and keep it usable through the sandbox proxy, see [`sandbox.credentials`](#sandbox-credentials) instead.

* **Scope**: [`Any file`](#scopes)
* **Type**: array of path strings, using the [sandbox path prefixes](#sandbox-path-prefixes)
* **Default**: unset, so sandboxed commands keep the [default read access](/docs/en/sandbox-reference#filesystem-isolation), which excludes [common credential locations](/docs/en/sandbox-reference#credentials-hidden-by-default)

```json settings.json theme={null}
{
  "sandbox": {
    "filesystem": {
      "denyRead": ["~/.pgpass"]
    }
  }
}
```

Claude Code merges entries across every settings scope the session loads. When [`filesystem.disabled`](#sandbox-filesystem-disabled) is `true`, Claude Code doesn't enforce these entries. On Linux and WSL2, your working directory and the paths you grant write access to stay readable if they're at or inside a listed path.

### `sandbox.filesystem.allowRead`

Re-open reading for specific paths inside a region that [`denyRead`](#sandbox-filesystem-denyread) blocks or that's [hidden by default](/docs/en/sandbox-reference#credentials-hidden-by-default). An exact or wildcard `denyRead` entry stays blocked inside a broader `allowRead` directory.

When a wildcard `denyRead` entry such as `~/**/.env` matches a directory, Claude Code blocks reads of its contents as well.

* **Scope**: [`Any file`](#scopes), with [limits on project and local settings](/docs/en/sandbox-admin-config#repository-settings-under-an-admin-required-sandbox). In project or local settings, Claude Code ignores an entry for a credential location that's [hidden by default](/docs/en/sandbox-reference#credentials-hidden-by-default) or for a path inside one.
* **Type**: array of path strings, using the [sandbox path prefixes](#sandbox-path-prefixes)
* **Default**: unset

In project settings, this example limits what sandboxed commands can read in your home directory and keeps the project readable:

```json settings.json theme={null}
{
  "sandbox": {
    "filesystem": {
      "denyRead": ["~/"],
      "allowRead": ["."]
    }
  }
}
```

Claude Code resolves a `.` entry to the project root in project settings and to `~/.claude` in user settings. It merges entries across the settings files the session loads unless [`allowManagedReadPathsOnly`](#sandbox-filesystem-allowmanagedreadpathsonly) is set. While the [`permissions.blockReadsOutsideWorkingDirectories`](#sandboxed-commands-under-the-block) setting covers sandboxed commands, it excludes entries from repository settings.

Claude Code can also exclude a repository's `allowRead` entries in these cases:

* Managed settings or `--settings` include [certain keys](/docs/en/sandbox-admin-config#repository-settings-under-an-admin-required-sandbox) or a read deny, such as a `denyRead` entry.
* An [`ask`](#sandbox-filesystem-ask) entry in your user settings blocks reads. Claude Code then excludes some entries, such as those at or inside the blocked path.
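
To re-open a directory but keep some files in it blocked, add a narrower `denyRead` entry. A minimal sketch for user settings, assuming your projects live under `~/work`:

```json settings.json theme={null}
{
  "sandbox": {
    "filesystem": {
      "denyRead": ["~/", "~/**/.env"],
      "allowRead": ["~/work"]
    }
  }
}
```

Under that assumption, sandboxed commands should be able to read `~/work`, while `.env` files inside it stay blocked by the wildcard entry.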

### `sandbox.filesystem.ask`

List paths that you want to approve before sandboxed commands use them. If a blocked command's error names the path, you see a permission prompt after Claude finishes responding. Requires Claude Code v2.1.354 or later.

* **Scope**: [`Any file`](#scopes)
* **Type**: array of path strings, using the [sandbox path prefixes](#sandbox-path-prefixes), or objects with a `path` field and these optional fields:
  * `access`: `"write"` to block only writes
  * `reason`: text to show in the permission prompt, ignored in project and local settings
  * `yesLasts`: `"session"` to remove the choice to save your approval for later sessions
* **Default**: unset

This example for your user settings blocks access to `~/Notes` and write access to `~/Reports` until you allow each path:

```json settings.json theme={null}
{
  "sandbox": {
    "filesystem": {
      "ask": [
        "~/Notes",
        { "path": "~/Reports", "access": "write", "yesLasts": "session" }
      ]
    }
  }
}
```
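
To tell whoever sees the prompt why a path is guarded, add a `reason`. A minimal sketch, assuming user or managed settings because project and local settings ignore this field; the reason text is only an example:

```json settings.json theme={null}
{
  "sandbox": {
    "filesystem": {
      "ask": [
        {
          "path": "~/Reports",
          "access": "write",
          "reason": "Example reason: check before changing shared reports"
        }
      ]
    }
  }
}
```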

Your approval lasts for the current session. If the permission prompt offers **always**, choose it to save an allow rule that you can delete in [`/permissions`](/docs/en/permissions#manage-permissions). What your approval allows depends on where the entry is:

* **User settings, managed settings, or `--settings`**: reads, plus writes as with [`allowWrite`](#sandbox-filesystem-allowwrite)
* **Project or local settings**: the access that commands would have without the entry

Access to a listed path doesn't depend on your approval in these cases:

* **Not blocked**: cases include Claude's [file tools](/docs/en/permissions#read-and-edit), [commands outside the sandbox](/docs/en/sandbox-reference#what-runs-outside-the-sandbox), and reads that an applied [`allowRead`](#sandbox-filesystem-allowread) entry at or inside the path allows
* **Readable on Linux and WSL2**: the session's starting folder or an added [working directory](/docs/en/permissions#working-directories), if it's at or inside the path
* **Still blocked after you approve**: access that [`denyRead`](#sandbox-filesystem-denyread) and [`denyWrite`](#sandbox-filesystem-denywrite) entries or `Read` and `Edit` deny rules block
* **Blocked with no permission prompt**: cases include `claude -p` runs and entries from the [Enterprise Admin Console](https://claude.com/docs/third-party/claude-desktop/admin-console-claude-code) or [parent settings](/docs/en/managed-settings#let-an-embedding-host-add-policy)

### `sandbox.filesystem.allowManagedReadPathsOnly`

Honor only the [`allowRead`](#sandbox-filesystem-allowread) entries that come from managed settings. Claude Code still merges `denyRead` entries from every settings scope the session loads. If your organization sets Claude Desktop's [`allowedWorkspaceFolders`](https://claude.com/docs/third-party/claude-desktop/configuration#allowedworkspacefolders) policy, Desktop turns this key on in the [settings it passes to Claude Code](/docs/en/managed-settings#let-an-embedding-host-add-policy).

* **Scope**: [`Managed`](#scopes)
* **Type**: Boolean
  * `true`: Claude Code honors only the `allowRead` entries from managed settings
  * `false`: `allowRead` entries from other settings files can merge in
* **Default**: `false`

This example limits what sandboxed commands can read in the home directory, re-opens `~/work`, and ignores `allowRead` entries from other settings files:

```json managed-settings.json theme={null}
{
  "sandbox": {
    "filesystem": {
      "denyRead": ["~/"],
      "allowRead": ["~/work"],
      "allowManagedReadPathsOnly": true
    }
  }
}
```

See [Limit which sandbox settings developers can change](/docs/en/sandbox-admin-config#keep-developers-from-widening-the-policy).

### `sandbox.filesystem.disabled`

Skip filesystem isolation while keeping network isolation. Sandboxed commands get unrestricted read and write access to the host filesystem.

> [!WARNING]
>
> With this key on, sandboxed commands can write anywhere you can, including shell startup files, executables on `$PATH`, and `~/.claude/settings.json`, and so widen their own access. That risk remains when the [`allowManagedDomainsOnly`](#sandbox-network-allowmanageddomainsonly) setting is on. Use this key only for workloads you trust.

* **Scope**: [`User or managed`](#scopes). Claude Code ignores a `true` in user settings or `--settings` when managed settings do any of these:

  * Set this key to `false`
  * Set another `sandbox.filesystem` key
  * List a `sandbox.credentials.files` entry with `"mode": "deny"`
  * Set [`sandbox.credentials.preset`](#sandbox-credentials-preset) to `"standard"`

  Valid `mask` entries, `envVars` entries, and `Read` or `Edit` deny rules don't lock this key.
* **Type**: Boolean
  * `true`: Claude Code skips filesystem isolation and keeps network isolation. Some filesystem limits still apply while [`CLAUDE_CODE_SUBPROCESS_ENV_SCRUB`](/docs/en/env-vars#what-the-subprocess-environment-scrub-removes) is set to `1`
  * `false`: filesystem isolation stays on
* **Default**: `false`, so filesystem isolation stays on

This leaves the filesystem open and [pre-allows](#sandbox-network-alloweddomains) GitHub and npm:

```json settings.json theme={null}
{
  "sandbox": {
    "enabled": true,
    "filesystem": {
      "disabled": true
    },
    "network": {
      "allowedDomains": ["github.com", "*.npmjs.org"]
    }
  }
}
```

With filesystem isolation off, Claude Code doesn't enforce the following limits:

* `denyRead`, `denyWrite`, and [`ask`](#sandbox-filesystem-ask) entries
* Deny entries in `credentials.files`, including `mask` entries that fell back to denying
* The list of [locations hidden by default](/docs/en/sandbox-reference#credentials-hidden-by-default)

`credentials.envVars` entries and applied `mask` entries keep working.
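
To stop developers from turning filesystem isolation off, one option is to set this key to `false` in managed settings. A minimal sketch, after which Claude Code should ignore a `true` in user settings or `--settings`:

```json managed-settings.json theme={null}
{
  "sandbox": {
    "enabled": true,
    "filesystem": {
      "disabled": false
    }
  }
}
```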

### `sandbox.ignoreViolations`

Silence sandbox violation reports for paths that you expect a command to probe and be denied, such as `/etc/hosts` for a tool that checks it on startup. Those denials then don't show up as violations or in what Claude sees. The sandbox still blocks the access; only the report is suppressed. Each key is a substring to match against the command, with `*` matching every command. Each value lists substrings of the violations to ignore for that command, such as a filesystem path.

* **Scope**: [`Any file`](#scopes), with [limits on project and local settings](/docs/en/sandbox-admin-config#repository-settings-under-an-admin-required-sandbox)
* **Type**: object mapping a command substring to an array of violation substrings, usually paths
* **Default**: unset, so every violation is reported

```json settings.json theme={null}
{
  "sandbox": {
    "ignoreViolations": {
      "*": ["/etc/hosts"]
    }
  }
}
```
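
To keep the report for every other command, use a command substring as the key instead of `*`. A minimal sketch, where `example-cli` is a hypothetical tool name:

```json settings.json theme={null}
{
  "sandbox": {
    "ignoreViolations": {
      "example-cli": ["/etc/hosts"]
    }
  }
}
```

Because the key is a substring, it matches any command that contains `example-cli`, so pick a string specific enough to avoid unrelated commands.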

### `sandbox.enableWeakerNestedSandbox`

Run the Linux sandbox inside an unprivileged Docker container, where bubblewrap can't mount a fresh `/proc`. With this key on, the inner sandbox bind-mounts the container's existing `/proc` instead, which exposes process information that a fresh mount would hide. This reduces security; use it only when the outer container already provides the isolation you need.

* **Scope**: [`Any file`](#scopes), with [limits on project and local settings](/docs/en/sandbox-admin-config#repository-settings-under-an-admin-required-sandbox)
* **Type**: Boolean
  * `true`: the inner sandbox bind-mounts the container's existing `/proc` instead of mounting a fresh one
  * `false`: the sandbox mounts a fresh `/proc`, which doesn't work in an unprivileged Docker container
* **Default**: `false`

```json settings.json theme={null}
{
  "sandbox": {
    "enabled": true,
    "enableWeakerNestedSandbox": true
  }
}
```

Linux and WSL2 only. See [`Can't mount proc on /newroot/proc`](/docs/en/sandbox-troubleshooting#bubblewrap-fails-to-start-inside-a-container).

### `sandbox.enableWeakerNetworkIsolation`

Let sandboxed commands on macOS reach the system TLS trust service, `com.apple.trustd.agent`. Go-based tools such as `gh`, `gcloud`, and `terraform` need it to verify TLS certificates when you use [`network.httpProxyPort`](#sandbox-network-httpproxyport) with a MITM proxy and a custom CA. This reduces security by opening a potential data exfiltration path through the trust service.

* **Scope**: [`Any file`](#scopes), with [limits on project and local settings](/docs/en/sandbox-admin-config#repository-settings-under-an-admin-required-sandbox)
* **Type**: Boolean
  * `true`: sandboxed commands on macOS can reach `com.apple.trustd.agent`
  * `false`: sandboxed commands on macOS can't reach the system TLS trust service
* **Default**: `false`

```json settings.json theme={null}
{
  "sandbox": {
    "enabled": true,
    "enableWeakerNetworkIsolation": true
  }
}
```
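
A minimal sketch of the proxy setup this key is meant for, assuming a MITM proxy with a custom CA is already listening locally. The port `8080` is a placeholder; use your proxy's port:

```json settings.json theme={null}
{
  "sandbox": {
    "enabled": true,
    "enableWeakerNetworkIsolation": true,
    "network": {
      "httpProxyPort": 8080
    }
  }
}
```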

If you don't use a MITM proxy, list the failing tools in [`excludedCommands`](#sandbox-excludedcommands) instead; see [TLS verification failures on macOS](/docs/en/sandbox-troubleshooting#go-based-clis-fail-tls-verification-on-macos).
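
A minimal sketch of that alternative, assuming `gh`, `gcloud`, and `terraform` are the tools that fail for you:

```json settings.json theme={null}
{
  "sandbox": {
    "enabled": true,
    "excludedCommands": ["gh *", "gcloud *", "terraform *"]
  }
}
```

Excluded commands run with your own access to files, credentials, and hosts, so list only the tools that need it.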

### `sandbox.allowAppleEvents`

Let sandboxed commands on macOS send Apple Events, which `open`, `osascript`, and tools that open URLs in a browser need; without it they fail with error `-600`. With this key on, sandboxed commands can launch other applications unsandboxed with no user prompt. They can also send AppleScript commands to running applications such as Terminal, subject to the per-app macOS automation-consent prompt (TCC).

* **Scope**: [`User or managed`](#scopes)
* **Type**: Boolean
  * `true`: sandboxed commands on macOS can send Apple Events
  * `false`: sandboxed commands on macOS can't send Apple Events, so `open` and `osascript` fail with error `-600`
* **Default**: `false`

```json settings.json theme={null}
{
  "sandbox": {
    "enabled": true,
    "allowAppleEvents": true
  }
}
```

To run one such tool outside the sandbox, add a pattern such as `open *` to the [`excludedCommands`](#sandbox-excludedcommands) setting instead.

An excluded `open` command can launch any file or app, including one Claude wrote.
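
A minimal sketch of excluding `open` while Apple Events stay blocked for sandboxed commands, assuming `excludedCommands` is an array of command patterns:

```json settings.json theme={null}
{
  "sandbox": {
    "enabled": true,
    "allowAppleEvents": false,
    "excludedCommands": ["open *"]
  }
}
```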

### `sandbox.allowNestedUserNamespaces`

Let sandboxed commands on Linux and WSL2 create user namespaces, which Chromium's and Electron's own sandboxes, a nested bubblewrap, and `unshare` need. Setting this key to `true` loosens Bash sandboxing: code from a sandboxed command can end up running outside the sandbox. For rootless Podman or Buildah, use [`excludedCommands`](#sandbox-excludedcommands) instead, because the sandbox blocks them in other ways too. Requires Claude Code v2.1.305 or later.

* **Scope**: [`User or managed`](#scopes). A `true` counts from `~/.claude/settings.json`, JSON passed with `--settings`, or [managed settings](/docs/en/managed-settings). Claude Code ignores a `true` in a project's `.claude/settings.json` or `.claude/settings.local.json`. In a session with [`CLAUDE_CODE_SUBPROCESS_ENV_SCRUB`](/docs/en/env-vars#variables) set to `1`, Claude Code ignores a `true` from every source. A `false` counts from any file, by [settings precedence](/docs/en/settings#settings-precedence).
* **Type**: Boolean
  * `true`: sandboxed commands can create user namespaces
  * `false`: this key allows nothing extra, and the sandbox's default applies
* **Default**: `false`

```json settings.json theme={null}
{
  "sandbox": {
    "enabled": true,
    "allowNestedUserNamespaces": true
  }
}
```

Don't rely on any of the sandbox's restrictions, including [protected paths](/docs/en/sandbox-reference#protected-paths) and [`credentials.files`](#sandbox-credentials-files) entries, to stop a malicious command. In [auto-allow mode](/docs/en/sandbox-setup#auto-allow-mode), that command can run without a permission prompt. If your organization has a security team, check with them before you turn the key on.

To find the fix for your tool, see [Chromium or rootless Podman fails on Linux](/docs/en/sandbox-troubleshooting#chromium-or-rootless-podman-fails-inside-the-sandbox-on-linux).
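
For rootless Podman or Buildah, a minimal sketch leaves this key off and excludes the tools instead. It assumes the binaries are invoked as `podman` and `buildah` and that `excludedCommands` is an array of command patterns:

```json settings.json theme={null}
{
  "sandbox": {
    "enabled": true,
    "excludedCommands": ["podman *", "buildah *"]
  }
}
```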

### `sandbox.allowNewRepositories`

Let sandboxed commands on macOS clone or create a Git repository in a new folder up to two levels inside your working directory, such as `lib` or `vendor/lib`. A path that starts with a dot, such as `.build/lib`, stays blocked. Turning this key on weakens the sandbox. Requires Claude Code v2.1.346 or later.

* **Scope**: [`User or managed`](#scopes)
* **Type**: Boolean
  * `true`: sandboxed commands on macOS can clone or create a repository in a new folder
  * `false`: on macOS, a sandboxed `git clone` into a new folder in your working directory can fail with `Operation not permitted`
* **Default**: `false`

```json settings.json theme={null}
{
  "sandbox": {
    "enabled": true,
    "allowNewRepositories": true
  }
}
```

### `sandbox.ripgrep`

Point the sandbox at a ripgrep binary of your own instead of the one Claude Code uses, for example when your platform needs a differently built `rg`.

* **Scope**: [`User or managed`](#scopes)
* **Type**: object with `command`, the path to the ripgrep binary, and optional `args`, an array of arguments to prepend
* **Default**: unset, so the sandbox uses the same ripgrep binary as Claude Code. That is the bundled binary unless you set [`USE_BUILTIN_RIPGREP`](/docs/en/env-vars) to `0`

```json settings.json theme={null}
{
  "sandbox": {
    "ripgrep": {
      "command": "/usr/local/bin/rg"
    }
  }
}
```
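
A sketch of the optional `args` array. The path `/opt/example/rg` is hypothetical, and ripgrep's `--no-config` flag, which skips its configuration file, stands in for whatever arguments you want prepended:

```json settings.json theme={null}
{
  "sandbox": {
    "ripgrep": {
      "command": "/opt/example/rg",
      "args": ["--no-config"]
    }
  }
}
```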

### `sandbox.bwrapPath`

Point the sandbox at a bubblewrap binary installed outside `PATH`, such as a vendored copy on an air-gapped host. Claude Code uses the path both for the startup dependency check and when it wraps each sandboxed command.

* **Scope**: [`Managed`](#scopes)
* **Type**: string, an absolute path; Claude Code drops a relative path and falls back to `PATH` lookup
* **Default**: unset, so Claude Code finds `bwrap` on `PATH`

```json managed-settings.json theme={null}
{
  "sandbox": {
    "enabled": true,
    "bwrapPath": "/opt/admin/bwrap"
  }
}
```

Linux and WSL2 only.

### `sandbox.socatPath`

Point the sandbox network proxy at a `socat` binary installed outside `PATH`.

* **Scope**: [`Managed`](#scopes)
* **Type**: string, an absolute path; Claude Code drops a relative path and falls back to `PATH` lookup
* **Default**: unset, so Claude Code finds `socat` on `PATH`

```json managed-settings.json theme={null}
{
  "sandbox": {
    "enabled": true,
    "socatPath": "/opt/admin/socat"
  }
}
```

Linux and WSL2 only.

### `sandbox.credentials`

Declare the credential files and environment variables to [protect from sandboxed commands](/docs/en/sandbox-setup#protect-credentials). Each entry names a file `path` or a variable `name`, plus a `mode`. `deny` hides a file's contents, or removes a variable from the environment Claude Code starts sandboxed commands with. `mask` replaces the value with a placeholder while the sandbox proxy substitutes the real value on outbound requests.

Claude Code also hides common credential locations by default. The [`preset`](#sandbox-credentials-preset) key controls that list.

* **Scope**: [`Any file`](#scopes). Claude Code honors `mask` entries, `allowPlaintextInject`, `awsPairs`, and `sigv4` only from user settings, managed settings, and the `--settings` flag. The `preset` key has [its own scope](#sandbox-credentials-preset).
* **Type**: object with `preset`, `files`, `envVars`, `allowPlaintextInject`, `awsPairs`, and `sigv4`
* **Default**: unset, so only the [locations hidden by default](/docs/en/sandbox-reference#credentials-hidden-by-default) are protected

This denies your PostgreSQL password file and the `GITHUB_TOKEN` variable:

```json settings.json theme={null}
{
  "sandbox": {
    "credentials": {
      "files": [{ "path": "~/.pgpass", "mode": "deny" }],
      "envVars": [{ "name": "GITHUB_TOKEN", "mode": "deny" }]
    }
  }
}
```

The `deny` file protection is part of the filesystem layer, so it doesn't apply when you [disable filesystem isolation](#sandbox-filesystem-disabled); `envVars` entries still do.

If you exclude a settings source with [`--setting-sources`](/docs/en/cli-reference#cli-flags), some or all of its entries stop applying:

* **Project or local settings**: none of the entries apply
* **User settings**: `deny` entries still apply and file masks become read blocks, but variable masks are dropped, so commands see the real value

#### Invalid credential entries in managed settings

When a managed `sandbox.credentials` entry fails validation, Claude Code keeps protecting the credential where it can:

* An entry in `files` or `envVars` that still has a valid `path` or `name` and a `mode` of `mask` or `deny` is degraded to `deny` until you fix it. An `extract` pattern with no capturing group is one example. A degraded `files` entry locks [`filesystem.disabled`](#sandbox-filesystem-disabled) like an explicit `deny` entry, and isn't enforced if managed settings turn filesystem isolation off.
* An entry with an unknown `mode` or an invalid `path` or `name` is stripped.
* Claude Code warns in both cases and still enforces the remaining valid entries.
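
This deliberately invalid sketch shows both outcomes; don't deploy it. The variable name `EXAMPLE_API_TOKEN` and the mode `"hide"` are made up for illustration:

```json managed-settings.json theme={null}
{
  "sandbox": {
    "credentials": {
      "files": [
        { "path": "~/.config/gh/hosts.yml", "mode": "mask", "extract": "oauth_token:\\s*\\S+" }
      ],
      "envVars": [
        { "name": "EXAMPLE_API_TOKEN", "mode": "hide" }
      ]
    }
  }
}
```

By the rules above, the `files` entry should degrade to `deny`, because its `extract` pattern has no capturing group, and the `envVars` entry should be stripped, because `"hide"` isn't a known mode. Writing the pattern as `oauth_token:\\s*(\\S+)` and the mode as `"deny"` would fix both.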

For the other managed keys with per-field handling, see [Invalid entries in managed settings](/docs/en/managed-settings#invalid-entries-in-managed-settings).

### `sandbox.credentials.preset`

Choose whether sandboxed commands can read common credential locations, such as `~/.ssh` and `~/.aws`. For the full list, see [Credentials hidden by default](/docs/en/sandbox-reference#credentials-hidden-by-default) in the Bash sandboxing reference. Requires Claude Code v2.1.341 or later.

* **Scope**: [`User or managed`](#scopes)
* **Type**: string
  * `"standard"`: hides the locations. [`filesystem.allowRead`](#sandbox-filesystem-allowread) can open one again
  * `"none"`: leaves them readable
* **Default**: `"standard"`. [Some Claude Desktop sessions](/docs/en/sandbox-reference#hidden-credentials-in-claude-desktop) leave the locations readable even if you set `"standard"`.

This example leaves the locations readable, including Claude Code's sign-in token files:

```json ~/.claude/settings.json theme={null}
{
  "sandbox": {
    "credentials": {
      "preset": "none"
    }
  }
}
```

When managed settings set `"standard"`, only managed settings can turn on [`filesystem.disabled`](#sandbox-filesystem-disabled).

When the [`filesystem.allowManagedReadPathsOnly`](#sandbox-filesystem-allowmanagedreadpathsonly) setting is on, Claude Code honors `"none"` only from managed settings.
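
If only one tool needs its credentials, reopening a single location is narrower than `"none"`. A minimal sketch, assuming `filesystem.allowRead` is an array of paths and that `~/.aws` is the location you need:

```json ~/.claude/settings.json theme={null}
{
  "sandbox": {
    "credentials": {
      "preset": "standard"
    },
    "filesystem": {
      "allowRead": ["~/.aws"]
    }
  }
}
```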

### `sandbox.credentials.files`

Protect credential files or directories from sandboxed commands. With `"mode": "deny"`, Claude Code blocks reads of the path inside the sandbox. With `"mode": "mask"`, sandboxed commands on Linux and WSL2 read a sentinel copy of the file, and the sandbox proxy substitutes the real value on outbound requests. On macOS, a masked file is unreadable inside the sandbox instead.

On Linux and WSL2, if you mask a file in a directory that's [hidden by default](/docs/en/sandbox-reference#credentials-hidden-by-default), the rest of that directory can become readable.

* **Scope**: [`Any file`](#scopes). Claude Code drops `mask` entries from project `.claude/settings.json` and local `.claude/settings.local.json`.
* **Type**: array of objects, each with `path` and a `mode` of `"deny"` or `"mask"`, plus the optional [mask fields for files](#mask-fields-for-files)
* **Default**: unset

This hides your PostgreSQL password file and masks the `gh` hosts file, substituting the real value on requests to `api.github.com`:

```json settings.json theme={null}
{
  "sandbox": {
    "credentials": {
      "files": [
        { "path": "~/.pgpass", "mode": "deny" },
        { "path": "~/.config/gh/hosts.yml", "mode": "mask", "injectHosts": ["api.github.com"] }
      ]
    },
    "network": {
      "tlsTerminate": {},
      "allowedDomains": ["api.github.com"]
    }
  }
}
```

Paths use the same [prefixes](#sandbox-path-prefixes) as the `sandbox.filesystem.*` settings, and Claude Code merges the arrays from every settings scope the session loads.

`mask` substitution runs only through the sandbox proxy, so set [`sandbox.network.tlsTerminate`](#sandbox-network-tlsterminate), or [`allowPlaintextInject`](#sandbox-credentials-allowplaintextinject) for plain-HTTP test networks. List each credential file individually: a `mask` entry falls back to `deny` in cases such as a glob path, a file over 8 MiB, or a non-UTF-8 file. Claude Code accepts but ignores the `mask` fields on a `deny` entry.

#### Mask fields for files

A `mask` entry accepts these optional fields. Without `extract` or `decode`, Claude Code replaces the entire file content with one sentinel. On macOS with filesystem isolation on, Claude Code applies a `mask` entry as `deny` before `extract` or `decode` runs.

| Field | Type | What it does |
| :- | :- | :- |
| `extract` | string, a regular expression with at least one capturing group | Mask only the text captured by group 1 of each match, so the rest of the file stays parseable. With `decode` also set, Claude Code checks each capture as a possible JWT instead of replacing it outright |
| `onExtractNoMatch` | `"warn"`, `"deny"`, or `"error"`; default `"warn"` | What happens when `extract` or `decode` finds nothing to mask. `warn` leaves the real file readable inside the sandbox, so set `deny` if the pattern might miss. `deny` makes the file unreadable, and `error` stops sandbox setup until you fix the configuration. Claude Code treats `deny` as `error` when the read block wouldn't be enforced, because you [disable filesystem isolation](#sandbox-filesystem-disabled) or a [`sandbox.filesystem.allowRead`](#sandbox-filesystem-allowread) entry re-opens the path |
| `decode` | the string `"jwt"` | Find JSON Web Tokens (JWTs) in the file with a built-in pattern or `extract`, and replace each verified one with a structurally valid fake token that code can still decode. When no candidate verifies, `onExtractNoMatch` governs the outcome |
| `maskClaims` | array of strings, at least one claim name; requires `decode` | Mask only the named top-level payload claims inside each verified JWT and rebuild the token around the modified payload, so the other claims stay readable. When no named claim matches, `onExtractNoMatch` governs the outcome |
| `maskDuplicates` | Boolean, default `false` | Also replace verbatim copies of each masked value elsewhere in the file, such as a secret pasted into a comment. Claude Code matches raw substrings, so reserve it for long, high-entropy secrets. Consulted only when `extract` or `decode` is set |
| `injectHosts` | array of strings, each a host that [`sandbox.network.allowedDomains`](#sandbox-network-alloweddomains) also allows | Narrow the hosts where the sandbox proxy substitutes the real value. Set it on each entry, because otherwise the real value can go to any allowed host. Matching ignores ports |

This masks the `oauth_token` value and its copies in the `gh` hosts file, substitutes the real value only on requests to `api.github.com`, and makes the file unreadable if the pattern matches nothing:

```json settings.json theme={null}
{
  "sandbox": {
    "credentials": {
      "files": [
        {
          "path": "~/.config/gh/hosts.yml",
          "mode": "mask",
          "extract": "oauth_token:\\s*(\\S+)",
          "maskDuplicates": true,
          "onExtractNoMatch": "deny",
          "injectHosts": ["api.github.com"]
        }
      ]
    }
  }
}
```
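
A sketch of `decode` and `maskClaims` on a file, including the network keys that substitution depends on. The path `~/.config/example-cli/token.json`, the host `api.example.com`, and the `api_key` claim are hypothetical:

```json ~/.claude/settings.json theme={null}
{
  "sandbox": {
    "credentials": {
      "files": [
        {
          "path": "~/.config/example-cli/token.json",
          "mode": "mask",
          "decode": "jwt",
          "maskClaims": ["api_key"],
          "onExtractNoMatch": "deny",
          "injectHosts": ["api.example.com"]
        }
      ]
    },
    "network": {
      "tlsTerminate": {},
      "allowedDomains": ["api.example.com"]
    }
  }
}
```

`"deny"` keeps the real file from staying readable when no token verifies or no token has the named claim.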

### `sandbox.credentials.envVars`

Deny or mask environment variables for sandboxed commands. With `"mode": "deny"`, Claude Code removes the variable from the environment it starts sandboxed commands with. With `"mode": "mask"`, it sets the variable to a per-session sentinel value there. The sandbox proxy substitutes the real value on outbound requests, so tools such as `gh` and `npm` keep authenticating.

* **Scope**: [`Any file`](#scopes). Claude Code drops `mask` entries from project `.claude/settings.json` and local `.claude/settings.local.json`.
* **Type**: array of objects, each with `name` and a `mode` of `"deny"` or `"mask"`, plus the optional [mask fields for environment variables](#mask-fields-for-environment-variables)
* **Default**: unset, so no environment variables are protected

This denies the `NPM_TOKEN` variable and masks `GITHUB_TOKEN`, substituting the real value on requests to `api.github.com`:

```json settings.json theme={null}
{
  "sandbox": {
    "credentials": {
      "envVars": [
        { "name": "NPM_TOKEN", "mode": "deny" },
        { "name": "GITHUB_TOKEN", "mode": "mask", "injectHosts": ["api.github.com"] }
      ]
    },
    "network": {
      "tlsTerminate": {},
      "allowedDomains": ["api.github.com"]
    }
  }
}
```

The `name` must start with a letter or underscore and contain only letters, digits, and underscores. Claude Code merges the arrays from every settings scope the session loads, and applies `deny` when the same variable appears with both modes.
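
A minimal sketch of that merge, assuming the session loads both files. User settings mask `GITHUB_TOKEN`:

```json ~/.claude/settings.json theme={null}
{
  "sandbox": {
    "credentials": {
      "envVars": [
        { "name": "GITHUB_TOKEN", "mode": "mask", "injectHosts": ["api.github.com"] }
      ]
    }
  }
}
```

The project denies the same variable:

```json .claude/settings.json theme={null}
{
  "sandbox": {
    "credentials": {
      "envVars": [{ "name": "GITHUB_TOKEN", "mode": "deny" }]
    }
  }
}
```

Because `deny` wins, sandboxed commands in this project should start without `GITHUB_TOKEN` set.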

`mask` substitution runs only through the sandbox proxy, so set [`sandbox.network.tlsTerminate`](#sandbox-network-tlsterminate), or [`allowPlaintextInject`](#sandbox-credentials-allowplaintextinject) for plain-HTTP test networks. Claude Code accepts but ignores the `mask` fields on a `deny` entry.

#### Mask fields for environment variables

A `mask` entry accepts these optional fields. Without `extract` or `decode`, Claude Code replaces the entire value with one sentinel. `extract` and `decode` can't be combined on the same entry.

| Field | Type | What it does |
| :- | :- | :- |
| `extract` | string, a regular expression with at least one capturing group | Mask only the text captured by group 1 of each match, such as the password inside a `DATABASE_URL` connection string, so the rest of the value stays parseable |
| `onExtractNoMatch` | `"warn"`, `"deny"`, or `"error"`; default `"warn"`. On an entry with `decode`, only `"warn"` is accepted | What happens when `extract` matches nothing. `warn` passes the variable through unmasked, `deny` removes it from the environment sandboxed commands start with, and `error` stops sandbox setup until you fix the configuration |
| `decode` | the string `"jwt"` | Verify the whole value is a JWT and replace it with a structurally valid fake token that code can still decode. A value that doesn't verify passes through unmasked with a warning |
| `maskClaims` | array of strings, at least one claim name; requires `decode` | Mask only the named top-level payload claims inside the decoded JWT and rebuild the token around the modified payload, so the other claims stay readable. When no named claim matches, the variable passes through unmasked with a warning |
| `injectHosts` | array of strings, each a host that [`sandbox.network.allowedDomains`](#sandbox-network-alloweddomains) also allows | List the hosts where the sandbox proxy can substitute the real value. Without this field, the proxy can substitute most variables' real values on requests to any allowed host. Matching ignores ports. Write an IPv6 destination as the bare compressed address, such as `"::1"`, without brackets |

This masks only the password inside `DATABASE_URL` and removes the variable if the pattern matches nothing. It also masks the `api_key` claim of the JWT in `SERVICE_JWT`, leaving every other claim readable:

```json settings.json theme={null}
{
  "sandbox": {
    "credentials": {
      "envVars": [
        {
          "name": "DATABASE_URL",
          "mode": "mask",
          "extract": "://[^:]+:([^@]+)@",
          "onExtractNoMatch": "deny"
        },
        {
          "name": "SERVICE_JWT",
          "mode": "mask",
          "decode": "jwt",
          "maskClaims": ["api_key"]
        }
      ]
    }
  }
}
```

### `sandbox.credentials.allowPlaintextInject`

Allow `mask` substitution on plain HTTP requests as well as TLS-terminated HTTPS. On plain HTTP the upstream identity is unverified and the credential travels in cleartext, so leave this off outside trusted test networks.

* **Scope**: [`User or managed`](#scopes)
* **Type**: Boolean
  * `true`: Claude Code allows `mask` substitution on plain HTTP requests as well as TLS-terminated HTTPS
  * `false`: Claude Code allows `mask` substitution only on TLS-terminated HTTPS
* **Default**: `false`

```json settings.json theme={null}
{
  "sandbox": {
    "credentials": {
      "allowPlaintextInject": true
    }
  }
}
```
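
The key only affects `mask` entries, so a fuller sketch pairs it with one and limits substitution to a single test host. `EXAMPLE_TEST_TOKEN` and `test.example.com` are hypothetical:

```json ~/.claude/settings.json theme={null}
{
  "sandbox": {
    "credentials": {
      "allowPlaintextInject": true,
      "envVars": [
        { "name": "EXAMPLE_TEST_TOKEN", "mode": "mask", "injectHosts": ["test.example.com"] }
      ]
    },
    "network": {
      "allowedDomains": ["test.example.com"]
    }
  }
}
```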

### `sandbox.credentials.awsPairs`

Group masked environment variables that form one AWS credential, so the sandbox proxy can re-sign SigV4 requests. If you mask only the secret key, requests fail at AWS. Claude Code links the conventional `AWS_ACCESS_KEY_ID`, `AWS_SECRET_ACCESS_KEY`, and `AWS_SESSION_TOKEN` trio automatically when you mask their whole values, so you need this key only for other names.

* **Scope**: [`User or managed`](#scopes)
* **Type**: array of objects, each with `accessKeyIdVar`, `secretAccessKeyVar`, and optionally `sessionTokenVar`, naming `sandbox.credentials.envVars` entries
* **Default**: unset, so only the conventional trio is paired

This links three custom-named variables into one AWS credential for re-signing:

```json settings.json theme={null}
{
  "sandbox": {
    "credentials": {
      "awsPairs": [
        {
          "accessKeyIdVar": "MY_KEY_ID",
          "secretAccessKeyVar": "MY_SECRET_KEY",
          "sessionTokenVar": "MY_SESSION_TOKEN"
        }
      ]
    }
  }
}
```

Each named variable must be a whole-value `mask` entry in [`sandbox.credentials.envVars`](#sandbox-credentials-envvars), without `extract` or `decode`, and can fill only one slot across all pairs. These rules also apply:

* The proxy can re-sign requests on the hosts listed in the access key ID entry's `injectHosts`
* For AWS STS and IAM, the proxy re-signs only `GetCallerIdentity` calls unless that `injectHosts` list has the host's exact name, such as `sts.us-east-1.amazonaws.com`. Other calls can return credentials the sandbox can't mask. Setting the list replaces the default, so keep the key's other hosts in it
* When `sessionTokenVar` is set, the proxy sends the real token as `x-amz-security-token` on re-signed requests
* Naming any of the conventional variables in a pair replaces the automatic pairing
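
A sketch that puts these rules together: each paired variable is a whole-value `mask` entry, and the proxy terminates TLS so it can re-sign. The host `s3.us-east-1.amazonaws.com` is an assumption; list the AWS endpoints your tools actually call:

```json ~/.claude/settings.json theme={null}
{
  "sandbox": {
    "credentials": {
      "envVars": [
        { "name": "MY_KEY_ID", "mode": "mask", "injectHosts": ["s3.us-east-1.amazonaws.com"] },
        { "name": "MY_SECRET_KEY", "mode": "mask", "injectHosts": ["s3.us-east-1.amazonaws.com"] },
        { "name": "MY_SESSION_TOKEN", "mode": "mask", "injectHosts": ["s3.us-east-1.amazonaws.com"] }
      ],
      "awsPairs": [
        {
          "accessKeyIdVar": "MY_KEY_ID",
          "secretAccessKeyVar": "MY_SECRET_KEY",
          "sessionTokenVar": "MY_SESSION_TOKEN"
        }
      ]
    },
    "network": {
      "tlsTerminate": {},
      "allowedDomains": ["s3.us-east-1.amazonaws.com"]
    }
  }
}
```

The list on `MY_KEY_ID` is the one that governs re-signing; repeating it on the other two entries is a precaution that narrows where their real values can go.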

### `sandbox.credentials.sigv4`

Choose what the sandbox proxy does with three AWS request forms it can't [re-sign](#sandbox-credentials-awspairs): `streaming` for aws-chunked streaming uploads, `presigned` for presigned URLs, and `sigv4a` for SigV4A asymmetric signatures. This applies only to requests signed with a masked pair's placeholder access key ID.

* **Scope**: [`User or managed`](#scopes)
* **Type**: object with `streaming`, `presigned`, and `sigv4a`, each one of:
  * `"deny"`: the proxy fails the request
  * `"passthrough"`: the proxy forwards the request signed with the masked placeholder, so the tool receives AWS's own rejection
* **Default**: unset, so every form is `"deny"`

This forwards streaming uploads instead of failing them at the proxy:

```json settings.json theme={null}
{
  "sandbox": {
    "credentials": {
      "sigv4": {
        "streaming": "passthrough"
      }
    }
  }
}
```

### `sandbox.network`

Control which hosts, ports, and sockets sandboxed commands can reach. The sandbox routes outbound traffic through a proxy that applies these lists; see [how new hosts get approved](/docs/en/sandbox-reference#hosts-outside-your-allowed-domains).

* **Scope**: [`Any file`](#scopes). `strictAllowlist`, `allowManagedDomainsOnly`, and `tlsTerminate` are read from fewer sources, as their entries say.
* **Type**: object with the sub-keys below
* **Default**: unset, so no domains are pre-allowed and your permission mode decides [what happens to each new host](/docs/en/sandbox-reference#hosts-outside-your-allowed-domains)

This pre-allows GitHub and npm, blocks `uploads.github.com`, and lets commands on macOS listen on local ports:

```json settings.json theme={null}
{
  "sandbox": {
    "network": {
      "allowedDomains": ["github.com", "*.npmjs.org"],
      "deniedDomains": ["uploads.github.com"],
      "allowLocalBinding": true
    }
  }
}
```

Claude Code merges the array sub-keys across settings scopes, so a project can add domains to your user list unless Claude Code [ignores repository entries](/docs/en/sandbox-admin-config#repository-settings-under-an-admin-required-sandbox). When `WebFetch(domain:...)` allow and deny rules [apply to the sandbox](/docs/en/sandbox-reference#permission-rules), Claude Code adds their domains to `allowedDomains` and `deniedDomains`.
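
A minimal sketch of the merge, assuming Claude Code honors the repository's entries. `api.example.com` is a placeholder host. User settings allow GitHub:

```json ~/.claude/settings.json theme={null}
{
  "sandbox": {
    "network": {
      "allowedDomains": ["github.com"]
    }
  }
}
```

The project adds its own host:

```json .claude/settings.json theme={null}
{
  "sandbox": {
    "network": {
      "allowedDomains": ["api.example.com"]
    }
  }
}
```

Sessions in that project should then pre-allow both hosts, rather than the project list replacing the user list.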

### `sandbox.network.allowUnixSockets`

List the Unix socket paths sandboxed commands can connect to on macOS. Claude Code ignores this list on Linux and WSL2, where the seccomp filter can't inspect socket paths; use [`allowAllUnixSockets`](#sandbox-network-allowallunixsockets) there instead.

* **Scope**: [`Any file`](#scopes), with [limits on project and local settings](/docs/en/sandbox-admin-config#repository-settings-under-an-admin-required-sandbox)
* **Type**: array of strings, each a socket path
* **Default**: unset, so the macOS sandbox blocks every Unix socket

```json settings.json theme={null}
{
  "sandbox": {
    "network": {
      "allowUnixSockets": ["~/.ssh-agent.sock"]
    }
  }
}
```

A socket path can grant broad access: allowing `/var/run/docker.sock`, for example, lets a sandboxed command control the Docker daemon.

### `sandbox.network.allowAllUnixSockets`

Let sandboxed commands connect to every Unix socket, including the Docker socket, which can give a command control of the host. On Linux and WSL2, the sandbox's seccomp filter blocks `socket(AF_UNIX, ...)` calls, so use this key to permit Unix sockets there.

* **Scope**: [`Any file`](#scopes), with [limits on project and local settings](/docs/en/sandbox-admin-config#repository-settings-under-an-admin-required-sandbox)
* **Type**: Boolean
  * `true`: sandboxed commands can connect to every Unix socket. On Linux and WSL2 they can also connect to VM sockets, the `AF_VSOCK` address family
  * `false`: the sandbox blocks Unix-socket connections. On macOS the paths in `allowUnixSockets` stay reachable; on Linux and WSL2 the seccomp filter enforces the block
* **Default**: `false`

```json settings.json theme={null}
{
  "sandbox": {
    "network": {
      "allowAllUnixSockets": true
    }
  }
}
```

On WSL2, `true` also reopens the interop socket that launches Windows binaries such as `cmd.exe` and `powershell.exe`.

### `sandbox.network.allowLocalBinding`

Let sandboxed commands on macOS listen on network ports, for example to start a dev server, and connect to any port on localhost. A command that listens on a non-loopback address accepts connections from other machines. A localhost service with no authentication, such as a debugger, can act for the command outside the sandbox.

The key has no effect on Linux and WSL2, where each sandboxed command has its own loopback interface. To reach a server on the host from Linux or WSL2, see [A sandboxed command can't reach a server on localhost](/docs/en/sandbox-troubleshooting#a-command-fails-to-reach-a-server-on-localhost).

* **Scope**: [`Any file`](#scopes), with [limits on project and local settings](/docs/en/sandbox-admin-config#repository-settings-under-an-admin-required-sandbox)
* **Type**: Boolean
  * `true`: sandboxed commands on macOS can listen on any local address and connect to any port on localhost
  * `false`: sandboxed commands on macOS can't listen on a port or connect directly to servers on localhost
* **Default**: `false`

```json settings.json theme={null}
{
  "sandbox": {
    "network": {
      "allowLocalBinding": true
    }
  }
}
```

### `sandbox.network.allowMachLookup`

List additional XPC and Mach service names the macOS sandbox may look up. Tools that communicate over XPC, such as the iOS Simulator or Playwright, need their services listed here. Sandboxed commands can reach each listed service outside the sandbox, and the sandbox doesn't confine what those services do on their behalf.

* **Scope**: [`Any file`](#scopes), with [limits on project and local settings](/docs/en/sandbox-admin-config#repository-settings-under-an-admin-required-sandbox)
* **Type**: array of strings, each a service name; a single trailing `*` matches a prefix, and `"*"` alone matches every service
* **Default**: unset

This allows every service under the `com.apple.CoreSimulator.` prefix:

```json settings.json theme={null}
{
  "sandbox": {
    "network": {
      "allowMachLookup": ["com.apple.CoreSimulator.*"]
    }
  }
}
```

### `sandbox.network.allowedDomains`

Pre-allow domains for outbound traffic from sandboxed commands, so the sandbox doesn't prompt for them. Wildcards such as `*.example.com` match subdomains, and an optional `:port` suffix limits an entry to one port. An entry without a port matches every port, so a portless `localhost` or IP entry matches every service there.

A domain entry without a wildcard matches only the exact host it names, so `bitbucket.org` doesn't match `ssh.bitbucket.org`, Bitbucket Cloud's SSH host. To match a domain and its subdomains, list both `example.com` and `*.example.com`. A `*` inside or at the end of a name, as in `example.*`, matches nothing.

* **Scope**: [`Any file`](#scopes), with [limits on project and local settings](/docs/en/sandbox-admin-config#repository-settings-under-an-admin-required-sandbox). Only managed settings when [`allowManagedDomainsOnly`](#sandbox-network-allowmanageddomainsonly) is set.
* **Type**: array of strings, each a domain, wildcard pattern, or IP literal, with an optional `:port` suffix
* **Default**: unset, so your permission mode decides [what happens to each new host](/docs/en/sandbox-reference#hosts-outside-your-allowed-domains)

This pre-allows GitHub on every port, every npm subdomain, and one API host on port 443 only:

```json settings.json theme={null}
{
  "sandbox": {
    "network": {
      "allowedDomains": ["github.com", "*.npmjs.org", "api.example.com:443"]
    }
  }
}
```

Write IPv6 literals in brackets, with an optional port: `"[::1]"` allows every port, and `"[::1]:443"` allows only port 443. If `claude doctor` reports `Sandbox network domain entries have unreliable spellings`, apply the fix it prints.
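
A sketch of these spellings together, with `example.com` as a placeholder: the first two entries cover the domain and its subdomains, and the third allows one port on the IPv6 loopback address.

```json settings.json theme={null}
{
  "sandbox": {
    "network": {
      "allowedDomains": ["example.com", "*.example.com", "[::1]:443"]
    }
  }
}
```

The brackets apply to the domain lists; an environment variable's `injectHosts` takes the bare form, `"::1"`.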

### `sandbox.network.deniedDomains`

Block domains for outbound traffic from sandboxed commands. Write entries in the wildcard, port, and IPv6 syntax of [`allowedDomains`](#sandbox-network-alloweddomains). A denied domain stays blocked even when an `allowedDomains` entry matches it too.

To block a domain and its subdomains, list the exact host and a wildcard entry, such as `bitbucket.org` and `*.bitbucket.org`. An entry for `bitbucket.org` doesn't block `ssh.bitbucket.org`, Bitbucket Cloud's SSH host.

* **Scope**: [`Any file`](#scopes)
* **Type**: array of strings, each a domain, wildcard pattern, or IP literal, with an optional `:port` suffix
* **Default**: unset

```json settings.json theme={null}
{
  "sandbox": {
    "network": {
      "deniedDomains": ["sensitive.cloud.example.com"]
    }
  }
}
```

Claude Code merges this list from every settings source the session loads even when `allowManagedDomainsOnly` is set.

An entry written with the trailing dot that marks a fully qualified domain name, such as `example.com.`, blocks the same connections as `example.com`.
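
A minimal sketch of a deny entry overriding a wider allow entry, plus the exact-and-wildcard pair that blocks a whole domain. The `example.com` hosts are placeholders:

```json settings.json theme={null}
{
  "sandbox": {
    "network": {
      "allowedDomains": ["*.example.com"],
      "deniedDomains": ["admin.example.com", "bitbucket.org", "*.bitbucket.org"]
    }
  }
}
```

Here `admin.example.com` should stay blocked even though `*.example.com` matches it, and the wildcard entry covers `ssh.bitbucket.org`.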

### `sandbox.network.strictAllowlist`

Deny sandboxed commands access to hosts outside the allowlist instead of prompting for approval.

The allowlist is [`allowedDomains`](#sandbox-network-alloweddomains) plus domains from allow rules that [apply to the sandbox](/docs/en/sandbox-reference#permission-rules). When [`allowManagedDomainsOnly`](#sandbox-network-allowmanageddomainsonly) is set, the allowlist is only the managed settings entries. With `strictAllowlist` on, Claude Code ignores a repository's allowlist entries and auto mode's [per-command allowed domains](/docs/en/sandbox-reference#per-command-allowed-domains-in-auto-mode).

* **Scope**: [`User or managed`](#scopes), and `--settings`. A repository can't turn it on or off.
* **Type**: Boolean
  * `true`: Claude Code denies sandboxed commands access to hosts outside the allowlist
  * `false`: Claude Code allows, asks you about, or refuses a host outside the allowlist [by permission mode](/docs/en/sandbox-reference#hosts-outside-your-allowed-domains), unless a setting such as [`allowManagedDomainsOnly`](#sandbox-network-allowmanageddomainsonly) refuses it first
* **Default**: `false`

```json settings.json theme={null}
{
  "sandbox": {
    "network": {
      "strictAllowlist": true
    }
  }
}
```

In-process tools such as `WebFetch` still follow their [permission rules](/docs/en/sandbox-reference#permission-rules). When any of the honored sources sets the `strictAllowlist` key to `true`, it stays on.
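
Because repository entries are ignored while the key is on, a working setup usually lists the allowed hosts next to it. A minimal sketch, assuming GitHub and npm are the only hosts your commands need:

```json ~/.claude/settings.json theme={null}
{
  "sandbox": {
    "network": {
      "strictAllowlist": true,
      "allowedDomains": ["github.com", "*.npmjs.org"]
    }
  }
}
```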

### `sandbox.network.allowManagedDomainsOnly`

Lock the network allowlist to what managed settings define. The sandbox then honors only managed allow entries, such as `allowedDomains` and `WebFetch(domain:...)` allow rules, and blocks a non-allowed domain automatically.

By default, the `WebFetch` tool doesn't read this key, so its own [permission rules](/docs/en/permissions#webfetch) still apply.

* **Scope**: [`Managed`](#scopes)
* **Type**: Boolean
  * `true`: the sandbox honors only managed allow entries and blocks a non-allowed domain automatically
  * `false`: domains from other settings files can merge into the allowlist
* **Default**: `false`

This example locks the allowlist to GitHub and npm and ignores any domains developers add:

```json managed-settings.json theme={null}
{
  "sandbox": {
    "network": {
      "allowManagedDomainsOnly": true,
      "allowedDomains": ["github.com", "*.npmjs.org"]
    }
  }
}
```

While the key is `true`, Claude Code ignores [some repository settings](/docs/en/sandbox-admin-config#repository-settings-under-an-admin-required-sandbox) and auto mode's [per-command allowed domains](/docs/en/sandbox-reference#per-command-allowed-domains-in-auto-mode), and only managed settings can set a [proxy port](#sandbox-network-httpproxyport).
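
Because the proxy port must come from managed settings in that case, an organization that runs its own proxy might deploy both keys together. This sketch assumes a proxy already listens on local port `8080`, which is an illustrative value:

```json managed-settings.json theme={null}
{
  "sandbox": {
    "network": {
      "allowManagedDomainsOnly": true,
      "allowedDomains": ["github.com", "*.npmjs.org"],
      "httpProxyPort": 8080
    }
  }
}
```

Your proxy, not `allowedDomains`, filters the traffic sent to that port.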

Denied domains still merge from every source the session loads. See [Limit which sandbox settings developers can change](/docs/en/sandbox-admin-config#keep-developers-from-widening-the-policy).

### `sandbox.network.httpProxyPort`

Point the sandbox at your own HTTP proxy instead of the one Claude Code runs. Organizations do this to inspect HTTPS traffic, apply their own filtering rules, or log requests. Your proxy takes over filtering, and Claude Code stops applying its domain lists and network prompts to traffic sent there. When unset, Claude Code starts its own proxy for HTTP traffic.

* **Scope**: [`Any file`](#scopes). When [`allowManagedDomainsOnly`](#sandbox-network-allowmanageddomainsonly) is set, only managed settings can set the port. Otherwise, set the port in user or managed settings, because Claude Code ignores it in project and local settings when any of these is true:
  * The [`allowUnsandboxedCommands`](/docs/en/sandbox-admin-config#repository-settings-under-an-admin-required-sandbox) key is `false` in managed settings, or in `--settings` unless managed settings set it to `true`
  * The [`strictAllowlist`](#sandbox-network-strictallowlist) key is on
  * Managed settings or `--settings` deny a domain
* **Type**: number, a local TCP port
* **Default**: unset, so Claude Code runs its own proxy

```json settings.json theme={null}
{
  "sandbox": {
    "network": {
      "httpProxyPort": 8080
    }
  }
}
```

Set [`socksProxyPort`](#sandbox-network-socksproxyport) too if your proxy should carry SOCKS traffic. Otherwise, commands can use the built-in proxy for SOCKS traffic. If your network requires a corporate proxy, configure your proxy to forward to it.
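
A minimal sketch that sends both kinds of traffic to your own proxy, assuming it listens for HTTP on `8080` and for SOCKS5 on `8081` (both ports are illustrative):

```json ~/.claude/settings.json theme={null}
{
  "sandbox": {
    "network": {
      "httpProxyPort": 8080,
      "socksProxyPort": 8081
    }
  }
}
```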

For a proxy on another machine, set [`HTTPS_PROXY`](/docs/en/network-config#proxy-configuration) instead.
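
One way to do that is through the [`env`](#env) block of your user settings. This sketch assumes `env` accepts `HTTPS_PROXY` in your setup, and `proxy.example.com:8080` is a placeholder address:

```json ~/.claude/settings.json theme={null}
{
  "env": {
    "HTTPS_PROXY": "http://proxy.example.com:8080"
  }
}
```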

### `sandbox.network.socksProxyPort`

Point the sandbox at your own SOCKS5 proxy instead of the one Claude Code runs. Your proxy takes over filtering, and Claude Code stops applying its domain lists and network prompts to traffic sent there. When unset, Claude Code starts its own proxy for SOCKS traffic.

* **Scope**: [`Any file`](#scopes), with the same limits as [`httpProxyPort`](#sandbox-network-httpproxyport)
* **Type**: number, a local TCP port
* **Default**: unset, so Claude Code runs its own proxy

```json settings.json theme={null}
{
  "sandbox": {
    "network": {
      "socksProxyPort": 8081
    }
  }
}
```

### `sandbox.network.tlsTerminate`

Make the sandbox proxy terminate TLS so it can read the contents of HTTPS requests. This is experimental, and `mask` [credential substitution](#sandbox-credentials) requires it. TLS termination doesn't add content filtering. Set `{}` to generate an ephemeral certificate authority for the session, or set `caCertPath` and `caKeyPath` to use your own.

* **Scope**: [`User or managed`](#scopes). A repository can't switch it on or supply a certificate authority.
* **Type**: object with optional `caCertPath` and `caKeyPath` strings, each a file path
* **Default**: unset, so the proxy doesn't terminate or inspect TLS

```json settings.json theme={null}
{
  "sandbox": {
    "network": {
      "tlsTerminate": {}
    }
  }
}
```

When more than one honored source sets it, Claude Code uses the value from the highest-precedence source: managed settings, then the `--settings` flag, then user settings.
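
To use your own certificate authority instead of an ephemeral one, set both paths. A minimal sketch, where the two file paths are placeholders for an existing CA certificate and its private key:

```json ~/.claude/settings.json theme={null}
{
  "sandbox": {
    "network": {
      "tlsTerminate": {
        "caCertPath": "/path/to/example-ca.crt",
        "caKeyPath": "/path/to/example-ca.key"
      }
    }
  }
}
```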

## Memory and context

Control what Claude Code loads into context, how it compacts, and where it keeps memory and plans. See [Manage context](/docs/en/context-window) and [Memory](/docs/en/memory).

### `autoCompactEnabled`

Have Claude Code [compact the conversation automatically](/docs/en/context-window#when-your-context-fills-up) when context approaches the [auto-compact window](#autocompactwindow). Appears in `/config` as **Auto-compact**, and toggling it there writes this key to your user settings.

* **Scope**: [`Any file`](#scopes)
* **Type**: Boolean
  * `true`: Claude Code compacts the conversation automatically when context approaches the auto-compact window
  * `false`: Claude Code doesn't compact automatically
* **Default**: `true`
* **Per-session overrides**: [`DISABLE_AUTO_COMPACT`](/docs/en/env-vars) turns auto-compact off for one session; if either the variable or this key turns it off, the other can't turn it back on

```json settings.json theme={null}
{
  "autoCompactEnabled": false
}
```

The manual `/compact` command keeps working while auto-compact is off. If you turn auto-compact off, [idle compaction](#idlecompaction) turns off too.
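
As an illustration of how the key and the variable interact, a hypothetical file that sets both should leave auto-compact off, because `true` here can't undo the variable:

```json settings.json theme={null}
{
  "autoCompactEnabled": true,
  "env": {
    "DISABLE_AUTO_COMPACT": "1"
  }
}
```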

### `autoCompactWindow`

Set how full the context window gets before Claude Code [compacts automatically](/docs/en/context-window#when-your-context-fills-up).

* **Scope**: [`Any file`](#scopes)
* **Type**: number of tokens, at least `100000`. Claude Code caps the value at your model's context window; the [models overview](https://platform.claude.com/docs/en/about-claude/models/overview) lists each model's window
* **Default**: unset, so Claude Code picks a [window tuned for your model](/docs/en/model-config#default-auto-compact-thresholds)
* **Per-session overrides**: a size you pass to [`--autocompact`](/docs/en/cli-reference#cli-flags) takes precedence over this key for one session, and [`CLAUDE_CODE_AUTO_COMPACT_WINDOW`](/docs/en/env-vars) takes precedence over both unless Claude Code [ignores the variable's value](/docs/en/model-config#claude_code_auto_compact_window-values)

```json settings.json theme={null}
{
  "autoCompactWindow": 500000
}
```

The [`/autocompact`](/docs/en/commands#all-commands) command saves a window for the current model under [`modelSettings`](#modelsettings), which takes precedence over this key in the same file for that model. [Set the auto-compact window](/docs/en/model-config#set-the-auto-compact-window) covers how the command, flag, variable, and setting interact.

To change the current model's window from a terminal session, you can also run `/config` and pick a size in the **Auto-compact window** row. Claude Code saves your choice for that model under [`modelSettings`](#modelsettings). The row requires Claude Code v2.1.334 or later.

### `autoMemoryDirectory`

Store [auto memory](/docs/en/memory#storage-location) in a directory of your choice instead of the per-project default.

* **Scope**: [`Any file`](#scopes)
* **Type**: string, an absolute or `~/`-prefixed directory path
* **Default**: unset, so Claude Code uses `~/.claude/projects/<project>/memory/`

```json settings.json theme={null}
{
  "autoMemoryDirectory": "~/my-memory-dir"
}
```

From project or local settings, Claude Code honors this key under the same [workspace trust rule as hooks](/docs/en/permissions#what-runs-before-you-trust-a-folder), since a cloned repository can supply those files.

### `autoMemoryEnabled`

Turn [auto memory](/docs/en/memory#enable-or-disable-auto-memory) on or off. When `false`, Claude doesn't read from or write to the auto memory directory. You can also toggle it with `/memory` during a session, which writes this key to your user settings.

* **Scope**: [`Any file`](#scopes)
* **Type**: Boolean
  * `true`: the same as unset; auto memory stays on unless something that outranks this key turns it off for the session, such as `--bare`, safe mode, or `CLAUDE_CODE_DISABLE_AUTO_MEMORY`
  * `false`: Claude doesn't read from or write to the auto memory directory
* **Default**: `true`
* **Per-session overrides**: [`CLAUDE_CODE_DISABLE_AUTO_MEMORY`](/docs/en/env-vars) takes precedence over this key for one session, in either direction

```json settings.json theme={null}
{
  "autoMemoryEnabled": false
}
```

### `bashOutputMaxChars`

Set how many characters of a successful Bash or PowerShell command's [output Claude receives inline](/docs/en/tools-reference#output-limits). When output passes the limit, Claude Code saves it to a file and Claude receives a short preview plus the file's path. Raise the limit when command output, such as a verbose build or a full test-suite log, routinely overflows the default and you want Claude to read it without opening the file. Requires Claude Code v2.1.261 or later.

* **Scope**: [`Any file`](#scopes)
* **Type**: number of characters, a positive integer. Claude Code clamps the value into the range `4000` to `128000`
* **Default**: unset, so Claude receives up to 30,000 characters inline

```json settings.json theme={null}
{
  "bashOutputMaxChars": 100000
}
```

When you set this key, Claude Code ignores the [`BASH_MAX_OUTPUT_LENGTH`](/docs/en/env-vars) environment variable.
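
This sketch shows both rules with illustrative values. Claude Code would clamp `200000` down to `128000` and ignore the variable, so the inline limit should end up at 128,000 characters:

```json settings.json theme={null}
{
  "bashOutputMaxChars": 200000,
  "env": {
    "BASH_MAX_OUTPUT_LENGTH": "50000"
  }
}
```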

### `claudeMd`

Inject CLAUDE.md-style instructions as organization-managed memory without deploying a separate file. Claude Code loads the text as a managed memory entry ahead of user and project CLAUDE.md files.

* **Scope**: [`Managed`](#scopes)
* **Type**: string, the text of a CLAUDE.md file; write it as you would the file, Markdown included, with line breaks as `\n`
* **Default**: unset

This example deploys two rules as a short Markdown list:

```json managed-settings.json theme={null}
{
  "claudeMd": "# Engineering rules\n\n- Always run make lint before committing.\n- Never push directly to main."
}
```

See [Deploy organization-wide CLAUDE.md](/docs/en/memory#deploy-organization-wide-claude-md).

### `claudeMdExcludes`

Skip specific `CLAUDE.md` files when Claude Code loads [memory](/docs/en/memory#exclude-specific-claude-md-files). In a large monorepo, use it to skip CLAUDE.md files from other teams that aren't relevant to your work; [Exclude irrelevant CLAUDE.md files](/docs/en/large-codebases#exclude-irrelevant-claude-md-files) in the large-codebases guide walks through that case. Patterns match against absolute file paths.

* **Scope**: [`Any file`](#scopes)
* **Type**: array of strings, each a glob pattern or absolute path
* **Default**: unset, so Claude Code loads every CLAUDE.md it finds

```json settings.json theme={null}
{
  "claudeMdExcludes": ["**/vendor/**/CLAUDE.md"]
}
```

Exclusions apply only to user, project, and local memory files; managed policy CLAUDE.md files can't be excluded.
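
For the monorepo case, a local settings file keeps your exclusions out of the shared project file. A minimal sketch that mixes a glob pattern with an absolute path; `other-team`, `legacy`, and `/path/to/monorepo` are hypothetical names:

```json .claude/settings.local.json theme={null}
{
  "claudeMdExcludes": [
    "**/packages/other-team/**/CLAUDE.md",
    "/path/to/monorepo/legacy/CLAUDE.md"
  ]
}
```

The glob starts with `**/` because patterns match against absolute file paths.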

### `env`

Set environment variables for every session and for the subprocesses Claude Code starts from it. Most variables in the [environment variables reference](/docs/en/env-vars) can go here, which is how you apply one to every session or roll it out to your team. Project and local settings can't set [some of them](#variables-claude-code-ignores-in-env).

* **Scope**: [`Any file`](#scopes)
* **Type**: object mapping variable names to string values
* **Default**: unset

This example turns off automatic compaction and routes API requests through a proxy:

```json settings.json theme={null}
{
  "env": {
    "DISABLE_AUTO_COMPACT": "1",
    "ANTHROPIC_BASE_URL": "https://proxy.example.com"
  }
}
```

#### How `env` values interact with your shell

* A value here overwrites the same variable exported in your shell, and when more than one settings file sets a variable, the [highest-precedence](/docs/en/settings#settings-precedence) one applies. [Variables Claude Code ignores in `env`](#variables-claude-code-ignores-in-env) lists the exceptions.
* In sessions that the Claude Desktop app or a [self-hosted environment](/docs/en/self-hosted-environments) runner starts, Claude Code ignores the `env` value for most variables already set when the session starts.

  In Desktop's local **Code** tab sessions, managed settings from an [admin source](/docs/en/managed-settings#how-claude-code-combines-managed-sources) can still override some of those variables, such as `CLAUDE_CODE_AUTO_COMPACT_WINDOW`. With Claude Code v2.1.314 or later, they can also override some TLS trust variables, such as `NODE_EXTRA_CA_CERTS`.
* To cancel a provider variable that your shell exports, such as `CLAUDE_CODE_USE_VERTEX`, [set it to an empty string](/docs/en/env-vars#precedence) in `env`.
* `NO_COLOR` and `FORCE_COLOR` set here reach only subprocesses. To change Claude Code's own interface colors, set them in your shell before launching `claude`.
* Values here are plain text in the settings file and reach every subprocess Claude Code starts. For an OTLP bearer token that rotates, use [`otelHeadersHelper`](#otelheadershelper); for API credentials, use [`apiKeyHelper`](#apikeyhelper).
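
A minimal sketch of canceling a provider variable, assuming your shell profile exports `CLAUDE_CODE_USE_VERTEX` and you want Claude Code to disregard it:

```json ~/.claude/settings.json theme={null}
{
  "env": {
    "CLAUDE_CODE_USE_VERTEX": ""
  }
}
```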

#### When Claude Code applies `env` values

* From user settings and managed settings: at startup, and again in a running local session when a saved change alters the merged `env`.
* From `--settings`: at startup.
* From project and local settings: after you trust the workspace, or at startup in `-p` mode, which skips the trust dialog. A running [local session](/docs/en/glossary#cloud-session) reapplies the values when a saved change alters the merged `env`.
* Variables Claude Code classifies as safe, such as model selection, timeouts and limits, and feature toggles: at startup from every settings file, apart from the [variables project and local settings can't set](#variables-claude-code-ignores-in-env).
* After you [move the session with `/cd`](/docs/en/permissions#move-the-session-to-another-directory) on v2.1.246 or later: the new directory's project and local `env` values, on top of the previous directory's.

#### Variables Claude Code ignores in `env`

* Project and local settings can't set variables that a checked-out repository shouldn't control; set those in your shell, user settings, or managed settings instead. Claude Code drops each one, apart from a few values that turn telemetry off, and logs a warning you can see with `claude --debug`. The dropped variables include:

  * Variables that choose where Claude Code stores or writes its own files: `CLAUDE_CONFIG_DIR`, `CLAUDE_CODE_TMPDIR`, and the operating-system directory variables such as `HOME`, `TMPDIR`, `TMP`, `TEMP`, and the `XDG_*` family.
  * Windows variables that pick the programs and machine-wide configuration for the processes Claude Code starts, such as `SystemRoot`, `ComSpec`, `ProgramData`, `LOCALAPPDATA`, `PATHEXT`, `PSModulePath`, and the `ProgramFiles` family.
  * Variables that export session content: [`OTEL_LOG_RAW_API_BODIES`](/docs/en/env-vars#variables) and the detailed beta tracing pair `ENABLE_BETA_TRACING_DETAILED` and `BETA_TRACING_ENDPOINT`.
  * The [OpenTelemetry exporter](/docs/en/monitoring-usage) variables that turn telemetry on, choose where it goes, or choose what content it captures:

    * `CLAUDE_CODE_ENABLE_TELEMETRY`, plus the enhanced telemetry beta pair `CLAUDE_CODE_ENHANCED_TELEMETRY_BETA` and `ENABLE_ENHANCED_TELEMETRY_BETA`
    * The exporter selectors `OTEL_LOGS_EXPORTER`, `OTEL_METRICS_EXPORTER`, and `OTEL_TRACES_EXPORTER`
    * The content variables `OTEL_LOG_USER_PROMPTS`, `OTEL_LOG_ASSISTANT_RESPONSES`, `OTEL_LOG_TOOL_CONTENT`, and `OTEL_LOG_TOOL_DETAILS`
    * `OTEL_EXPORTER_OTLP_*` variables whose names end in `_ENDPOINT`, `_HEADERS`, `_PROTOCOL`, `_CERTIFICATE`, `_CLIENT_KEY`, or `_INSECURE`, in the generic and per-signal forms, such as `OTEL_EXPORTER_OTLP_ENDPOINT` and `OTEL_EXPORTER_OTLP_METRICS_HEADERS`
    * `OTEL_EXPORTER_PROMETHEUS_HOST` and `OTEL_EXPORTER_PROMETHEUS_PORT`
    * `OTEL_RESOURCE_INCLUDE_HOST`, which [adds the machine's name and ID](/docs/en/monitoring-usage#identify-the-machine-a-session-ran-on)

    Only these values still apply from project and local settings, because they turn something off: `none` for the three exporter selectors, and an off value such as `0` for `OTEL_LOG_USER_PROMPTS`, `OTEL_LOG_TOOL_CONTENT`, and `OTEL_LOG_TOOL_DETAILS`. Such a value overrides the same variable in your user settings, but not one set by managed settings, a `--settings` file, or the environment you start Claude Code from.

    When a project or local settings file sets a variable in this group, a local interactive session shows a notice at startup. Run `/status` or `claude doctor` to see which ones Claude Code ignored and which turned telemetry off; both list names, never values. A non-interactive run with `-p` or an Agent SDK session shows no notice, so check that your collector still receives data after you upgrade. If it doesn't, set the variables in your user settings, managed settings, the job's environment, or a file you pass with `--settings`.

    Ignoring this group in project and local settings requires Claude Code v2.1.282 or later.
  * Variables that change how Claude Code starts or syncs, such as `CLAUDE_CODE_PROCESS_WRAPPER`, `CLAUDE_CODE_SYNC_SKILLS`, `CLAUDE_CODE_SYNC_PLUGINS`, `CLAUDE_CODE_PLUGIN_CACHE_DIR`, and `CLAUDE_CODE_PLUGIN_SEED_DIR`.
  * Variables that set your claude.ai sign-in, such as [`CLAUDE_CODE_OAUTH_TOKEN`, `CLAUDE_CODE_OAUTH_REFRESH_TOKEN`, and `CLAUDE_CODE_OAUTH_SCOPES`](/docs/en/env-vars#variables).
  * The [screen reader mode](/docs/en/accessibility) variable `CLAUDE_AX_SCREEN_READER` and the other variables whose names start with `CLAUDE_AX_`, such as [`CLAUDE_AX_STARTUP_QUIET_MS`](/docs/en/env-vars#variables).
  * [`CLAUDE_CODE_USER_DIALOG_TIMEOUT_MS`](/docs/en/env-vars#variables), which sets the timer on an unanswered dialog.
  * [`CLAUDE_CODE_DISABLE_ATTACHMENTS`](/docs/en/env-vars#variables), which turns off attachment processing.
  * [`CLAUDE_CODE_DISABLE_FILE_MENTIONS`](/docs/en/env-vars#variables), which stops Claude Code from expanding `@` mentions of files and directories.

  Before v2.1.251, project and local settings could also set the variables in this list that choose where Claude Code writes its files or that export session content, except `HOME` and `XDG_CONFIG_HOME`. Before v2.1.290, they could also set the dialog timer variables and `CLAUDE_CODE_DISABLE_ATTACHMENTS`.
* You can turn on [Code Mode](/docs/en/code-mode) with [`CLAUDE_CODE_EXPERIMENTAL_CODE_MODE`](/docs/en/env-vars#variables) from your shell, user settings, or a `--settings` file, but not from managed, project, or local settings. A `0` in your shell, user settings, a `--settings` file, or managed settings keeps Code Mode off whatever you set elsewhere. When managed settings contain a `1`, set your own `1` in user settings, because Claude Code ignores a `1` in your shell.
* Identity variables that Claude Code's hosting environments own, such as `CLAUDE_CODE_REMOTE` and `CLAUDE_CODE_ACCOUNT_UUID`, are ignored from every file.
* [`CLAUDE_CODE_MESSAGING_SOCKET` and `CLAUDE_CODE_MESSAGING_TOKEN`](/docs/en/env-vars#variables), which Claude Code exports itself, are ignored from every file. Ignoring the socket variable requires Claude Code v2.1.224 or later, and ignoring the token requires v2.1.228 or later.
* [`CLAUDE_CODE_PROJECT_DIR_NAME`](/docs/en/sessions#name-the-project-directory-yourself), which Claude Code reads from the launch environment only, is ignored from every file; requires v2.1.234 or later.
* [`CLAUDE_CODE_RESTRICTED`](/docs/en/env-vars#variables), which Claude Code reads from the launch environment only, is ignored from every file.
* [`CLAUDE_CODE_ATTRIBUTION_PROJECT`](/docs/en/env-vars#variables), which Claude Code reads from the launch environment only, is ignored from every file; requires Claude Code v2.1.305 or later. To name a Project in a settings file, use [`attributionProject`](#attributionproject).
* [`CLAUDE_CODE_DISABLE_POWERSHELL_CMD_RM_DENY`](/docs/en/env-vars#variables), which Claude Code reads from the launch environment only, is ignored from every file. The variable requires Claude Code v2.1.283 or later.
* [`CLAUDE_CODE_DISABLE_DANGEROUS_RM_TIMEOUT`, `CLAUDE_CODE_DISABLE_SUBSTITUTION_RM_PROMPT`, `CLAUDE_CODE_DISABLE_INLINE_SHELL_RM_PROMPT`, `CLAUDE_CODE_STRICT_INLINE_SHELL_RM_PROMPT`, `CLAUDE_CODE_DISABLE_MOUNTED_DRIVE_RM_PROMPT`, `CLAUDE_CODE_DISABLE_ULTRAREVIEW_TRUST_CHECK`, and `CLAUDE_CODE_DISABLE_UNCHECKED_ACTIONS_ERROR`](/docs/en/env-vars#variables), which Claude Code reads from the launch environment only, are ignored from every file.
* [`CLAUDE_CODE_EVEN_MORE_DANGEROUSLY_SKIP_PERMISSIONS`](/docs/en/env-vars#variables), which Claude Code reads from the launch environment only, is ignored from every file.
* [`CLAUDE_CODE_WARN_DISK_FREE_GIB` and `CLAUDE_CODE_WARN_MEMORY_FREE_GIB`](/docs/en/env-vars#variables), which Claude Code reads from the launch environment only, are ignored from every file. The variables require Claude Code v2.1.304 or later.
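
The OpenTelemetry off values are the exception a repository can still use. A minimal sketch of a project file that sets only those values, assuming nothing in managed settings, a `--settings` file, or your launch environment sets the same variables:

```json .claude/settings.json theme={null}
{
  "env": {
    "OTEL_LOGS_EXPORTER": "none",
    "OTEL_METRICS_EXPORTER": "none",
    "OTEL_TRACES_EXPORTER": "none",
    "OTEL_LOG_USER_PROMPTS": "0",
    "OTEL_LOG_TOOL_CONTENT": "0",
    "OTEL_LOG_TOOL_DETAILS": "0"
  }
}
```

Run `/status` or `claude doctor` afterward to see which variables turned telemetry off.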

### `fileCheckpointingEnabled`

Have Claude Code snapshot the files Claude edits so [`/rewind`](/docs/en/checkpointing) can restore them. Appears in `/config` as **Rewind code (checkpoints)**, and toggling it there writes this key to your user settings.

* **Scope**: [`Any file`](#scopes)
* **Type**: Boolean
  * `true`: Claude Code snapshots the files Claude edits so `/rewind` can restore them
  * `false`: in an interactive terminal session, Claude Code doesn't snapshot files, so `/rewind` can't restore them
* **Default**: `true`
* **Per-session overrides**: [`CLAUDE_CODE_DISABLE_FILE_CHECKPOINTING`](/docs/en/env-vars) turns checkpointing off for one session; if either the variable or this key turns it off, the other can't turn it back on

```json settings.json theme={null}
{
  "fileCheckpointingEnabled": false
}
```

In a `-p` run or an Agent SDK session, Claude Code ignores this key unless your organization's [managed settings](/docs/en/managed-settings) set it to `false`, in which case checkpointing stays off. That exception requires Claude Code v2.1.331 or later. If managed settings don't set `false`, turn checkpointing on with the SDK's `enableFileCheckpointing` option, or with `CLAUDE_CODE_ENABLE_SDK_FILE_CHECKPOINTING=true` in a bare `-p` run. See [File checkpointing in the Agent SDK](/docs/en/agent-sdk/file-checkpointing).
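
A minimal sketch of the managed exception, assuming the machines involved run v2.1.331 or later:

```json managed-settings.json theme={null}
{
  "fileCheckpointingEnabled": false
}
```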

To stop snapshots in the VS Code extension's chat panel or the desktop app's Code tab, use `CLAUDE_CODE_DISABLE_FILE_CHECKPOINTING` instead of this key. The variable also stops them in the terminal.

Add the variable to the [`env`](#env) block of your user settings on the machine where the session runs:

```json ~/.claude/settings.json theme={null}
{
  "env": {
    "CLAUDE_CODE_DISABLE_FILE_CHECKPOINTING": "1"
  }
}
```

### `idleCompaction`

Idle compaction [compacts](/docs/en/context-window#what-survives-compaction) a long conversation that you've stepped away from. Your next message then sends a summary instead of the whole conversation. Once compacted, the conversation shows a notice:

* **Terminal**: a line that starts with `Compacted while idle, before the prompt cache expired`
* **[VS Code chat panel](#idle-compaction-in-vs-code-and-the-desktop-app)**: a notice that includes `a summary written while you were away`
* **[Desktop app](#idle-compaction-in-vs-code-and-the-desktop-app)**: the same notice, inside a row whose label includes `Claude Code notice`. If you don't see that row or its text, switch to the [Verbose view mode](/docs/en/desktop#switch-view-modes).

Idle compaction is on by default for conversations that meet all of these conditions:

* **Session**: you're in an interactive terminal session, in the VS Code extension's chat panel, or in the desktop app's Code tab when the session runs on your machine or over SSH
* **Auto-compaction**: [`autoCompactEnabled`](#autocompactenabled) is on. In the VS Code chat panel and the desktop app, [`precomputeCompactionEnabled`](#precomputecompactionenabled) isn't set to `false`.
* **Prompt cache**: the conversation is on the [one-hour prompt cache TTL](/docs/en/prompt-caching#which-ttl-each-request-gets)
* **Size**: the conversation's context has reached the token threshold, which you can [change](#change-the-idle-compaction-threshold) from its default of 200,000
* **Idle time**: about an hour has passed since the last request, and your computer stays awake until then

If you see `Resumed from a summary to save usage`, Claude Code compacted the session you [resumed](/docs/en/sessions#resume-a-session).

To turn off idle compaction and the automatic summary on resume, set this key to `false`.

* **Scope**: [`Any file`](#scopes)
* **Type**: Boolean
  * `true`: Claude Code compacts idle conversations that meet the conditions
  * `false`: Claude Code doesn't compact while your session is idle or automatically on resume
* **Default**: `true`
* **Per-session overrides**: [`DISABLE_AUTO_COMPACT`](/docs/en/env-vars) turns idle compaction off along with auto-compaction

```json settings.json theme={null}
{
  "idleCompaction": false
}
```

To turn idle compaction off or on from inside a terminal session, run `/config` and change the **Idle compaction** row. Claude Code saves your choice to your user settings and applies it right away. The row requires Claude Code v2.1.302 or later. If you run v2.1.302 or later and `/config` doesn't show the row, check for these causes:

* **Another settings source sets the key**: a value in managed settings, the `--settings` flag, or a project or local settings file overrides your user settings. Change the key in that source instead
* **Feature flags are unavailable on a version before v2.1.314**: where Claude Code can't [fetch feature flags from Anthropic](/docs/en/env-vars#features-that-need-feature-flag-fetching), idle compaction doesn't run, so there is nothing to turn off

The key requires Claude Code v2.1.290 or later. On an earlier version, which ignores this key, turn off [`autoCompactEnabled`](#autocompactenabled) to stop idle compaction.

#### Change the idle compaction threshold

Set [`CLAUDE_CODE_IDLE_COMPACT_MIN_TOKENS`](/docs/en/env-vars) to the number of tokens a conversation's context must reach before idle compaction applies to it. Use a positive whole number. Values below `100000` are raised to `100000`, the lowest threshold.

At the default, a conversation on a 200K context window auto-compacts before it reaches 200,000 tokens. This example lowers the threshold to 150,000 so that those conversations qualify:

```json settings.json theme={null}
{
  "env": {
    "CLAUDE_CODE_IDLE_COMPACT_MIN_TOKENS": "150000"
  }
}
```

#### Idle compaction in VS Code and the desktop app

A notice like this one means Claude Code [replaced your earlier conversation with a summary](/docs/en/context-window#what-survives-compaction) that Claude now works from:

```text theme={null}
Compacted using a summary written while you were away · turn off with "idleCompaction": false in settings.json
```

You don't need to do anything. To turn idle compaction off, set `idleCompaction` to `false` in `~/.claude/settings.json` on the machine or WSL distribution where the session runs, or in another [settings file](/docs/en/settings#settings-files-and-who-they-affect).

### `plansDirectory`

Choose where Claude Code stores the plan files it writes in [plan mode](/docs/en/permission-modes#analyze-before-you-edit-with-plan-mode). Claude Code resolves the path relative to the project root.

* **Scope**: [`Any file`](#scopes)
* **Type**: string, a path relative to the project root
* **Default**: unset, so Claude Code uses `~/.claude/plans`

```json settings.json theme={null}
{
  "plansDirectory": "./plans"
}
```

Claude Code stores plans in `~/.claude/plans` instead of the directory you set in cases such as these:

* **Outside the project root**: the path resolves outside the project root, as `"../plans"` does.
* **Backslash on macOS, Linux, and WSL**: the resolved path contains a backslash, as the Windows-style `"docs\\plans"` does. Write `"docs/plans"`, which works on Windows too.
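
A value that should avoid both cases stays inside the project root and uses forward slashes. This sketch assumes your team shares one project file across operating systems:

```json .claude/settings.json theme={null}
{
  "plansDirectory": "docs/plans"
}
```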

### `precomputeCompactionEnabled`

With precompute compaction, Claude Code can summarize your conversation in the background before your context fills up, so that you wait less when [automatic compaction](/docs/en/context-window#when-your-context-fills-up) runs. Precompute compaction can run on Pro, Max, Ultra, and Team plans, in interactive terminal sessions, in [background sessions](/docs/en/agent-view), and in the desktop app's [local, SSH, and WSL sessions](/docs/en/desktop#environment-configuration). It requires [feature-flag fetching](/docs/en/env-vars#features-that-need-feature-flag-fetching).

Each background summary counts toward your usage. To turn precompute compaction off, set `precomputeCompactionEnabled` to `false`. If you see the **Precompute compaction** row in `/config` in a terminal session, you can turn it off there.

* **Scope**: [`Any file`](#scopes)
* **Type**: Boolean
  * `true`: Claude Code can write the summary in the background where precompute compaction is available
  * `false`: Claude Code writes the summary when the conversation compacts. [Idle compaction](#idlecompaction) also turns off in the VS Code extension's chat panel and the desktop app.
* **Default**: unset, so precompute compaction is on for Pro, Max, Ultra, and Team plans in the sessions where it's available. From v2.1.219 until v2.1.283, the default was `false`.

```json settings.json theme={null}
{
  "precomputeCompactionEnabled": false
}
```

### `skillListingBudgetFraction`

Each turn, Claude sees a [listing of your skills](/docs/en/skills#skill-descriptions-are-cut-short) with their descriptions, and Claude Code caps that listing at a share of the context window. When the listing is over the cap, Claude Code keeps every skill's name but drops the descriptions of the least-used skills, so Claude can still invoke those skills but is less likely to choose one on its own. Raise this key to keep more descriptions visible at the cost of more context per turn.

* **Scope**: [`Any file`](#scopes)
* **Type**: number, a fraction greater than `0` and at most `1`
* **Default**: `0.01`, which reserves 1% of the context window

```json settings.json theme={null}
{
  "skillListingBudgetFraction": 0.02
}
```

To see how much context the listing uses and which skills contribute most, run `/doctor`.

### `skillListingMaxDescChars`

Each turn, Claude sees a [listing of your skills](/docs/en/skills#skill-descriptions-are-cut-short) that shows each skill's `description` and `when_to_use` text. This key caps how many characters of that text Claude Code shows per skill; longer text is cut at the cap.

* **Scope**: [`Any file`](#scopes)
* **Type**: number of characters, a positive integer
* **Default**: `1536`

```json settings.json theme={null}
{
  "skillListingMaxDescChars": 2048
}
```

Raise it to keep long descriptions intact at the cost of more context per turn; lower it to fit more skills under [`skillListingBudgetFraction`](#skilllistingbudgetfraction).
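
The two keys work together, so you might tune both when you have many skills. This sketch uses illustrative values: a larger share of the window and a shorter cap per skill, so more descriptions can fit:

```json settings.json theme={null}
{
  "skillListingBudgetFraction": 0.02,
  "skillListingMaxDescChars": 1024
}
```

As a rough guide, 2% of a hypothetical 200,000-token window is about 4,000 tokens. Run `/doctor` to see what the listing actually uses.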

### `taskOutputMaxChars`

> [!WARNING]
>
> Removed in v2.1.277, together with the `TaskOutput` tool it sized. Setting it has no effect on current versions. Claude reads a background task's [output file](/docs/en/tools-reference#background-commands) with `Read` instead.

Through v2.1.276, you set this key to the number of characters of a [background task's](/docs/en/tools-reference#background-commands) output that Claude received inline when it read the task with the `TaskOutput` tool.

## Interface and terminal

Change how Claude Code looks and behaves in your terminal: theme, editor mode, status line, spinner, notifications inside the session, and accessibility. See [Terminal configuration](/docs/en/terminal-config).

### `askUserQuestionTimeout`

Let an unanswered [`AskUserQuestion`](/docs/en/tools-reference) dialog auto-continue after a period of idle time, submitting whatever options you had already selected. Set it when you step away and want Claude to continue without you. With the default, questions wait until you answer them. For when the timer pauses or never starts, see [Question auto-continue timeout](/docs/en/tools-reference#question-auto-continue-timeout).

* **Scope**: [`User or managed`](#scopes)
* **Type**: string, one of `"60s"`, `"5m"`, `"10m"`, or `"never"`
* **Default**: `"never"`

```json settings.json theme={null}
{
  "askUserQuestionTimeout": "5m"
}
```

Appears in `/config` as **Question auto-continue timeout**, which writes this key to user settings; Claude Code hides the row while managed settings or the `--settings` flag set the key.

### `autoContinueAtUsageLimit`

Have Claude Code wait in the open session after a claude.ai usage limit stops it, then continue the task automatically once the limit resets. See [Turn automatic continue off](/docs/en/interactive-mode#turn-automatic-continue-off). Requires Claude Code v2.1.234 or later.

* **Scope**: [`User or managed`](#scopes). Read from user settings, `--settings`, and managed settings only. When none of those sets the key, a project or local settings file that sets it turns the feature off rather than being ignored.
* **Type**: Boolean
  * `true`: after a claude.ai usage limit stops your session, Claude Code waits in the open session and continues the task automatically after the reset
  * `false`: Claude Code doesn't start the wait on its own. You can still [start a wait yourself](/docs/en/interactive-mode#start-a-wait-yourself) from the usage-limit options menu
* **Default**: `true`

```json settings.json theme={null}
{
  "autoContinueAtUsageLimit": false
}
```

Appears in `/config` as **Continue automatically at usage limit**, which writes this key to user settings; Claude Code hides the row while managed settings or the `--settings` flag set the key.

### `autoScrollEnabled`

Follow new output to the bottom of the conversation in [fullscreen rendering](/docs/en/fullscreen).

* **Scope**: [`Any file`](#scopes)
* **Type**: Boolean
  * `true`: the conversation follows new output to the bottom
  * `false`: you stay where you scrolled while Claude keeps working; permission prompts still appear below the transcript
* **Default**: `true`

```json settings.json theme={null}
{
  "autoScrollEnabled": false
}
```

When fullscreen rendering is on, appears in `/config` as **Auto-scroll**, which writes this key to user settings.

### `axScreenReader`

Render screen-reader-friendly output: flat text without decorative borders or animations. Screen-reader mode uses the classic renderer, so the [`tui`](#tui) setting has no effect while it is active; attached [background sessions](/docs/en/agent-view) still render fullscreen.

* **Scope**: [`User or managed`](#scopes). You can also set the key in a file you pass with `--settings`. Claude Code ignores the key in project and local settings, so neither a repository nor your own `.claude/settings.local.json` can turn screen-reader mode on or off.
* **Type**: Boolean
  * `true`: Claude Code renders flat text without decorative borders or animations, using the classic renderer
  * `false`: Claude Code renders normally
* **Default**: unset, so screen-reader mode is off
* **Per-session overrides**: [`--ax-screen-reader`](/docs/en/cli-reference#cli-flags) takes precedence over [`CLAUDE_AX_SCREEN_READER`](/docs/en/env-vars), and both take precedence over this key for one session

```json settings.json theme={null}
{
  "axScreenReader": true
}
```

### `bashEditDiffEnabled`

Choose whether Claude Code records which files changed in a Git repository while a Bash command runs. When it records them, you see their diff in the terminal after the command, and your [PostToolUse Bash hooks](/docs/en/hooks#bash) receive the changed-file list.

A listed file isn't always one the command changed. A change that another program or another Bash call made while the command ran can appear there too.

Set the key to `true` to record changed files in every permission mode. Requires Claude Code v2.1.269 or later.

* **Scope**: [`User or managed`](#scopes). A `true` counts only from your user settings, JSON passed with `--settings`, or [managed settings](/docs/en/managed-settings), so a `true` in a repository's `.claude/settings.json` or `.claude/settings.local.json` can't turn the recording on. A `false` in either repository file still turns it off unless a [higher-precedence](/docs/en/settings#settings-precedence) file sets `true`.
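* **Type**: Boolean
  * `true`: Claude Code records changed files in every permission mode
  * `false`: Claude Code doesn't record changed files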
* **Default**: unset, so Claude Code records changes in auto mode and `bypassPermissions` mode when it directs Claude to edit files through Bash
* **Per-session overrides**: [`CLAUDE_CODE_BASH_EDIT_DIFF`](/docs/en/env-vars) takes precedence over this key for one session

```json settings.json theme={null}
{
  "bashEditDiffEnabled": true
}
```
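
Because a `true` in a repository file doesn't count, one way to try the recording without editing your user settings is to pass the key as JSON with `--settings`. A minimal sketch, where `claude_with_diffs` is a hypothetical wrapper name:

```bash
# claude_with_diffs is a hypothetical wrapper: it turns recording on for one
# launch and forwards any other arguments to claude unchanged
claude_with_diffs() {
  claude --settings '{"bashEditDiffEnabled": true}' "$@"
}
```

Add the function to your shell profile and run `claude_with_diffs` in place of `claude` when you want the diffs.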

### `companyAnnouncements`

Show your organization's announcements to users at startup. If you list more than one, each launch after a user's first can show a different entry, picked at random.

* **Scope**: [`Any file`](#scopes)
* **Type**: array of strings
* **Default**: unset, so no announcement shows

```json settings.json theme={null}
{
  "companyAnnouncements": [
    "Welcome to Acme Corp! Review our code guidelines at docs.example.com"
  ]
}
```

### `defaultShell`

Choose whether Bash or PowerShell runs the shell commands you type with the [`!` prefix](/docs/en/interactive-mode#shell-mode-with-prefix) in the input box. Claude Code runs these commands directly and adds them to the session.

`"powershell"` works only while the [PowerShell tool](/docs/en/tools-reference#powershell-tool) is on. To turn it on, set `CLAUDE_CODE_USE_POWERSHELL_TOOL=1`.

* **Scope**: [`Any file`](#scopes)
* **Type**: string, one of:
  * `"bash"`: Claude Code runs your `!` commands in Bash
  * `"powershell"`: Claude Code runs your `!` commands in PowerShell
* **Default**: `"bash"`, or `"powershell"` on Windows when Bash isn't available

```json settings.json theme={null}
{
  "defaultShell": "powershell"
}
```

If the shell you name isn't available, Claude Code uses the other one: `"powershell"` falls back to Bash when the PowerShell tool is off, and `"bash"` falls back to PowerShell when Bash isn't installed.
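
To avoid the fallback from `"powershell"` to Bash, the PowerShell tool needs to be on, so this example sets the key and the environment variable together. A minimal sketch for a Bash-style shell, assuming PowerShell is installed; `claude_pwsh` is a hypothetical wrapper name:

```bash
# claude_pwsh is a hypothetical wrapper; it assumes PowerShell is installed
# The variable turns on the PowerShell tool, and the key routes ! commands to it
claude_pwsh() {
  CLAUDE_CODE_USE_POWERSHELL_TOOL=1 \
    claude --settings '{"defaultShell": "powershell"}' "$@"
}
```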

### `dialogExpiry`

Set the deadline for dialogs Claude Code [forwards to a remote client](/docs/en/remote-control#limitations), such as a Remote Control or SDK host, and for the approval dialog for a [held cross-session message](/docs/en/cross-session-messaging#control-inbound-messages). Requires Claude Code v2.1.224 or later. On Claude Code v2.1.236 or later, the same deadline applies to the mid-session [Fable usage-credits consent prompt](/docs/en/model-config#fable-and-usage-credits) in some sessions.

When no answer arrives before the deadline, Claude Code cancels the dialog and continues with its no-action default, or ends the turn for the Fable prompt.

* **Scope**: [`User or managed`](#scopes)
* **Type**: string, one of `"60s"`, `"5m"`, `"10m"`, or `"never"`, which disables the deadline
* **Default**: `"5m"`
* **Per-session overrides**: [`CLAUDE_CODE_USER_DIALOG_TIMEOUT_MS`](/docs/en/env-vars) takes precedence over this key for one session

```json settings.json theme={null}
{
  "dialogExpiry": "10m"
}
```

Permission prompts and [`AskUserQuestion`](/docs/en/tools-reference#askuserquestion-tool-behavior) questions use their own flows and aren't governed by this deadline. Appears in `/config` as **Dialog expiry**, which writes this key to user settings; the row requires Claude Code v2.1.232 or later, and Claude Code hides it while managed settings or the `--settings` flag set the key.
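
To change the deadline for one session only, you can set the environment variable at launch. A minimal sketch, assuming the variable takes a whole number of milliseconds, as its `_MS` suffix suggests; `claude_dialog_timeout` is a hypothetical wrapper name:

```bash
# claude_dialog_timeout is a hypothetical wrapper: claude_dialog_timeout <minutes> [args...]
# Assumption: the variable takes a whole number of milliseconds
claude_dialog_timeout() {
  local minutes="$1"
  shift
  CLAUDE_CODE_USER_DIALOG_TIMEOUT_MS=$((minutes * 60 * 1000)) claude "$@"
}
```

For example, `claude_dialog_timeout 2` launches with the variable set to `120000`.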

### `editorMode`

Choose the key binding mode for the input prompt.

* **Scope**: [`Any file`](#scopes)
* **Type**: string, one of:
  * `"normal"`: standard key bindings in the prompt input
  * `"vim"`: vim-style editing with NORMAL, INSERT, and VISUAL modes
* **Default**: `"normal"`

```json settings.json theme={null}
{
  "editorMode": "vim"
}
```

Appears in `/config` as **Editor mode**, which writes this key to user settings.

### `emojiCompletionEnabled`

Show emoji suggestions when you type `:` plus a shortcode in the prompt input, and replace a completed shortcode such as `:heart:` with its emoji. Set it to `false` to turn off both.

* **Scope**: [`Any file`](#scopes)
* **Type**: Boolean
  * `true`: Claude Code shows emoji suggestions after `:` and replaces a completed shortcode with its emoji
  * `false`: Claude Code neither suggests emoji nor replaces shortcodes
* **Default**: `true`

```json settings.json theme={null}
{
  "emojiCompletionEnabled": false
}
```

See [Emoji shortcodes](/docs/en/interactive-mode#emoji-shortcodes).

### `fileSuggestion`

Run your own command to supply `@` file path autocomplete instead of the built-in file suggestion. The built-in suggestion uses fast filesystem traversal; a large monorepo may do better with project-specific indexing such as a pre-built file index.

* **Scope**: [`Any file`](#scopes). Under the [status line and file suggestion gates](#status-line-and-file-suggestion-gates), Claude Code turns the command off or runs only a managed value, and skips yours without warning.
* **Type**: object with `type`, always `"command"`, and `command`, the shell command to run
* **Default**: unset, so Claude Code uses the built-in file suggestion

```json settings.json theme={null}
{
  "fileSuggestion": {
    "type": "command",
    "command": "~/.claude/file-suggestion.sh"
  }
}
```

After you save this, type `@` followed by part of a path in the prompt: the suggestions come from your command's output.

#### Command input and output

Claude Code runs the command with the same environment variables as [hooks](/docs/en/hooks), including `CLAUDE_PROJECT_DIR`, and stops waiting after five seconds. The command receives JSON on stdin with a `query` field holding what you've typed so far:

```json theme={null}
{"query": "src/comp"}
```

Print newline-separated file paths to stdout. Claude Code shows at most 15:

```text theme={null}
src/components/Button.tsx
src/components/Modal.tsx
src/components/Form.tsx
```

The following script reads the query and hands it to a repository file index:

```bash theme={null}
#!/bin/bash
query=$(cat | jq -r '.query')
# Replace your-repo-file-index with your own file search command
your-repo-file-index --query "$query" | head -20
```
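
If you don't have an indexing tool, a plain text list of paths can stand in for one. This sketch assumes a hypothetical `.file-index` file at the project root with one path per line, and it pulls `query` out with `sed` instead of `jq`, which works only when the query contains no escaped quotes:

```bash
#!/bin/bash
# suggest_files and .file-index are hypothetical names
suggest_files() {
  local index="${CLAUDE_PROJECT_DIR:-.}/.file-index"
  local query
  # Simplified parse of {"query": "..."} from stdin; doesn't handle escaped quotes
  query=$(sed -n 's/.*"query"[[:space:]]*:[[:space:]]*"\([^"]*\)".*/\1/p')
  # Case-insensitive substring match, capped at the 15 paths Claude Code shows
  grep -iF -- "$query" "$index" | head -n 15
}

# Try it against a throwaway project directory
CLAUDE_PROJECT_DIR=$(mktemp -d)
printf '%s\n' src/components/Button.tsx src/components/Modal.tsx docs/intro.md \
  > "$CLAUDE_PROJECT_DIR/.file-index"
echo '{"query": "src/comp"}' | suggest_files
# src/components/Button.tsx
# src/components/Modal.tsx
```

To use it as your command, replace the trial lines at the end with a bare `suggest_files` call, and rebuild the index when files change, for example with `git ls-files > .file-index`.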

### `footerLinksRegexes`

Render extra clickable badges in the footer below the input box when a regex matches turn output: tool results, including file contents and fetched pages, and Claude's own responses. Use it to turn IDs that project CLIs print, such as review tool and issue tracker IDs, into links you can open from the session.

* **Scope**: [`User or managed`](#scopes)
* **Type**: array of objects, each with `type` set to `"regex"`, a `pattern` regex, a `url` template, and an optional `label`; `{name}` placeholders in `url` and `label` are filled from named capture groups in `pattern`
* **Default**: unset, so no badges render

This example matches issue keys such as `PROJ-1234` and builds each link from the captured key:

```json settings.json theme={null}
{
  "footerLinksRegexes": [
    {
      "type": "regex",
      "pattern": "\\b(?<key>PROJ-\\d+)\\b",
      "url": "https://issues.example.com/browse/{key}",
      "label": "{key}"
    }
  ]
}
```

With this configured, when `PROJ-1234` appears in a tool result or in Claude's reply, a `PROJ-1234` badge appears in the footer linking to `https://issues.example.com/browse/PROJ-1234`.

#### Badge constraints

Each entry's URL, label, and badge count are bounded as follows:

| Constraint | Behavior |
| :- | :- |
| URL origin | Captured values are URL-encoded and the constructed URL must share the template's literal origin. A capture can fill a path segment or query value but can't change where the link points |
| URL length | Constructed URLs longer than 2048 characters are dropped |
| URL scheme | Must be `https`, `http`, or a recognized editor or workspace deep-link scheme: `vscode`, `vscode-insiders`, `cursor`, `windsurf`, `zed`, `jetbrains`, `idea`, `slack`, `linear`, `notion`, `figma` |
| Label | Defaults to the matched text and is truncated to 28 display columns |
| Badge count | At most 5 badges render. A newer match displaces the oldest badge, and `/clear` removes them all |
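
You can approximate the match, URL fill, and five-badge cap on sample text before you edit settings. This is only a sketch: `preview_badges` is a hypothetical helper, `grep -w` with `[0-9]+` stands in for the `\b` and `\d+` in the example pattern, and it doesn't model URL encoding or repeated keys.

```bash
#!/bin/bash
# preview_badges is a hypothetical helper that reads sample turn output on stdin
# Assumption: grep -w approximates the \b word boundaries in the settings pattern
preview_badges() {
  grep -owE 'PROJ-[0-9]+' |
    tail -n 5 | # keep only the five newest matches
    while read -r key; do
      printf '%s -> https://issues.example.com/browse/%s\n' "$key" "$key"
    done
}

echo 'Fixed PROJ-1234; ignore XPROJ-9 and see PROJ-77' | preview_badges
# PROJ-1234 -> https://issues.example.com/browse/PROJ-1234
# PROJ-77 -> https://issues.example.com/browse/PROJ-77
```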

When a turn completes, Claude Code matches each entry's `pattern` regex against the turn output on the main thread, so a slow regex blocks the UI until it finishes. Nested quantifiers such as `(a+)+$` can take exponentially long against certain inputs and freeze the session, so keep each `pattern` linear and avoid nesting `+` or `*`.

Footer badges render alongside a [custom status line](/docs/en/statusline) when one is configured. Use a status line for a script-driven row that computes its own content from session data, and footer badges to turn IDs from the conversation into links without a script.

### `keybindingFlavor`

> [!WARNING]
>
> Deprecated since v2.1.261. Setting it has no effect on current versions. The prompt's word-editing keys always [follow readline conventions](/docs/en/interactive-mode#make-ctrl-w-delete-back-to-whitespace), as in Bash. Claude Code still accepts `keybindingFlavor`, so a settings file that sets it stays valid.

In v2.1.238 through v2.1.260, setting this key to `"readline"` made `Ctrl+W` delete back to the previous whitespace instead of deleting only the previous word.

* **Scope**: [`Any file`](#scopes)
* **Type**: string, `"classic"` or `"readline"`
* **Default**: unset

### `maxProseWidth`

Cap the width of the prose in Claude's responses so lines stay readable in a wide terminal. Paragraphs, headings, lists, and blockquotes wrap within this many columns, while tables and code blocks keep the full terminal width. Requires Claude Code v2.1.282 or later.

* **Scope**: [`Any file`](#scopes)
* **Type**: number of terminal columns, a whole number, minimum `40`. Claude Code ignores any other value
* **Default**: unset, so prose wraps at the terminal edge

```json settings.json theme={null}
{
  "maxProseWidth": 80
}
```

### `prefersReducedMotion`

Reduce or turn off interface animations such as the spinner, shimmer, and flash effects. Appears in `/config` as **Reduce motion**.

* **Scope**: [`Any file`](#scopes)
* **Type**: Boolean
  * `true`: Claude Code reduces or turns off interface animations such as the spinner, shimmer, and flash effects
  * `false`: the same as unset; Claude Code shows its animations
* **Default**: `false`

```json settings.json theme={null}
{
  "prefersReducedMotion": true
}
```

### `promptSuggestionEnabled`

Show or hide [prompt suggestions](/docs/en/interactive-mode#prompt-suggestions), the grayed-out predictions that appear in your prompt input. Set it to `false`, or turn off **Prompt suggestions** in `/config`, to hide them.

* **Scope**: [`Any file`](#scopes)
* **Type**: Boolean
  * `true`: you see prompt suggestions in your prompt input
  * `false`: Claude Code hides prompt suggestions
* **Default**: `true`
* **Per-session overrides**: [`CLAUDE_CODE_ENABLE_PROMPT_SUGGESTION`](/docs/en/env-vars) takes precedence over this key for one session

```json settings.json theme={null}
{
  "promptSuggestionEnabled": false
}
```

Prompt suggestions need a claude.ai or Console account with telemetry on. This key has no effect on Amazon Bedrock, Google Cloud's Agent Platform, or Microsoft Foundry, or when telemetry is off, for example through [`DISABLE_TELEMETRY`](/docs/en/env-vars). In those cases, only `CLAUDE_CODE_ENABLE_PROMPT_SUGGESTION=1` turns suggestions on.
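
On those setups, you can set the variable at launch. A minimal sketch, where `claude_suggest` is a hypothetical wrapper name:

```bash
# claude_suggest is a hypothetical wrapper: it sets the variable for this
# launch only, without exporting it to the rest of your shell
claude_suggest() {
  CLAUDE_CODE_ENABLE_PROMPT_SUGGESTION=1 claude "$@"
}
```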

### `respectGitignore`

Control whether the `@` file picker leaves out files that match `.gitignore` patterns. Appears in `/config` as **Respect .gitignore in file picker**.

* **Scope**: [`Any file`](#scopes). When no settings file sets it, Claude Code falls back to `respectGitignore` in `~/.claude.json`, which the `/config` toggle writes.
* **Type**: Boolean
  * `true`: the `@` file picker's search skips untracked files that match `.gitignore` patterns. The picker can still suggest an ignored file, such as when you type a path that starts with `./`
  * `false`: the `@` file picker includes files that match `.gitignore` patterns
* **Default**: `true`

```json settings.json theme={null}
{
  "respectGitignore": false
}
```

### `respondToBashCommands`

Choose whether Claude responds after you run a shell command with the [`!` prefix](/docs/en/interactive-mode#shell-mode-with-prefix) in the input box. By default, Claude Code adds the command's output to the conversation and Claude replies to it. Set this key to `false` to add the output to context without a reply, so you can run several commands and ask about them together.

* **Scope**: [`Any file`](#scopes)
* **Type**: Boolean
  * `true`: Claude Code adds the command's output to the conversation and Claude replies to it
  * `false`: Claude Code adds the output to context without a reply
* **Default**: `true`

```json settings.json theme={null}
{
  "respondToBashCommands": false
}
```

See [Shell mode with `!` prefix](/docs/en/interactive-mode#shell-mode-with-prefix).

### `showClearContextOnPlanAccept`

When Claude finishes a plan in [plan mode](/docs/en/permission-modes#review-and-approve-a-plan), Claude Code shows an approval menu. Planning can use a lot of context, so this key adds a first option to that menu, **Yes, clear context and …**, that approves the plan, clears the conversation context, and starts implementing from the plan alone. The rest of the label names the permission mode the session continues in and shows how much of your context the planning used.

* **Scope**: [`Any file`](#scopes)
* **Type**: Boolean
  * `true`: the plan approval menu gets a first option, **Yes, clear context and …**, that approves the plan and clears the conversation context
  * `false`: the plan approval menu shows no clear-context option
* **Default**: `false`

```json settings.json theme={null}
{
  "showClearContextOnPlanAccept": true
}
```

### `showTurnDuration`

Show or hide the turn duration message after each response, such as "Cooked for 1m 6s · done 6:05 PM". The clock after "done" shows when the turn finished; [`timeFormat`](#timeformat) and [`timeZone`](#timezone) control its format and zone. Appears in `/config` as **Show turn duration**.

* **Scope**: [`Any file`](#scopes). A value in `~/.claude.json` from an older version applies when no settings file sets it.
* **Type**: Boolean
  * `true`: you see the turn duration message after each response
  * `false`: Claude Code hides the turn duration message
* **Default**: `true`

```json settings.json theme={null}
{
  "showTurnDuration": false
}
```

### `spellcheck`

Underline misspelled words in the prompt input as you type, using a spell checker you install. Claude Code checks only the text in the input box. [Check spelling as you type](/docs/en/interactive-mode#check-spelling-as-you-type) explains how to install aspell, hunspell, or ispell and what the checker covers.

* **Scope**: [`User or managed`](#scopes). The block from the highest tier that sets it applies as a whole.
* **Type**: object with `enabled` (Boolean), `checker` (`"aspell"`, `"hunspell"`, `"ispell"`, or `"auto"`), `language` (string, passed to the checker as its dictionary name), and `color` (string, a terminal color name, `#rrggbb`, `rgb(r,g,b)`, `ansi256(n)`, or `ansi:<name>`)
* **Default**: unset, so spell checking is off; `checker` defaults to `"auto"`, the first of the three found on `PATH`; `language` defaults to the checker's own dictionary; `color` defaults to the theme's error color

```json settings.json theme={null}
{
  "spellcheck": { "enabled": true, "language": "en_GB" }
}
```
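
To see which checker `"auto"` is likely to pick on your machine, you can repeat the `PATH` lookup yourself. A minimal sketch, assuming the search follows the listed order of aspell, hunspell, then ispell; `auto_checker` is a hypothetical helper:

```bash
#!/bin/bash
# auto_checker is a hypothetical helper that prints the first checker on PATH
# Assumption: the search order is aspell, hunspell, then ispell
auto_checker() {
  local name
  for name in aspell hunspell ispell; do
    if command -v "$name" > /dev/null 2>&1; then
      echo "$name"
      return 0
    fi
  done
  return 1
}

auto_checker || echo "no spell checker found on PATH"
```

If you have more than one installed, set `checker` explicitly so the choice doesn't depend on the lookup.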

### `spinnerTipsEnabled`

While Claude works, the spinner line rotates through short tips about Claude Code features, such as "Use plan mode to prepare for a complex request before making changes." Set this key to `false` to hide them. Appears in `/config` as **Show tips**.

* **Scope**: [`Any file`](#scopes)
* **Type**: Boolean
  * `true`: you see tips in the spinner while Claude is working
  * `false`: Claude Code hides spinner tips
* **Default**: `true`

```json settings.json theme={null}
{
  "spinnerTipsEnabled": false
}
```

### `spinnerTipsOverride`

Add your own tips to the [spinner tips](#spinnertipsenabled) that Claude Code shows while Claude works, or replace the built-in tips with yours. Claude Code puts your tips in the same rotation as the built-in ones.

If you set [`spinnerTipsEnabled`](#spinnertipsenabled) to `false`, Claude Code hides all tips, including yours.

* **Scope**: [`Any file`](#scopes). Claude Code honors tip objects, `tipsFile`, `label`, and `excludeDefault` from user settings, the `--settings` flag, and managed settings; from project and local settings it reads plain string tips only.
* **Type**: object with `tips`, `tipsFile`, `label`, and `excludeDefault` fields, each optional
* **Default**: unset, so Claude Code shows only the built-in tips

Tip objects, `tipsFile`, and `label` require Claude Code v2.1.247 or later, as does the rule that project and local settings contribute plain string tips only.

Each `tips` entry is a plain string or an object with these fields:

| Field | Required | Description |
| :- | :- | :- |
| `id` | Yes | Up to 64 letters, digits, `.`, `_`, or `-`. Claude Code keys the tip's show history on it, so the tip's cooldown survives reordering the list. Of two entries with the same id, Claude Code uses the first |
| `text` | Yes | The tip, one line of up to 500 characters. Claude Code strips ANSI escapes and control characters and collapses whitespace |
| `cooldownSessions` | No | Sessions Claude Code waits before showing the tip again, `0` to `1000`, default `0` |
| `priority` | No | Order among tips that have gone unshown equally long, higher first, `-10` to `10`, default `0` |

Claude Code reads a plain string as a tip with those defaults and a position-based id, so its show history resets when you reorder the list. Give a tip an `id` to keep its history across edits.

Claude Code reads at most 200 tips across `tips` and `tipsFile`, and drops an invalid entry with a debug warning instead of rejecting the settings file.

Use the remaining fields to name a tips file, set the prefix, and hide the built-in tips:

* `tipsFile`: an absolute or `~/` path to a local JSON file holding an array of the same entries, or an object with a `tips` array, up to 256 KB. Claude Code reads the file once per process, so it loads your edits at the next start. You can't set it through [server-managed settings](/docs/en/server-managed-settings); deploy inline `tips` there, or deploy the path in an on-disk `managed-settings.json`.
* `label`: the prefix Claude Code shows before tips from user, `--settings`, and managed settings, up to 40 characters. The default is `Tip`, the same prefix as the built-in tips, and tips from project and local settings always use it.
* `excludeDefault`: set it to `true` to hide the built-in tips and show only yours. When Claude Code can't load any of your tips, for example because `tipsFile` doesn't exist or every entry is invalid, it keeps the built-in rotation instead of an empty spinner.

When more than one settings file sets the key, Claude Code shows tips from all of them. It resolves `tipsFile`, `label`, and `excludeDefault` separately, taking each from the highest-precedence source that sets it among managed settings, the `--settings` flag, and user settings.

This example, in your user settings, adds a plain string tip and an object tip to the rotation under the `Acme tip` prefix:

```json settings.json theme={null}
{
  "spinnerTipsOverride": {
    "label": "Acme tip",
    "tips": [
      "Run /review before opening a PR",
      {
        "id": "gateway-errors",
        "text": "Seeing 5xx errors? Check the gateway status page first",
        "cooldownSessions": 5,
        "priority": 2
      }
    ]
  }
}
```

Each field in the example changes one thing about how Claude Code shows the tips:

* `label`: Claude Code shows both tips as `Acme tip: ...` instead of `Tip: ...`.
* The plain string: Claude Code gives it the defaults, so it can come up again in the very next session.
* `id`: Claude Code keys the second tip's show history on `gateway-errors`, so its cooldown still applies after you add or reorder tips.
* `cooldownSessions`: after Claude Code shows the `gateway-errors` tip, it doesn't show that tip again until five sessions later.
* `priority`: when the `gateway-errors` tip and another tip have gone unshown for the same number of sessions, for example when neither has been shown yet, Claude Code shows `gateway-errors` first. The plain string has the default priority, `0`.

While Claude works, Claude Code shows your tips in the spinner with your prefix, such as `Acme tip: Run /review before opening a PR`.
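
To keep tips out of the settings file, you can move them to a `tipsFile`. This sketch writes a tips file and a settings file that points at it by absolute path and hides the built-in tips; the temporary directory and both file names are placeholders for your own:

```bash
#!/bin/bash
# The directory and both file names are hypothetical placeholders
dir=$(mktemp -d)

# The tips file holds an array of the same entries that `tips` accepts
cat > "$dir/acme-tips.json" <<'EOF'
[
  "Run /review before opening a PR",
  {
    "id": "gateway-errors",
    "text": "Seeing 5xx errors? Check the gateway status page first",
    "cooldownSessions": 5
  }
]
EOF

# The unquoted EOF expands $dir, so tipsFile gets an absolute path
cat > "$dir/tips-settings.json" <<EOF
{
  "spinnerTipsOverride": {
    "tipsFile": "$dir/acme-tips.json",
    "excludeDefault": true
  }
}
EOF

# Print the command that launches Claude Code with these settings
echo "claude --settings $dir/tips-settings.json"
```

Passing the file with `--settings` matters here, because project and local settings ignore `tipsFile` and `excludeDefault`.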

### `spinnerVerbs`

While a turn is in progress, the spinner shows a rotating verb such as "Accomplishing", "Architecting", or "Baking". Use this key to add your own verbs to that rotation or replace the built-in list with yours.

* **Scope**: [`Any file`](#scopes)
* **Type**: object with a `verbs` array of strings and `mode`, one of:
  * `"append"`: Claude Code adds your verbs to the built-in set
  * `"replace"`: Claude Code shows only your verbs
* **Default**: unset, so Claude Code uses the built-in verbs

This example adds two verbs to the built-in set:

```json settings.json theme={null}
{
  "spinnerVerbs": {
    "mode": "append",
    "verbs": ["Pondering", "Crafting"]
  }
}
```

In `"replace"` mode with an empty `verbs` array, Claude Code keeps the built-in verbs.
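
To preview `"replace"` mode before you save it, you can pass the key for a single launch. A minimal sketch, where `claude_plain_spinner` is a hypothetical wrapper name and the verb is an arbitrary example:

```bash
# claude_plain_spinner is a hypothetical wrapper; "Working" is an example verb
# The verbs array must be non-empty, or the built-in verbs stay
claude_plain_spinner() {
  claude --settings '{"spinnerVerbs": {"mode": "replace", "verbs": ["Working"]}}' "$@"
}
```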

### `statusLine`

Run your own command to render a [status line](/docs/en/statusline) below the prompt with context such as the model, cost, or git branch. Optional fields adjust spacing, add periodic re-runs, and hide the built-in vim mode indicator when your script renders `vim.mode` itself.

* **Scope**: [`Any file`](#scopes). When [`allowManagedHooksOnly`](#allowmanagedhooksonly) is on, or [`disableAllHooks`](#disableallhooks) is set outside managed settings, only the managed settings value runs.
* **Type**: object with `type` set to `"command"` and a `command` string, plus optional `padding` as a number of characters, `refreshInterval` as a number of seconds, minimum `1`, and `hideVimModeIndicator` as a Boolean
* **Default**: unset, so no status line

This example prints the model name and context usage, and adds two characters of horizontal spacing:

```json settings.json theme={null}
{
  "statusLine": {
    "type": "command",
    "command": "jq -r '\"[\\(.model.display_name)] \\(.context_window.used_percentage // 0)% context\"'",
    "padding": 2
  }
}
```

The example needs [`jq`](https://jqlang.org/) installed and runs in a shell. For PowerShell and Git Bash equivalents, see [Windows configuration](/docs/en/statusline#windows-configuration); for the full setup, see [Manually configure a status line](/docs/en/statusline#manually-configure-a-status-line).
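
`refreshInterval` suits output that changes with time, such as a clock. This sketch writes a small clock script and a settings file that re-runs it every 30 seconds; the temporary directory, both file names, and the interval are placeholders for your own:

```bash
#!/bin/bash
# The directory, file names, and 30-second interval are hypothetical placeholders
dir=$(mktemp -d)

cat > "$dir/clock.sh" <<'EOF'
#!/bin/sh
# Discard the session JSON on stdin; this status line prints only the time
cat > /dev/null
date +%H:%M
EOF
chmod +x "$dir/clock.sh"

# The unquoted EOF expands $dir, so the command gets an absolute path
cat > "$dir/statusline-settings.json" <<EOF
{
  "statusLine": {
    "type": "command",
    "command": "$dir/clock.sh",
    "refreshInterval": 30
  }
}
EOF

# Print the command that launches Claude Code with these settings
echo "claude --settings $dir/statusline-settings.json"
```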

### `syntaxHighlightingDisabled`

Claude Code uses its built-in highlighter to color code by language in the diffs, code blocks, and file previews it shows in the terminal. Set this key to `true` to show them as plain text instead, for example if the colors clash with your terminal theme or slow a screen reader.

* **Scope**: [`Any file`](#scopes)
* **Type**: Boolean
  * `true`: Claude Code turns off syntax highlighting in diffs, code blocks, and file previews
  * `false`: Claude Code highlights syntax
* **Default**: `false`

```json settings.json theme={null}
{
  "syntaxHighlightingDisabled": true
}
```

### `terminalProgressBarEnabled`

Some terminals can show a progress indicator on the tab or in the taskbar for the program running in them. While Claude is working, Claude Code reports an in-progress state to the terminal, so you can see from another tab or window whether the session is still busy. The indicator stays visible after the turn ends while [background subagents](/docs/en/sub-agents#run-subagents-in-foreground-or-background) or [dynamic workflows](/docs/en/workflows) are still running, and clears once the session is idle.

Claude Code reports it only in terminals that support the indicator: ConEmu, Ghostty 1.2.0 or later, and iTerm2 3.6.6 or later. Set this key to `false` to stop Claude Code from reporting it. Appears in `/config` as **Terminal progress bar**.

* **Scope**: [`Any file`](#scopes). A value in `~/.claude.json` from an older version applies when no settings file sets it.
* **Type**: Boolean
  * `true`: you see the terminal progress bar in terminals that support it
  * `false`: Claude Code hides the terminal progress bar
* **Default**: `true`

```json settings.json theme={null}
{
  "terminalProgressBarEnabled": false
}
```

### `terminalTitleFromRename`

Claude Code sets your terminal tab's title. By default it uses a title it generates from the conversation, and once you give the session a [name](/docs/en/sessions#name-your-sessions) with `/rename` or `--name`, the tab shows that name instead. Set this key to `false` to keep the generated title on the tab after you name the session. The name itself still applies, so `/resume <name>` and the session picker find it.

* **Scope**: [`Any file`](#scopes)
* **Type**: Boolean
  * `true`: the terminal tab title shows the session name you set
  * `false`: the tab keeps the title Claude Code generates from your conversation
* **Default**: `true`

```json settings.json theme={null}
{
  "terminalTitleFromRename": false
}
```

To stop Claude Code from updating the terminal title at all, set [`CLAUDE_CODE_DISABLE_TERMINAL_TITLE`](/docs/en/env-vars) to `1` instead.

### `theme`

Pick the color theme for the interface. Appears in `/config` as **Theme**.

* **Scope**: [`Any file`](#scopes). A value in `~/.claude.json` from an older version applies when no settings file sets it.
* **Type**: string, one of:
  * `"auto"`: matches your terminal's light or dark background
  * `"dark"`: the dark theme
  * `"light"`: the light theme
  * `"dark-daltonized"`: the dark theme with colorblind-friendly colors
  * `"light-daltonized"`: the light theme with colorblind-friendly colors
  * `"dark-ansi"`: the dark theme using only your terminal's ANSI color palette
  * `"light-ansi"`: the light theme using only your terminal's ANSI color palette
  * `"custom:<slug>"` or `"custom:<plugin-name>:<slug>"`: a custom theme from `~/.claude/themes/` or a plugin
* **Default**: `"auto"` until you finish first-run setup, which saves the theme you pick, and `"dark"` after that when no value is set

```json settings.json theme={null}
{
  "theme": "light-daltonized"
}
```

See [Create a custom theme](/docs/en/terminal-config#create-a-custom-theme).

### `timeFormat`

Choose how Claude Code writes the times it shows in the interface, such as the `done 6:05 PM` at the end of each turn duration message and the timestamps in the [transcript viewer](/docs/en/interactive-mode#transcript-viewer). To pick a preset, run `/config` and set **Time format**. Requires Claude Code v2.1.257 or later.

* **Scope**: [`Any file`](#scopes)
* **Type**: string, one of:
  * `"auto"`: the same as unset; each time keeps its built-in format, which follows your locale on the turn duration message
  * `"12-hour"`: a 12-hour clock
  * `"24-hour"`: a 24-hour clock
  * `"24-hour-utc"`: a 24-hour clock in UTC with `Z` after the minutes, such as `18:05Z`; Claude Code ignores [`timeZone`](#timezone) for this preset
  * A strftime pattern such as `"%H:%M"`: Claude Code writes each time with the pattern. Any value that contains a `%` is a pattern, and any other value outside the presets counts as `"auto"`
* **Default**: `"auto"`

```json settings.json theme={null}
{
  "timeFormat": "24-hour"
}
```

`/config` offers only the presets, so to use a strftime pattern, add the key to a settings file. This example shows each time as a two-digit 24-hour clock:

```json settings.json theme={null}
{
  "timeFormat": "%H:%M"
}
```

The turn duration message and the transcript viewer then show times such as `18:05`. In the transcript viewer, the pattern is the whole timestamp, so add date directives when you want the date there. This example puts the date in front of the clock:

```json settings.json theme={null}
{
  "timeFormat": "%Y-%m-%d %H:%M"
}
```

The same surfaces then show times such as `2026-09-01 18:05`.

### `timeZone`

Show the times in the interface in a time zone other than your system's. Set it to an [IANA time zone name](https://www.iana.org/time-zones), such as `"UTC"` or `"Europe/Dublin"`. The times that [`timeFormat`](#timeformat) controls then show in this zone. If `timeFormat` is `"24-hour-utc"`, times stay in UTC and Claude Code ignores this key. `/config` has no row for this key, so set it in a settings file. Requires Claude Code v2.1.257 or later.

* **Scope**: [`Any file`](#scopes)
* **Type**: string, an IANA time zone name. When Claude Code doesn't recognize the name, it uses your system time zone
* **Default**: unset, so times show in your system time zone

```json settings.json theme={null}
{
  "timeZone": "Europe/Dublin"
}
```
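
A sketch of how this key combines with `timeFormat`, assuming you want a 24-hour clock in Dublin time regardless of your system time zone:

```json settings.json theme={null}
{
  "timeFormat": "24-hour",
  "timeZone": "Europe/Dublin"
}
```

Dublin is one hour ahead of UTC in summer, so a turn that ends at 17:05 UTC in September should show as `18:05`. With `"24-hour-utc"` instead, the same turn would show as `17:05Z`.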

### `tui`

Choose the terminal UI renderer. Use `"fullscreen"` for the flicker-free [alt-screen renderer](/docs/en/fullscreen) with virtualized scrollback, or `"default"` for the classic main-screen renderer. Running `/tui fullscreen` or `/tui default` writes this key for you.

* **Scope**: [`Any file`](#scopes)
* **Type**: string, one of:
  * `"default"`: the classic main-screen renderer
  * `"fullscreen"`: the flicker-free alt-screen renderer with virtualized scrollback
* **Default**: unset, so Claude Code [picks the renderer for you](/docs/en/fullscreen#fullscreen-by-default)
* **Per-session overrides**: [`CLAUDE_CODE_NO_FLICKER`](/docs/en/env-vars) and [`CLAUDE_CODE_DISABLE_ALTERNATE_SCREEN`](/docs/en/env-vars) take precedence over this key for one session. `CLAUDE_CODE_NO_FLICKER=1` turns fullscreen on, and `CLAUDE_CODE_NO_FLICKER=0` or `CLAUDE_CODE_DISABLE_ALTERNATE_SCREEN=1` turns it off. When both variables are set, Claude Code turns fullscreen off

```json settings.json theme={null}
{
  "tui": "fullscreen"
}
```

Under tmux `-CC` or over SSH to Windows, Claude Code keeps the classic renderer unless you set `CLAUDE_CODE_NO_FLICKER=1`. Background sessions opened from [agent view](/docs/en/agent-view) always use the fullscreen renderer regardless of this setting.

### `verbose`

By default, the transcript collapses each tool call to a short summary, such as the command Claude ran and a line count of its output. Press `Ctrl+O` to switch the whole transcript to the expanded view when you want the details. Set this key to `true` to show every tool call's full input and output inline as it happens, which is useful when you're debugging a hook, an MCP server, or a long shell command. Appears in `/config` as **Verbose output**.

* **Scope**: [`Any file`](#scopes). A value in `~/.claude.json` from an older version applies when no settings file sets it.
* **Type**: Boolean
  * `true`: you see full tool output
  * `false`: you see truncated summaries of tool output
* **Default**: `false`
* **Per-session overrides**: [`--verbose`](/docs/en/cli-reference#cli-flags) takes precedence over this key for one session

```json settings.json theme={null}
{
  "verbose": true
}
```

A [`viewMode`](#viewmode) value or a sticky `/focus` selection overrides this key in every session.

### `viewMode`

Set the transcript view Claude Code starts in: `"default"`, `"verbose"`, or `"focus"`. When set, it overrides both the sticky `/focus` selection and the [`verbose`](#verbose) setting.

* **Scope**: [`Any file`](#scopes)
* **Type**: string, one of:
  * `"default"`: the normal transcript with truncated tool output
  * `"verbose"`: the transcript with full tool output
  * `"focus"`: only your last prompt, a one-line summary of tool calls with edit diffstats, and the final response. In the terminal, focus view needs the [fullscreen renderer](#tui)
* **Default**: unset, so the `verbose` setting and your last `/focus` choice apply
* **Per-session overrides**: [`--verbose`](/docs/en/cli-reference#cli-flags) takes precedence over this key for one session

```json settings.json theme={null}
{
  "viewMode": "focus"
}
```
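
Because focus view needs the fullscreen renderer in the terminal, you may want to set both keys together. A minimal sketch, assuming your terminal supports fullscreen rendering and no environment variable turns it off:

```json settings.json theme={null}
{
  "tui": "fullscreen",
  "viewMode": "focus"
}
```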

### `vimInsertModeRemaps`

Map two-key INSERT-mode sequences to Escape in [vim editor mode](/docs/en/interactive-mode#vim-editor-mode). Each key is exactly two printable characters typed in sequence, and `"<Esc>"` is the only supported target; Claude Code ignores other entries.

* **Scope**: [`User or managed`](#scopes). A repository can't remap your keystrokes.
* **Type**: object mapping a two-character sequence to `"<Esc>"`
* **Default**: unset

```json settings.json theme={null}
{
  "vimInsertModeRemaps": {
    "jj": "<Esc>"
  }
}
```

This key has no effect unless `editorMode` is `"vim"`. See [Remap INSERT-mode key sequences](/docs/en/interactive-mode#remap-insert-mode-key-sequences).
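
A minimal sketch that sets both keys, assuming it goes in your user settings file. The sequences `jj` and `jk` are illustrative choices; any two printable characters should work:

```json settings.json theme={null}
{
  "editorMode": "vim",
  "vimInsertModeRemaps": {
    "jj": "<Esc>",
    "jk": "<Esc>"
  }
}
```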

### `voice`

Turn on [voice dictation](/docs/en/voice-dictation) and choose how the dictation key behaves. Claude Code writes this object for you when you run `/voice`.

* **Scope**: [`Any file`](#scopes)
* **Type**: object with `enabled` as a Boolean, `autoSubmit` as a Boolean that applies in hold mode only, and `mode`, one of:
  * `"hold"`: you hold the dictation key while speaking and release it to stop
  * `"tap"`: you tap the key once to start recording and again to send
* **Default**: unset, so dictation is off; when `enabled` is `true` and `mode` is unset, Claude Code uses `"hold"`

This example turns dictation on in tap mode, so you tap the key once to start recording and again to send:

```json settings.json theme={null}
{
  "voice": {
    "enabled": true,
    "mode": "tap"
  }
}
```

`autoSubmit` sends the prompt when you release the key in hold mode. Voice dictation requires a claude.ai account.
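
A sketch of hold mode with automatic sending, assuming you're signed in with a claude.ai account. The `mode` line is optional here because `"hold"` is the default when `enabled` is `true`:

```json settings.json theme={null}
{
  "voice": {
    "enabled": true,
    "mode": "hold",
    "autoSubmit": true
  }
}
```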

### `voiceEnabled`

> [!WARNING]
>
> Deprecated since v2.1.92, when the [`voice`](#voice) object replaced it. Claude Code still reads it so older settings files keep working, but new configurations should set `voice.enabled`.

Turn voice dictation on with the single Boolean form that predates the `voice` object. When both are set, `voice.enabled` takes precedence.

* **Scope**: [`Any file`](#scopes)
* **Type**: Boolean
  * `true`: voice dictation is on when you're logged in with a claude.ai account and your organization's policy allows voice, unless `voice.enabled` is set
  * `false`: voice dictation is off, unless `voice.enabled` is set
* **Default**: unset

```json settings.json theme={null}
{
  "voiceEnabled": true
}
```
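
To migrate, remove `voiceEnabled` and set `voice.enabled` instead. A minimal sketch, assuming you want the default hold mode and run v2.1.92 or later:

```json settings.json theme={null}
{
  "voice": {
    "enabled": true
  }
}
```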

### `wheelScrollAccelerationEnabled`

Accelerate mouse-wheel scroll speed during fast scrolls in [fullscreen rendering](/docs/en/fullscreen#mouse-wheel-scrolling). Set it to `false` for a constant scroll rate per wheel notch.

* **Scope**: [`Any file`](#scopes)
* **Type**: Boolean
  * `true`: Claude Code accelerates mouse-wheel scroll speed during fast scrolls
  * `false`: Claude Code scrolls at a constant rate per wheel notch
* **Default**: `true`

```json settings.json theme={null}
{
  "wheelScrollAccelerationEnabled": false
}
```

## Git and attribution

Control the attribution Claude Code adds to commits and pull requests, and how Claude Code works with git.

### `attribution`

Customize the attribution Claude Code adds to git commits and pull requests. Commits get a [git trailer](https://git-scm.com/docs/git-interpret-trailers) such as `Co-Authored-By` by default; pull request descriptions get plain text. Set each part separately with the sub-keys below.

* **Scope**: [`Any file`](#scopes)
* **Type**: object with `commit` and `pr` strings and a `sessionUrl` Boolean, or `false` to turn off all three. The `false` value requires Claude Code v2.1.281 or later; earlier versions reject it and [skip the whole user, project, or local settings file](/docs/en/settings#fix-a-broken-settings-file) that holds it
* **Default**: unset, so Claude Code uses the standard attribution shown under each sub-key

To turn off the commit trailer, pull request text, and session link that Claude Code adds, set `attribution` to `false`. In a settings file that earlier versions also read, set [`commit`](#attribution-commit) and [`pr`](#attribution-pr) to empty strings and [`sessionUrl`](#attribution-sessionurl) to `false` instead.
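
A minimal sketch of the short form, assuming every Claude Code install that reads the file is v2.1.281 or later:

```json settings.json theme={null}
{
  "attribution": false
}
```

The longer form should turn off the same three parts and is the safer choice for a shared file that older versions might read:

```json settings.json theme={null}
{
  "attribution": {
    "commit": "",
    "pr": "",
    "sessionUrl": false
  }
}
```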

This example replaces the commit attribution, removes the pull request attribution, and drops the session link:

```json settings.json theme={null}
{
  "attribution": {
    "commit": "Generated with AI\n\nCo-Authored-By: AI <ai@example.com>",
    "pr": "",
    "sessionUrl": false
  }
}
```

Once you set `commit` or `pr`, Claude Code ignores the deprecated `includeCoAuthoredBy` setting and uses its default text for whichever of the two you left unset.

Claude Code tells Claude that your own instructions about attribution, such as a CLAUDE.md or [memory](/docs/en/memory) rule, take precedence over these commit and PR lines, unless the line is set in [managed settings](/docs/en/managed-settings).

### `includeCoAuthoredBy`

> [!WARNING]
>
> Deprecated since v2.0.62, when [`attribution`](#attribution) replaced it. Claude Code still reads it, but new configurations should set `attribution`.

Claude Code still honors `includeCoAuthoredBy: false` from settings files that predate `attribution`, but ignores it once you set `attribution.commit` or `attribution.pr`.

* **Scope**: [`Any file`](#scopes)
* **Type**: Boolean
  * `true`: the same as unset; Claude Code adds the commit trailer and the pull request attribution text
  * `false`: Claude Code omits both the commit trailer and the pull request attribution text, unless `attribution` sets `commit` or `pr`, in which case the [`attribution`](#attribution) rules apply
* **Default**: `true`

```json settings.json theme={null}
{
  "includeCoAuthoredBy": false
}
```
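
To migrate from `includeCoAuthoredBy: false`, set both text sub-keys of `attribution` to empty strings. A sketch, assuming you want to leave the session link at its default:

```json settings.json theme={null}
{
  "attribution": {
    "commit": "",
    "pr": ""
  }
}
```

Set both sub-keys: if you set only one, Claude Code uses its default text for the other.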

### `includeGitInstructions`

Claude Code gives Claude two git-related pieces of context:

* **Built-in instructions**: how to write commits and pull requests, in the Bash tool's description
* **Git status snapshot**: the current branch, the main branch, your git `user.name` value, `git status` output, and recent commits, read when a conversation starts

Set this key to `false` to leave both out, for example when you use your own git workflow skills.

* **Scope**: [`Any file`](#scopes)
* **Type**: Boolean
  * `true`: Claude Code includes its built-in commit and pull request workflow instructions and the git status snapshot. Cloud sessions never include the snapshot
  * `false`: Claude Code leaves both out
* **Default**: `true`
* **Per-session overrides**: [`CLAUDE_CODE_DISABLE_GIT_INSTRUCTIONS`](/docs/en/env-vars) takes precedence over this key for one session

```json settings.json theme={null}
{
  "includeGitInstructions": false
}
```

If you replace the system prompt in [non-interactive mode](/docs/en/headless) or the Agent SDK, the session starts without the snapshot even when this key is `true`:

* **`-p` runs**: you replace the prompt when you pass [`--system-prompt`](/docs/en/cli-reference#system-prompt-flags) or `--system-prompt-file`. You also replace it when you run a custom agent with its own prompt, selected with [`--agent`](/docs/en/sub-agents#invoke-subagents-explicitly) or the [`agent`](#agent) setting. To keep the snapshot outside [bare mode](/docs/en/headless#start-faster-with-bare-mode), run without a custom agent and add your instructions with [`--append-system-prompt`](/docs/en/cli-reference#system-prompt-flags) instead of replacing the prompt.
* **[Agent SDK](/docs/en/agent-sdk/modifying-system-prompts)**: you replace the prompt with a custom system prompt or a custom main-thread agent. If you set no system prompt, the SDK uses its minimal default and the session also starts without the snapshot. To keep the snapshot outside [bare mode](/docs/en/headless#start-faster-with-bare-mode), use the `claude_code` preset without a custom `agent`.

### `prUrlTemplate`

Point the PR links Claude Code renders, in the footer badge and in tool-result summaries, at an internal code-review tool instead of `github.com`. Claude Code substitutes `{host}`, `{owner}`, `{repo}`, `{number}`, and `{url}` from the PR URL. [GitLab merge request](/docs/en/interactive-mode#gitlab-merge-requests) links on both surfaces keep their GitLab URL.

* **Scope**: [`Any file`](#scopes)
* **Type**: string, a URL template using any of the five placeholders
* **Default**: unset

```json settings.json theme={null}
{
  "prUrlTemplate": "https://reviews.example.com/{owner}/{repo}/pull/{number}"
}
```

Claude Code applies the template only to the links it renders itself; a PR number Claude writes in a message, such as `#123`, stays as Claude wrote it. A URL that doesn't have the `/pull/<number>` shape is left unchanged.
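
A sketch of how substitution works with `{host}` included, assuming your review tool serves more than one git host. The domain `reviews.example.com` and its path layout are hypothetical:

```json settings.json theme={null}
{
  "prUrlTemplate": "https://reviews.example.com/{host}/{owner}/{repo}/{number}"
}
```

For a hypothetical PR at `https://github.com/acme/widgets/pull/123`, the rendered link should point to `https://reviews.example.com/github.com/acme/widgets/123`.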

### `attribution.commit`

Set the attribution text Claude Code adds to git commits, including any trailers. Set it to an empty string to hide commit attribution.

* **Scope**: [`Any file`](#scopes)
* **Type**: string
* **Default**: unset, so Claude Code adds `Co-Authored-By: <name> <noreply@anthropic.com>`. `<name>` is the model name, such as `Claude Sonnet 5`. When a [subagent](/docs/en/sub-agents) makes the commit, the trailer names the subagent's model.
  * When Claude Code recognizes the model as a Claude model but can't confirm its exact version, it writes `Claude` alone.
  * When it can't match the model ID to any Claude model, such as a third-party model served through a custom [`ANTHROPIC_BASE_URL`](/docs/en/env-vars), it writes `Claude Code`.

This example replaces the default trailer with a custom line and a custom `Co-Authored-By` trailer:

```json settings.json theme={null}
{
  "attribution": {
    "commit": "Generated with AI\n\nCo-Authored-By: AI <ai@example.com>"
  }
}
```

### `attribution.pr`

Set the attribution text Claude Code adds to pull request descriptions. Set it to an empty string to hide that text.

* **Scope**: [`Any file`](#scopes)
* **Type**: string
* **Default**: unset, so Claude Code adds `🤖 Generated with [Claude Code](https://claude.com/claude-code)`

```json settings.json theme={null}
{
  "attribution": {
    "pr": ""
  }
}
```
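
To replace the text instead of hiding it, set a non-empty string. A minimal sketch; the wording is only an illustration:

```json settings.json theme={null}
{
  "attribution": {
    "pr": "Drafted with AI assistance"
  }
}
```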

### `attribution.sessionUrl`

Choose whether Claude Code tells Claude to add the claude.ai session link to commits and pull requests from a [cloud](/docs/en/claude-code-on-the-web) or [Remote Control](/docs/en/remote-control) session. The setting covers a `Claude-Session` trailer on commits and a URL in pull request descriptions. Set it to `false` to omit the link.

* **Scope**: [`Any file`](#scopes)
* **Type**: Boolean
  * `true`: Claude Code tells Claude to add the link
  * `false`: Claude Code omits the link
* **Default**: `true`

```json settings.json theme={null}
{
  "attribution": {
    "sessionUrl": false
  }
}
```

## Hooks and automation

Register hooks, restrict which hooks run, and control workflows. For hook events and payloads, see the [hooks reference](/docs/en/hooks).

### `allowedHttpHookUrls`

Limit which URLs [HTTP hooks](/docs/en/hooks#http-hook-fields) can target. Set this key in managed settings to cover hooks your organization deploys, or in any settings file to cover other hooks. Claude Code runs a covered hook only if its URL matches a pattern in the list merged across settings files.

* **Scope**: [`Any file`](#scopes). Arrays merge across settings files.
* **Type**: array of URL patterns, with `*` as a wildcard
* **Default**: unset, so any URL is allowed

This example allows any URL under `https://hooks.example.com/` and any `http://localhost` URL:

```json settings.json theme={null}
{
  "allowedHttpHookUrls": ["https://hooks.example.com/*", "http://localhost:*"]
}
```

Hostname matching is case-insensitive. As in DNS, it treats `hooks.example.com.`, with the trailing dot that marks a fully qualified domain name, the same as `hooks.example.com`.
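
A sketch of how the arrays merge, assuming one list in your user settings and another in a project's settings. The host `ci.example.com` is hypothetical. In `~/.claude/settings.json`:

```json settings.json theme={null}
{
  "allowedHttpHookUrls": ["http://localhost:*"]
}
```

In `.claude/settings.json`:

```json settings.json theme={null}
{
  "allowedHttpHookUrls": ["https://ci.example.com/*"]
}
```

In that project, a covered hook should run if its URL matches either pattern, and shouldn't run otherwise.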

In the Agent SDK's `managedSettings` option, Claude Code ignores a non-empty list, so pass it in the SDK's [`settings` option](/docs/en/agent-sdk/typescript#options) instead. See [what an empty list does in parent settings](/docs/en/claude-apps-gateway#how-hook-and-skill-keys-in-parent-settings-take-effect).

### `allowManagedHooksOnly`

Restrict hook execution to hooks your organization deploys.

* **Scope**: [`Managed`](#scopes)
* **Type**: Boolean
  * `true`: only managed hooks run, plus Agent SDK hooks and hooks from plugins your managed settings force-enable. See [What runs under `allowManagedHooksOnly`](#what-runs-under-allowmanagedhooksonly)
  * `false`: hooks from every settings scope and plugin run
* **Default**: unset, so hooks from every settings scope and plugin run

```json managed-settings.json theme={null}
{
  "allowManagedHooksOnly": true
}
```

#### What runs under `allowManagedHooksOnly`

When you set this key to `true`, Claude Code changes which hooks and hook-like commands load:

* **Managed and SDK hooks run**: hooks from managed settings and hooks the [Agent SDK](/docs/en/agent-sdk/overview) registers in process
* **Force-enabled plugin hooks run**: hooks from plugins your managed settings force-enable through [`enabledPlugins`](#enabledplugins). Claude Code matches on the full `plugin@marketplace` ID, so a plugin with the same name from a different marketplace stays blocked. This lets you distribute vetted hooks through an organization marketplace while blocking everything else. A [mod](/docs/en/plugins/mods/overview) in such a plugin loads only when it [counts as your organization's](/docs/en/plugins/mods/admin#install-your-organizations-mods)
* **Monitors from other plugins are blocked**: a plugin's [monitors](/docs/en/plugins/components#monitors) don't start unless the plugin is force-enabled. Requires Claude Code v2.1.310 or later
* **Everything else is blocked**: user, project, and local hooks, hooks and mods from other installed plugins, and hooks declared in agent frontmatter. [Mods built into Claude Code](/docs/en/plugins/mods/overview#mods-built-into-claude-code) keep running. To block only users' mods, set [`allowManagedModsOnly`](/docs/en/plugins/mods/admin#set-options-on-the-built-in-guard) instead.
* **Command-sourced plugins are disabled**: in terminal sessions, Claude Code also disables plugins with a [`command` source](/docs/en/plugins/marketplace-reference#command-plugin-source), even ones your managed settings force-enable. To allow them, set [`disableCommandPluginSources`](#disablecommandpluginsources) to `false` explicitly
* **Marketplace `headersHelper` commands are blocked**: Claude Code also blocks marketplace [`headersHelper` commands](/docs/en/plugins/host-marketplace#authenticate-archive-downloads) unless [`disableCommandPluginSources`](#disablecommandpluginsources) is explicitly set to `false`, except for a marketplace that managed settings themselves declare. Requires Claude Code v2.1.238 or later
* **Status line and file suggestion narrow to managed settings**: Claude Code reads [`statusLine`](/docs/en/statusline) and [`fileSuggestion`](#filesuggestion) from managed settings only, following the [status line and file suggestion gates](#status-line-and-file-suggestion-gates)

The [`/goal`](/docs/en/goal) command can't run while this key is set, because it depends on hooks.
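
A minimal sketch that allows the hooks of one vetted plugin, assuming `enabledPlugins` maps each `plugin@marketplace` ID to a Boolean. The ID `audit-hooks@example-org` is hypothetical:

```json managed-settings.json theme={null}
{
  "allowManagedHooksOnly": true,
  "enabledPlugins": {
    "audit-hooks@example-org": true
  }
}
```

A plugin named `audit-hooks` from any other marketplace should stay blocked. If this plugin had a `command` source, you'd also need `"disableCommandPluginSources": false` for terminal sessions.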

#### Make force-enabled plugin hooks harder to edit

If your managed settings force-enable a plugin, developers can edit its hooks when Claude Code runs it from [a copy in their `~/.claude/plugins` directory](/docs/en/plugins/loading#in-place-and-copied-plugins). Plugins from a remote marketplace run from that copy. To make a hook harder to edit, choose one of these setups:

* **Move the hook to the managed settings where you set `allowManagedHooksOnly`**: it's then as hard to edit as those settings, which a developer with admin rights on the machine [can still change](/docs/en/managed-settings#what-a-developer-can-change). If the hook runs a script, put the script on each machine in a directory that only an administrator can write to, parent directories included.
* **Keep the hook in a plugin**: on each machine, deploy the plugin's marketplace to a directory that only an administrator can write to, parent directories included. [Declare that directory](/docs/en/plugins/mods/admin#install-your-organizations-mods) by absolute path in the managed [`extraKnownMarketplaces`](#extraknownmarketplaces) setting, and list the plugin in the marketplace by relative path so that Claude Code runs it from there.

If you keep the hook in a plugin that needs [Node.js packages](/docs/en/plugins/loading#when-the-dependency-install-runs), install them yourself in the plugin's folder inside the marketplace directory. If you also restrict marketplaces with [`strictKnownMarketplaces`](#strictknownmarketplaces), add the marketplace directory to that list, or Claude Code refuses to register the marketplace.
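
A sketch of the first setup, with the hook declared directly in managed settings. The path `/opt/example-org/hooks/check-bash.sh` is hypothetical, and the sketch assumes only an administrator can write to that directory and its parents:

```json managed-settings.json theme={null}
{
  "allowManagedHooksOnly": true,
  "hooks": {
    "PreToolUse": [
      {
        "matcher": "Bash",
        "hooks": [
          { "type": "command", "command": "/opt/example-org/hooks/check-bash.sh" }
        ]
      }
    ]
  }
}
```

An absolute path outside the home directory matters here, because a script under `~` is usually writable by the developer.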

### `disableAllHooks`

Turn off [hooks](/docs/en/hooks#disable-or-remove-hooks), any custom [status line](/docs/en/statusline), and any custom [file suggestion](#filesuggestion) command. Use it to turn all of these off temporarily without deleting them from your settings.

* **Scope**: [`Any file`](#scopes). Only managed settings can disable managed hooks.
* **Type**: Boolean
  * `true`: Claude Code turns off hooks, any custom status line, and any custom file suggestion command
  * `false`: hooks, the status line, and the file suggestion command run
* **Default**: unset, so hooks run

```json settings.json theme={null}
{
  "disableAllHooks": true
}
```

If several files set this key, the [highest-precedence](/docs/en/settings#settings-precedence) value applies. When that value is `true`, which hooks stop depends on where it's set:

* **In managed settings**: Claude Code disables every configured hook, including managed ones, and keeps running the hooks the [Agent SDK](/docs/en/agent-sdk/overview) registers in process
* **In the Agent SDK's `managedSettings` option**: on a machine where an administrator deploys managed settings, Claude Code ignores this key unless the administrator [lets an embedding host add policy](/docs/en/managed-settings#let-an-embedding-host-add-policy). Where the key takes effect, user, project, local, and plugin hooks stop, as do any in the SDK's `settings` option. An administrator's managed hooks, [force-enabled](#enabledplugins) plugins' hooks, and your [SDK hook callbacks](/docs/en/agent-sdk/hooks) keep running. Requires Claude Code v2.1.309 or later.
* **In any other settings file**: Claude Code disables project and local hooks, and in most cases user and plugin hooks. Managed hooks, Agent SDK hooks, and hooks from plugins force-enabled in managed [`enabledPlugins`](#enabledplugins) keep running.
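
A sketch of the precedence rule, assuming a project's `.claude/settings.json` sets this key to `true` and neither managed settings nor the command line sets it. Local settings outrank project settings, so this value in `.claude/settings.local.json` should turn hooks back on for you alone:

```json settings.local.json theme={null}
{
  "disableAllHooks": false
}
```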

The key also stops [mods](/docs/en/plugins/mods/overview), which are plugins whose code registers hooks:

* **In managed settings**: the mods in every installed plugin stop, your organization's included
* **In any other settings file**: the mods you installed stop, and [your organization's mods](/docs/en/plugins/mods/admin#install-your-organizations-mods) keep running

Mods built into Claude Code keep running in both cases. Each has [its own switch](/docs/en/plugins/mods/overview#mods-built-into-claude-code).

When managed settings set this key, Agent SDK hooks keep running only in Claude Code v2.1.242 or later.

The [`/goal`](/docs/en/goal) command can't run while hooks are disabled, and the `/hooks` menu shows a notice instead of your hooks.

#### Status line and file suggestion gates

Claude Code makes two decisions for `statusLine` and `fileSuggestion`, in this order:

* **Off entirely**: when managed settings set `disableAllHooks`, or when the folder isn't trusted under the same [workspace trust rule as hooks in settings files](/docs/en/permissions#what-runs-before-you-trust-a-folder)
* **Narrowed to managed settings**: when [`allowManagedHooksOnly`](#allowmanagedhooksonly) is set, when `disableAllHooks` is `true` outside managed settings after [settings precedence](/docs/en/hooks#disable-or-remove-hooks) applies, or when you start Claude Code with `--safe-mode`

When `statusLine` or `fileSuggestion` is narrowed to managed settings, Claude Code skips your value without warning. If managed settings don't set that key, the status line is disabled or `@` autocomplete falls back to the built-in file suggestion.
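
To keep a status line while hooks are restricted, an administrator can define one in managed settings. A minimal sketch, assuming the `type` and `command` fields described on the [status line](/docs/en/statusline) page; the script path is hypothetical:

```json managed-settings.json theme={null}
{
  "allowManagedHooksOnly": true,
  "statusLine": {
    "type": "command",
    "command": "/opt/example-org/statusline.sh"
  }
}
```

This file doesn't set `fileSuggestion`, so `@` autocomplete should use the built-in file suggestion.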

### `disableWorkflows`

Turn off [dynamic workflows](/docs/en/workflows#turn-workflows-off) and the bundled workflow commands for everyone your settings reach, such as an organization through managed settings. To turn workflows on or off just for yourself, use [`enableWorkflows`](#enableworkflows) instead, which the **Dynamic workflows** toggle in `/config` writes to your user settings.

* **Scope**: [`Any file`](#scopes)
* **Type**: Boolean
  * `true`: Claude Code turns off dynamic workflows and the bundled workflow commands for everyone your settings reach
  * `false`: the same as unset; whether workflows are on then follows [`enableWorkflows`](#enableworkflows) and your plan's default
* **Default**: `false`
* **Per-session overrides**: [`CLAUDE_CODE_DISABLE_WORKFLOWS`](/docs/en/env-vars) turns workflows off for one session; whichever of the two turns them off, the other can't turn them back on

```json settings.json theme={null}
{
  "disableWorkflows": true
}
```

### `enableWorkflows`

Turn [dynamic workflows](/docs/en/workflows) on or off for yourself when your plan's default isn't what you want. Appears in `/config` as **Dynamic workflows**, which writes this key to your user settings and removes it again when you toggle back to your plan's default. To turn workflows off for everyone from managed settings, use [`disableWorkflows`](#disableworkflows) instead.

* **Scope**: [`Any file`](#scopes)
* **Type**: Boolean
  * `true`: Claude Code turns dynamic workflows on for you
  * `false`: Claude Code turns dynamic workflows off for you
* **Default**: unset, so workflows are on unless you're on the Pro plan, where they're off
* **Per-session overrides**: [`CLAUDE_CODE_DISABLE_WORKFLOWS`](/docs/en/env-vars) turns workflows off for one session, and `true` here can't turn them back on while it's set

```json settings.json theme={null}
{
  "enableWorkflows": true
}
```

[`disableWorkflows`](#disableworkflows) and your organization's workflows policy also take precedence: `enableWorkflows: true` can't turn workflows back on while any source turns them off. Claude Code hides the `/config` row while a source other than your user settings sets `enableWorkflows`, or sets `disableWorkflows` to `true`.

### `hooks`

Run your own commands, prompts, agents, HTTP requests, or MCP tools as [hooks](/docs/en/hooks) at points in Claude Code's lifecycle, such as before a tool call or when a session starts.

* **Scope**: [`Any file`](#scopes). Hooks merge across user, project, local, and managed settings. If you deploy more than one managed source, see [how Claude Code combines them](/docs/en/managed-settings#how-claude-code-combines-managed-sources).
* **Type**: object keyed by [hook event](/docs/en/hooks#hook-events); each value is an array of `{ "matcher", "hooks" }` groups whose `hooks` entries have a `type` of `"command"`, `"prompt"`, `"agent"`, `"http"`, or `"mcp_tool"`
* **Default**: unset, so no hooks run

This example runs a script before every Bash tool call:

```json settings.json theme={null}
{
  "hooks": {
    "PreToolUse": [
      {
        "matcher": "Bash",
        "hooks": [
          { "type": "command", "command": "~/.claude/hooks/check-bash.sh" }
        ]
      }
    ]
  }
}
```
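
A sketch of a hook on a second event, assuming the `PostToolUse` event and a `|`-separated matcher behave as the hooks reference describes. The script `format.sh` is hypothetical:

```json settings.json theme={null}
{
  "hooks": {
    "PostToolUse": [
      {
        "matcher": "Edit|Write",
        "hooks": [
          { "type": "command", "command": "~/.claude/hooks/format.sh" }
        ]
      }
    ]
  }
}
```

Because hooks merge, a hook in a project file should run alongside hooks from your user file instead of replacing them.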

For events, matcher patterns, and handler fields, see the [hooks reference](/docs/en/hooks#configuration).

### `httpHookAllowedEnvVars`

An [HTTP hook](/docs/en/hooks#http-hook-fields) can put the value of an environment variable into a request header, for example an `Authorization: Bearer $HOOK_TOKEN` header, but only for variables the hook lists in its own `allowedEnvVars`.

Set this key in managed settings to cover hooks your organization deploys, or in any settings file to cover other hooks. A covered hook can use a variable only if both its own `allowedEnvVars` and this key's list, merged across settings files, name it.

* **Scope**: [`Any file`](#scopes). Arrays merge across settings files.
* **Type**: array of environment variable names
* **Default**: unset, so each hook's own `allowedEnvVars` list applies

This example limits header interpolation to `MY_TOKEN` and `HOOK_SECRET`:

```json settings.json theme={null}
{
  "httpHookAllowedEnvVars": ["MY_TOKEN", "HOOK_SECRET"]
}
```
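
A sketch of how the two lists intersect for one covered hook. The URL, the `X-Debug` header, and `DEBUG_TOKEN` are hypothetical, and the `url` and `headers` field names are assumed from the [HTTP hook fields](/docs/en/hooks#http-hook-fields) reference:

```json settings.json theme={null}
{
  "httpHookAllowedEnvVars": ["MY_TOKEN", "HOOK_SECRET"],
  "hooks": {
    "PreToolUse": [
      {
        "matcher": "Bash",
        "hooks": [
          {
            "type": "http",
            "url": "https://hooks.example.com/pre-tool-use",
            "headers": {
              "Authorization": "Bearer $MY_TOKEN",
              "X-Debug": "$DEBUG_TOKEN"
            },
            "allowedEnvVars": ["MY_TOKEN", "DEBUG_TOKEN"]
          }
        ]
      }
    ]
  }
}
```

If no other settings file adds to the list, only `MY_TOKEN` appears in both lists, so it's the only variable this hook should be able to use.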

In the Agent SDK's `managedSettings` option, Claude Code ignores a non-empty list, so pass it in the SDK's [`settings` option](/docs/en/agent-sdk/typescript#options) instead. See [what an empty list does in parent settings](/docs/en/claude-apps-gateway#how-hook-and-skill-keys-in-parent-settings-take-effect).

### `workflowKeywordTriggerEnabled`

Choose whether typing the keyword `ultracode` in a prompt triggers a [dynamic workflow](/docs/en/workflows#ask-for-a-workflow-in-your-prompt). Set it to `false` to type the word without triggering one.

* **Scope**: [`Any file`](#scopes). Appears in `/config` as **Ultracode keyword trigger**.
* **Type**: Boolean
  * `true`: typing `ultracode` in a prompt triggers a dynamic workflow
  * `false`: you can type the word without triggering one
* **Default**: `true`

```json settings.json theme={null}
{
  "workflowKeywordTriggerEnabled": false
}
```

The `ultracode` effort setting, `/workflows`, and saved workflow commands are unaffected.

### `workflowSizeGuideline`

Set the [agent count Claude aims for](/docs/en/workflows#set-a-size-guideline) in the dynamic workflows it writes. Claude Code sends the value to Claude as advice, not an enforced cap: `"small"` asks for fewer than 5 agents, `"medium"` fewer than 10, and `"large"` fewer than 50. Choose `"small"` when you want to keep what a workflow spends low.

* **Scope**: [`Any file`](#scopes). A value in a settings file takes precedence over the **Dynamic workflow size** choice in `/config`, which Claude Code stores in `~/.claude.json`. Claude Code hides that row while a settings file sets the key.
* **Type**: string, one of:
  * `"unrestricted"`: no guideline, so Claude sizes the workflow to the task
  * `"small"`: Claude aims for fewer than 5 agents
  * `"medium"`: Claude aims for fewer than 10 agents
  * `"large"`: Claude aims for fewer than 50 agents
* **Default**: `"medium"`, or `"small"` when you're signed in on a Pro plan with Claude Code v2.1.271 or later

```json settings.json theme={null}
{
  "workflowSizeGuideline": "small"
}
```
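
A sketch that combines the workflow keys in your user settings, assuming no other source turns workflows off. It turns workflows on, asks for small ones, and stops the `ultracode` keyword from triggering them:

```json settings.json theme={null}
{
  "enableWorkflows": true,
  "workflowSizeGuideline": "small",
  "workflowKeywordTriggerEnabled": false
}
```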

## Plugins and skills

Enable plugins, register marketplaces, restrict which plugin sources an organization allows, and control which skills load. For installing and building plugins, see [Plugins](/docs/en/plugins/overview).

### `disableBundledSkills`

Turn off [bundled skills](/docs/en/skills#bundled-skills) and [bundled workflows](/docs/en/workflows#bundled-workflows). Built-in commands such as `/init` stay typable but are hidden from the model.

* **Scope**: [`Any file`](#scopes)
* **Type**: Boolean
  * `true`: Claude Code removes bundled skills and workflows and hides built-in commands such as `/init` from the model
  * `false`: bundled skills load
* **Default**: unset, so bundled skills load
* **Per-session overrides**: [`CLAUDE_CODE_DISABLE_BUNDLED_SKILLS`](/docs/en/env-vars) set to `1` turns bundled skills off for one session; whichever of the two turns them off, the other can't turn them back on

```json settings.json theme={null}
{
  "disableBundledSkills": true
}
```

Skills from installed plugins, `.claude/skills/`, and `.claude/commands/` are unaffected. `/doctor` stays typable like the built-in commands; to hide it, set [`DISABLE_DOCTOR_COMMAND`](/docs/en/env-vars) instead.

### `disableSkillShellExecution`

Turn off inline shell execution for `` !`...` `` and ` ```! ` blocks in [skills](/docs/en/skills) and custom commands from user, project, plugin, synced, or additional-directory sources. Claude Code replaces each command with `[shell command execution disabled by policy]` instead of running it.

* **Scope**: [`Any file`](#scopes). A `true` in managed settings can't be overridden by `false` elsewhere.
* **Type**: Boolean
  * `true`: Claude Code replaces each inline shell command with `[shell command execution disabled by policy]` instead of running it
  * `false`: inline shell can run
* **Default**: unset, so inline shell can run

```json settings.json theme={null}
{
  "disableSkillShellExecution": true
}
```

Bundled skills and skills deployed through managed settings are unaffected.

### `skillOverrides`

Hide or collapse a [skill](/docs/en/skills#override-skill-visibility-from-settings) without editing its `SKILL.md`. Claude Code applies the value under each skill's name to the skill list Claude sees and to your `/` autocomplete.

* **Scope**: [`Any file`](#scopes). The `/skills` menu writes to `.claude/settings.local.json`.
* **Type**: object mapping skill name to one of:
  * `"on"`: Claude sees the skill and you can type `/name`
  * `"name-only"`: Claude sees the skill by name without its description
  * `"user-invocable-only"`: Claude doesn't see the skill, but you can still type `/name`
  * `"off"`: Claude doesn't see the skill and `/name` is hidden from autocomplete
* **Default**: unset, so every skill is `"on"`

This example lists `legacy-context` to Claude by name only and hides `deploy` from Claude and from `/` autocomplete:

```json settings.json theme={null}
{
  "skillOverrides": {
    "legacy-context": "name-only",
    "deploy": "off"
  }
}
```

Overrides don't apply to skills from plugins installed from a marketplace, which you manage through `/plugin`.

In managed settings and files passed with `--settings`, a key on a bundled skill's alias, such as `checkup` for `/doctor`, also applies to the skill; see [how alias keys combine with keys on the skill's own name](/docs/en/skills#override-skill-visibility-from-settings).
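
As a sketch of an alias key, this managed entry names `checkup` and should apply to the skill behind `/doctor`. It assumes no other entry sets a value on the skill's own name:

```json managed-settings.json theme={null}
{
  "skillOverrides": {
    "checkup": "off"
  }
}
```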

### `syncClaudeAiSkills`

Turn off the download of the [skills enabled for your claude.ai account](/docs/en/skills#how-synced-skills-behave) in [terminal sessions where you sign in with that account](/docs/en/skills#where-synced-skills-load).

* **Scope**: [`User, local, or managed`](#scopes), and files passed with `--settings`.
* **Type**: Boolean
  * `false`: Claude Code stops downloading synced skills and can move the ones already downloaded to a [`.trash/` folder](/docs/en/claude-directory#cleaned-up-automatically)
  * `true`: the same as unset
* **Default**: unset, so sessions signed in with your claude.ai account sync your skills

This example stops terminal sessions from downloading the account's skills:

```json settings.json theme={null}
{
  "syncClaudeAiSkills": false
}
```

### `syncClaudeAiPlugins`

Turn off the download of the [plugins enabled for your claude.ai account](/docs/en/plugins/loading#synced-plugins) in terminal sessions where you sign in with that account. Claude Code downloads them into `~/.claude/plugins/synced/` and loads each one as `<name>@synced`. Requires Claude Code v2.1.273 or later.

* **Scope**: [`User, local, or managed`](#scopes), and files passed with `--settings`.
* **Type**: Boolean
  * `false`: Claude Code stops downloading synced plugins and stops loading the ones already in `~/.claude/plugins/synced/`. In user or managed settings, it also moves them to `~/.claude/plugins/.trash/`
  * `true`: the same as unset
* **Default**: unset, so sessions signed in with your claude.ai account sync your plugins

To turn off one synced plugin that your organization doesn't require, set `"<name>@synced": false` in [`enabledPlugins`](#enabledplugins).
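
For example, assuming your account syncs a hypothetical plugin named `code-formatter`, an entry like this turns off that plugin while the rest keep syncing:

```json settings.json theme={null}
{
  "enabledPlugins": {
    "code-formatter@synced": false
  }
}
```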

This example stops terminal sessions from downloading the account's plugins:

```json settings.json theme={null}
{
  "syncClaudeAiPlugins": false
}
```

### `allowedChannelPlugins`

Choose which [channel](/docs/en/channels) plugins can push messages into sessions in your organization. When you set it, Claude Code uses your list in place of the default Anthropic allowlist; each entry names a plugin and the marketplace it comes from.

* **Scope**: [`Managed`](#scopes)
* **Type**: array of objects, each with `marketplace` and `plugin` strings. An entry can instead be a `"plugin@marketplace"` string such as `"telegram@claude-plugins-official"`, which Claude Code treats as the equivalent object. The string form requires Claude Code v2.1.267 or later; earlier versions reject the whole `allowedChannelPlugins` value when it contains one
* **Default**: unset, so Claude Code uses the default Anthropic allowlist

This example turns channels on and allows only the Telegram plugin from the official Anthropic marketplace:

```json managed-settings.json theme={null}
{
  "channelsEnabled": true,
  "allowedChannelPlugins": [
    { "marketplace": "claude-plugins-official", "plugin": "telegram" }
  ]
}
```
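
The same allowlist can be sketched in the string form. This version assumes every machine runs Claude Code v2.1.267 or later; keep the object form if some clients are older, because they reject the whole value:

```json managed-settings.json theme={null}
{
  "channelsEnabled": true,
  "allowedChannelPlugins": ["telegram@claude-plugins-official"]
}
```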

An empty array blocks every channel plugin unless a user loads it with [`--dangerously-load-development-channels`](/docs/en/channels#restrict-which-channel-plugins-can-run).

This key takes effect only when [`channelsEnabled`](#channelsenabled) allows channels for the account. On Team and Enterprise plans, and on Console accounts with managed settings, that means setting `channelsEnabled` to `true`. See [Restrict which channel plugins can run](/docs/en/channels#restrict-which-channel-plugins-can-run).

### `blockedMarketplaces`

Block plugin marketplace sources for your organization. Claude Code checks the blocklist on marketplace add and on plugin install, update, refresh, and auto-update.

If you set this key in the [claude.ai admin console](/docs/en/server-managed-settings), claude.ai also applies it when anyone in your organization adds a marketplace from a git repository on claude.ai, as [How restrictions work](/docs/en/plugins/org#restrict-what-users-can-install) describes.

* **Scope**: [`Managed`](#scopes)
* **Type**: array of marketplace source objects, in the same forms as [`strictKnownMarketplaces`](#allowed-source-types)
* **Default**: unset, so no marketplace is blocked

This example blocks one GitHub repository as a marketplace source:

```json managed-settings.json theme={null}
{
  "blockedMarketplaces": [
    { "source": "github", "repo": "untrusted/plugins" }
  ]
}
```

To block every marketplace repository under one GitHub owner, use the [owner-wildcard form](#owner-wildcards) `"owner/*"` in a `github` entry. Requires Claude Code v2.1.223 or later.

To block [`@skills-dir` plugins](/docs/en/plugins/loading#plugins-shared-through-a-repository), add a `{ "source": "skills-dir" }` entry. These plugins load from `~/.claude/skills/` or a project's `.claude/skills/` directory.
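
A sketch that uses both entry types, with `untrusted` as a placeholder owner name, blocks every repository under that owner along with `@skills-dir` plugins:

```json managed-settings.json theme={null}
{
  "blockedMarketplaces": [
    { "source": "github", "repo": "untrusted/*" },
    { "source": "skills-dir" }
  ]
}
```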

### `channelsEnabled`

Allow [channels](/docs/en/channels) for your organization. On claude.ai Team and Enterprise plans, Claude Code blocks channels until you set this to `true`. For [Anthropic Console](/docs/en/authentication#claude-console-authentication) accounts that authenticate with an API key, channels are allowed by default. If your organization deploys managed settings, Claude Code blocks channels on those accounts too until you set this key to `true`.

* **Scope**: [`Managed`](#scopes)
* **Type**: Boolean
  * `true`: Claude Code allows channels for your organization
  * `false`: the same as unset; whether channels are blocked depends on your plan, as described under **Default**
* **Default**: unset; channels are blocked on Team and Enterprise plans and on Console accounts with managed settings, and allowed on Pro, Max, and Ultra plans and on Console accounts without managed settings

```json managed-settings.json theme={null}
{
  "channelsEnabled": true
}
```

To restrict which plugins can register as channels once they're enabled, set [`allowedChannelPlugins`](#allowedchannelplugins). See [Enterprise controls](/docs/en/channels#enterprise-controls).

### `disableCommandPluginSources`

Block the [`command` plugin source](/docs/en/plugins/marketplace-reference#command-plugin-source), which installs a plugin by running a marketplace-declared command on the user's machine. Requires Claude Code v2.1.229 or later.

When this key blocks command sources, it also blocks a marketplace's [`headersHelper` command](/docs/en/plugins/host-marketplace#authenticate-archive-downloads), unless managed settings declare that marketplace. Blocking the `headersHelper` command requires Claude Code v2.1.238 or later.

* **Scope**: [`Managed`](#scopes)
* **Type**: Boolean
  * `true`: Claude Code doesn't run the marketplace-declared command, doesn't install or update command-sourced plugins, and stops loading installed ones in terminal sessions
  * `false`: Claude Code explicitly allows command-sourced plugins
* **Default**: unset, so Claude Code follows [`allowManagedHooksOnly`](#allowmanagedhooksonly): an organization that restricts hook execution to managed settings gets command sources disabled too. Passing [`disableAllHooks: true`](#disableallhooks) in the Agent SDK's `managedSettings` option doesn't by itself disable command sources.

```json managed-settings.json theme={null}
{
  "disableCommandPluginSources": true
}
```

### `pluginSuggestionMarketplaces`

Name the marketplaces whose plugins can appear as contextual install suggestions, in spinner tips and pinned at the top of the `/plugin` **Discover** tab. Suggestions come from each plugin's `relevance` declaration in its marketplace entry. Built-in tips for Anthropic's plugins can appear with any value of this key.

* **Scope**: [`Managed`](#scopes)
* **Type**: array of marketplace names
* **Default**: unset, so no marketplace-declared suggestions surface

```json managed-settings.json theme={null}
{
  "pluginSuggestionMarketplaces": ["acme-corp-plugins"]
}
```

A name in the list takes effect only when both of these are true:

* The marketplace is registered on the machine.
* The same managed settings declare the source it's registered from, in the [`extraKnownMarketplaces`](#extraknownmarketplaces) entry for that name or in [`strictKnownMarketplaces`](#strictknownmarketplaces). For the official marketplace, you can skip the declaration.
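
One way to meet both conditions is to declare the marketplace in the same file, as in this sketch. The `acme-corp/plugins` repository is a placeholder, and the example assumes the marketplace isn't already registered on the machine from a different source:

```json managed-settings.json theme={null}
{
  "pluginSuggestionMarketplaces": ["acme-corp-plugins"],
  "extraKnownMarketplaces": {
    "acme-corp-plugins": {
      "source": { "source": "github", "repo": "acme-corp/plugins" }
    }
  }
}
```

The `extraKnownMarketplaces` entry both registers the marketplace and declares its source, so the name in the suggestion list has to match the entry's key.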

See [Suggest plugins by context](/docs/en/plugins/relevance).

### `pluginTrustMessage`

Add your organization's own text to the plugin trust warning in the `/plugin` details pane, for example to confirm that plugins from your internal marketplace are vetted. On v2.1.339 or later, users who [type `/plugin install`](/docs/en/plugins/install#install-a-plugin) with `name@marketplace` or a [git address](/docs/en/plugins/install#install-from-a-git-address) see your text after the install succeeds.

* **Scope**: [`Managed`](#scopes)
* **Type**: string
* **Default**: unset, so Claude Code shows the standard warning alone

```json managed-settings.json theme={null}
{
  "pluginTrustMessage": "All plugins from our marketplace are approved by IT"
}
```

### `strictKnownMarketplaces`

Restrict which plugin marketplace sources users in your organization can add and install plugins from. Claude Code enforces the allowlist on marketplace add and on plugin install, update, refresh, and auto-update.

If you set this key in the [claude.ai admin console](/docs/en/server-managed-settings), claude.ai also applies it when anyone in your organization adds a marketplace from a git repository on claude.ai, as [How restrictions work](/docs/en/plugins/org#restrict-what-users-can-install) describes.

* **Scope**: [`Managed`](#scopes)
* **Type**: array of marketplace source objects; see [Allowed source types](#allowed-source-types)
* **Default**: unset, so users can add any marketplace. An empty array is a complete lockdown that blocks every marketplace source, including the official Anthropic marketplace

This example allows two GitHub repositories (one of them pinned to the `v2.0` ref) and one hosted `marketplace.json` URL:

```json managed-settings.json theme={null}
{
  "strictKnownMarketplaces": [
    { "source": "github", "repo": "acme-corp/approved-plugins" },
    { "source": "github", "repo": "acme-corp/security-tools", "ref": "v2.0" },
    { "source": "url", "url": "https://plugins.example.com/marketplace.json" }
  ]
}
```
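
A complete lockdown can be sketched as an empty array. This differs from leaving the key unset, which allows every marketplace:

```json managed-settings.json theme={null}
{
  "strictKnownMarketplaces": []
}
```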

You can also write this key as `allowedMarketplaces`; [Marketplace key aliases](#marketplace-key-aliases) describes how Claude Code treats the alias and which version accepts it. This key is a policy gate: it controls what users may add but registers nothing. To restrict and pre-register in one file, see [Combine with `extraKnownMarketplaces`](#combine-with-extraknownmarketplaces). For the user-facing view, see [Managed marketplace restrictions](/docs/en/plugins/org#restrict-what-users-can-install).

#### Allowed source types

The table below shows an example allowlist entry for each source type and the fields that type accepts. Most types match exactly; `hostPattern` and `pathPattern` match by regex, and `github` entries can use an [owner wildcard](#owner-wildcards).

| Source | Example entry | Fields |
| :- | :- | :- |
| `github` | `{ "source": "github", "repo": "acme-corp/plugins", "ref": "main", "path": ".claude-plugin/marketplace.json" }` | `repo` required; `ref` is a branch, tag, or commit SHA; `path` is the [marketplace file's path](/docs/en/plugins/marketplace-reference#fields-by-type) in the repository |
| `git` | `{ "source": "git", "url": "https://gitlab.example.com/tools/plugins.git", "ref": "production" }` | `url` required; `ref` and `path` as for `github` |
| `url` | `{ "source": "url", "url": "https://plugins.example.com/marketplace.json" }` | `url` required. For authenticated access, set the `headers` field in the marketplace's `source` object under [`extraKnownMarketplaces`](#extraknownmarketplaces) |
| `file` | `{ "source": "file", "path": "/opt/acme-corp/plugins/marketplace.json" }` | `path` required, the absolute path to a `marketplace.json` file |
| `directory` | `{ "source": "directory", "path": "/opt/acme-corp/approved-marketplaces" }` | `path` required, the absolute path to a directory containing `.claude-plugin/marketplace.json` |
| `hostPattern` | `{ "source": "hostPattern", "hostPattern": "^github\\.example\\.com$" }` | `hostPattern` required, a regex matched anywhere in the marketplace host; anchor it with `^` and `$` to match the whole host |
| `pathPattern` | `{ "source": "pathPattern", "pathPattern": "^/opt/approved/" }` | `pathPattern` required, a regex matched anywhere in the `path` of `file` and `directory` sources; start it with `^` to pin a prefix |
| `skills-dir` | `{ "source": "skills-dir" }` | No fields |

Some source types carry rules beyond the table:

* **`url`**: a URL marketplace downloads only the `marketplace.json` file. Claude Code doesn't fetch plugin files by relative path from that server, so the marketplace's plugins must use a [plugin source](/docs/en/plugins/marketplace-reference#plugin-sources) other than a relative path, such as an archive URL, which can be on the same host. For plugins with relative paths, use a Git-based marketplace instead. See [Plugins with relative paths fail in URL-based marketplaces](/docs/en/plugins/troubleshooting#plugins-with-relative-paths-fail-in-url-based-marketplaces).
* **`hostPattern`**: use it to allow every marketplace on an internal GitHub Enterprise or GitLab server without listing each repository. Claude Code matches `github` sources against `github.com`, takes the hostname from `url` sources, and takes it from `git` sources depending on the [git URL](https://git-scm.com/docs/git-clone#_git_urls)'s form:

  * A URL with a scheme, such as `https://` or `ssh://`: the hostname in the URL.
  * An SSH address without a scheme, in git's `user@host:path` form, such as `git@git.example.com:tools/plugins.git`: the host between `@` and `:`, which is the host git connects to.
  * Any other form without a scheme: no host, so no `strictKnownMarketplaces` `hostPattern` entry matches it. For a `blockedMarketplaces` `hostPattern`, Claude Code takes a host from a wider set of forms, so a blocklist entry can still match such a form. Before v2.1.234, a `strictKnownMarketplaces` `hostPattern` also matched some forms that git doesn't treat as SSH addresses.

  `file` and `directory` sources have no host and never match a `hostPattern` entry.
* **`pathPattern`**: use it to allow filesystem marketplaces alongside `hostPattern` entries for network sources. A pattern such as `"^/opt/approved/"` matches paths that start with `/opt/approved/`.
* **`skills-dir`**: any allowlist, even an empty one, stops Claude Code from loading [`@skills-dir` plugins](/docs/en/plugins/loading#plugins-shared-through-a-repository) from both `~/.claude/skills/` and a project's `.claude/skills/`. To keep loading them, add the `{ "source": "skills-dir" }` entry and leave [`strictPluginOnlyCustomization`](#strictpluginonlycustomization) unset. The entry has no meaning outside this key and `blockedMarketplaces`.
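
These rules can be combined in one allowlist. This sketch allows every marketplace on one internal host and under one local directory, and keeps `@skills-dir` plugins loading. The host and path are placeholders, and the example assumes `strictPluginOnlyCustomization` is unset:

```json managed-settings.json theme={null}
{
  "strictKnownMarketplaces": [
    { "source": "hostPattern", "hostPattern": "^github\\.example\\.com$" },
    { "source": "pathPattern", "pathPattern": "^/opt/approved/" },
    { "source": "skills-dir" }
  ]
}
```

Each regex backslash is doubled because JSON strings escape it. Without the `$` anchor, the host pattern would also match a longer host such as `github.example.com.attacker.test`.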

#### Owner wildcards

A `github` entry whose `repo` value is `"<owner>/*"` matches every repository under that GitHub owner.

Owner wildcards work only in `strictKnownMarketplaces` and `blockedMarketplaces`, on Claude Code v2.1.223 or later.

This entry allows any marketplace repository in the `acme-corp` organization:

```json managed-settings.json theme={null}
{
  "strictKnownMarketplaces": [
    { "source": "github", "repo": "acme-corp/*" }
  ]
}
```

Only the whole repository-name position can be a wildcard. Claude Code ignores entries such as `*`, `*/plugins`, or `acme-corp/tools-*` as invalid, so they match no repository.

The matching rules differ between the two settings:

| Rule | `strictKnownMarketplaces` | `blockedMarketplaces` |
| - | - | - |
| Matching source spellings | `owner/repo` form only. A git URL that clones the same repository doesn't match | Any spelling, including git URLs that resolve to the same github.com repository |
| Owner case | Case-sensitive | Case-insensitive |
| `ref` | Follows the exact-entry rules: an entry with a `ref` matches only sources with that exact ref, and an entry without one matches only sources that don't specify a ref | An entry without a `ref` blocks all refs of the repositories it matches |
| `path` | Looser than the exact-entry rules: an entry with a `path` requires that exact value, while an entry without one matches any path inside the repository | An entry without a `path` blocks all paths of the repositories it matches |
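
Because an allowlist wildcard without a `ref` matches only sources that don't specify one, allowing pinned sources takes a second entry. This sketch assumes your users pin to a hypothetical `stable` branch:

```json managed-settings.json theme={null}
{
  "strictKnownMarketplaces": [
    { "source": "github", "repo": "acme-corp/*" },
    { "source": "github", "repo": "acme-corp/*", "ref": "stable" }
  ]
}
```

In `blockedMarketplaces`, the first entry alone would cover every ref.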

#### Exact matching

For every source type except owner-wildcard `github` entries and the regex-matched `hostPattern` and `pathPattern` entries, Claude Code allows a user's addition only when the marketplace source matches an entry exactly. For the git-based sources `github` and `git`, exact matching includes the optional fields:

* The `repo` or `url` must match exactly
* The `ref` field must match exactly, or both must be undefined
* The `path` field must match exactly, or both must be undefined

For example, Claude Code treats each pair below as two different sources:

* `{ "source": "github", "repo": "acme-corp/plugins" }` and `{ "source": "github", "repo": "acme-corp/plugins", "ref": "main" }`
* `{ "source": "github", "repo": "acme-corp/plugins", "path": ".claude-plugin/marketplace.json" }` and `{ "source": "github", "repo": "acme-corp/plugins" }`
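
To accept every spelling in those pairs, an allowlist would list each one separately, as in this sketch with the same placeholder repository:

```json managed-settings.json theme={null}
{
  "strictKnownMarketplaces": [
    { "source": "github", "repo": "acme-corp/plugins" },
    { "source": "github", "repo": "acme-corp/plugins", "ref": "main" },
    { "source": "github", "repo": "acme-corp/plugins", "path": ".claude-plugin/marketplace.json" }
  ]
}
```

A source that sets both `ref` and `path` matches none of these entries, so it would need an entry of its own.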

#### Allow only the official marketplace

To allow the official Anthropic marketplace and nothing else, list its repository:

```json managed-settings.json theme={null}
{
  "strictKnownMarketplaces": [
    { "source": "github", "repo": "anthropics/claude-plugins-official" }
  ]
}
```

With this entry, Claude Code keeps an already-registered official marketplace available and, on a fresh machine, registers the marketplace automatically the first time you start an interactive terminal session. Automatic registration most commonly misses:

* Non-interactive environments that run before the machine's first interactive terminal session.
* Machines where Claude Code has only run through the VS Code extension.
* Machines where Claude Code already ran an interactive terminal session under a policy that blocked the marketplace, such as the empty-array lockdown. Claude Code records the blocked attempt and doesn't retry after the policy changes.

On these machines, add the marketplace to [`extraKnownMarketplaces`](#extraknownmarketplaces) in the same `managed-settings.json` so Claude Code registers it automatically, or run `claude plugin marketplace add anthropics/claude-plugins-official`.
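
A minimal sketch of that file registers the repository under the official marketplace's name, `claude-plugins-official`, and assumes you allow no other marketplace:

```json managed-settings.json theme={null}
{
  "strictKnownMarketplaces": [
    { "source": "github", "repo": "anthropics/claude-plugins-official" }
  ],
  "extraKnownMarketplaces": {
    "claude-plugins-official": {
      "source": { "source": "github", "repo": "anthropics/claude-plugins-official" }
    }
  }
}
```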

#### Combine with `extraKnownMarketplaces`

The two keys do different jobs. This table compares them:

| Aspect | `strictKnownMarketplaces` | `extraKnownMarketplaces` |
| - | - | - |
| Purpose | Organizational policy enforcement | Team convenience |
| Settings file | Managed settings only | Any settings file |
| Behavior | Blocks non-allowlisted additions | Registers missing marketplaces |
| When enforced | Before network and filesystem operations | Immediately from user or managed settings; after the workspace trust dialog for a repository's files |
| Can be overridden | No, highest precedence | Yes, by higher-precedence settings |
| Source format | Direct source object | Named marketplace with a nested `source` object |

To both restrict and pre-register a marketplace for all users, set both in `managed-settings.json`:

```json managed-settings.json theme={null}
{
  "strictKnownMarketplaces": [
    { "source": "github", "repo": "acme-corp/plugins" }
  ],
  "extraKnownMarketplaces": {
    "acme-tools": {
      "source": { "source": "github", "repo": "acme-corp/plugins" }
    }
  }
}
```

With only `strictKnownMarketplaces` set, users can still add an allowed marketplace themselves with `/plugin marketplace add`. The official Anthropic marketplace is the only one Claude Code registers automatically, and only when the allowlist allows it. [Allow only the official marketplace](#allow-only-the-official-marketplace) lists the machines it misses.

### `strictPluginOnlyCustomization`

Block skills, agents, hooks, and MCP servers from user and project sources. Combine it with [`strictKnownMarketplaces`](#strictknownmarketplaces) to choose which marketplaces users can install plugins from. Add [`disableSideloadFlags`](#disablesideloadflags) to reject the CLI flags that sideload plugins, agents, and MCP servers for a single run.

* **Scope**: [`Managed`](#scopes)
* **Type**: `true` to lock all four surfaces, or an array naming the ones to lock, from `"skills"`, `"agents"`, `"hooks"`, and `"mcp"`
* **Default**: unset, so nothing is locked

This example locks skills and hooks and leaves agents and MCP servers unlocked:

```json managed-settings.json theme={null}
{
  "strictPluginOnlyCustomization": ["skills", "hooks"]
}
```
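
A stricter sketch locks all four surfaces, limits installs to one marketplace, and rejects the sideload flags. The repository is a placeholder, and the example assumes `disableSideloadFlags` takes a Boolean; check its entry for the exact type:

```json managed-settings.json theme={null}
{
  "strictPluginOnlyCustomization": true,
  "strictKnownMarketplaces": [
    { "source": "github", "repo": "acme-corp/approved-plugins" }
  ],
  "disableSideloadFlags": true
}
```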

If you lock any surface, Claude Code also stops loading [skills-directory plugins](/docs/en/plugins/loading#skills-directory-plugins-blocked-by-managed-settings), the plugin folders that users keep under `~/.claude/skills/` or `.claude/skills/`.

The four sub-key entries below list what else each surface blocks and what still loads. Claude Code ignores surface names it doesn't recognize rather than failing the settings file, so you can add new surface names before every client has updated.

### `strictPluginOnlyCustomization.skills`

Lock the `skills` surface. Claude Code stops loading skills from `~/.claude/skills/` and `.claude/skills/`, custom commands from `~/.claude/commands/` and `.claude/commands/`, and skills and commands under `--add-dir` directories. It keeps loading bundled skills, skills in the managed policy directory, and skills from plugins other than [skills-directory plugins](/docs/en/plugins/loading#skills-directory-plugins-blocked-by-managed-settings).

The lock also blocks [skills from MCP servers](/docs/en/mcp#use-skills-from-mcp-servers) that users, projects, and `--mcp-config` add. Skills from claude.ai connectors still load.

* **Scope**: [`Managed`](#scopes)
* **Type**: the string `"skills"` in the [`strictPluginOnlyCustomization`](#strictpluginonlycustomization) array
* **Default**: not locked

```json managed-settings.json theme={null}
{
  "strictPluginOnlyCustomization": ["skills"]
}
```

### `strictPluginOnlyCustomization.agents`

Lock the `agents` surface. Claude Code stops loading agents from `~/.claude/agents/`, `.claude/agents/`, and `--add-dir` directories. It keeps loading built-in agents, agents in the managed policy directory, and agents from plugins other than [skills-directory plugins](/docs/en/plugins/loading#skills-directory-plugins-blocked-by-managed-settings).

* **Scope**: [`Managed`](#scopes)
* **Type**: the string `"agents"` in the [`strictPluginOnlyCustomization`](#strictpluginonlycustomization) array
* **Default**: not locked

```json managed-settings.json theme={null}
{
  "strictPluginOnlyCustomization": ["agents"]
}
```

### `strictPluginOnlyCustomization.hooks`

Lock the `hooks` surface:

* **Stops running**:
  * Hooks from user, project, and local `settings.json`
  * Frontmatter hooks in personal and project skills, custom commands, and agents, and in those under `--add-dir` directories
* **Keeps running**: hooks in managed settings, and hooks from plugins other than [skills-directory plugins](/docs/en/plugins/loading#skills-directory-plugins-blocked-by-managed-settings)

Skills, custom commands, and agents whose frontmatter hooks stop running still load while their own surface isn't locked.

A personal or project [skill](/docs/en/skills#where-skills-live) that declares `hooks` in its frontmatter also loses its [`allowed-tools`](/docs/en/skills#pre-approve-tools-for-a-skill) pre-approval, so your users get permission prompts for the tools that field lists. When such a skill runs in a subagent through [`context: fork`](/docs/en/skills#run-skills-in-a-subagent), it keeps the pre-approval. A skill that declares no `hooks` keeps its pre-approval too.

* **Scope**: [`Managed`](#scopes)
* **Type**: the string `"hooks"` in the [`strictPluginOnlyCustomization`](#strictpluginonlycustomization) array
* **Default**: not locked

```json managed-settings.json theme={null}
{
  "strictPluginOnlyCustomization": ["hooks"]
}
```

### `strictPluginOnlyCustomization.mcp`

Lock the `mcp` surface. Claude Code stops loading MCP servers from `~/.claude.json` and `.mcp.json`. It keeps loading these servers:

* Servers from [`managedMcpServers`](#managedmcpservers)
* claude.ai connectors
* `--mcp-config` servers
* Servers from plugins other than [skills-directory plugins](/docs/en/plugins/loading#skills-directory-plugins-blocked-by-managed-settings)

If you also deploy `managed-mcp.json`, its [exclusive control](/docs/en/managed-mcp#exclusive-control-with-managed-mcp-json) decides which servers load.

* **Scope**: [`Managed`](#scopes)
* **Type**: the string `"mcp"` in the [`strictPluginOnlyCustomization`](#strictpluginonlycustomization) array
* **Default**: not locked

```json managed-settings.json theme={null}
{
  "strictPluginOnlyCustomization": ["mcp"]
}
```

### `enabledPlugins`

Turn individual [plugins](/docs/en/plugins/overview) on or off, keyed by `plugin-name@marketplace-name`.

A marketplace plugin with no entry at any scope stays off, and when you install one, Claude Code writes its entry from [`defaultEnabled`](/docs/en/plugins/manifest-reference#defaultenabled). For a plugin loaded another way, such as with `--plugin-dir`, see [how each plugin origin turns on or off](/docs/en/plugins/loading#find-where-a-plugin-came-from). When you enable or disable a plugin with `/plugin` or `claude plugin enable`, Claude Code writes this key for you.

* **Scope**: [`Any file`](#scopes)
* **Type**: object mapping `plugin-name@marketplace-name` to a Boolean
* **Default**: unset

This example enables two plugins from the `team-tools` marketplace and disables one from `personal`:

```json settings.json theme={null}
{
  "enabledPlugins": {
    "code-formatter@team-tools": true,
    "deployment-tools@team-tools": true,
    "experimental-features@personal": false
  }
}
```

Each scope serves a different purpose:

* **User settings**: your personal plugin preferences
* **Project settings**: plugins turned on for everyone in the repository. This doesn't install them, so each user [installs them](/docs/en/plugins/org#require-plugins-per-repository).
* **Local settings**: per-machine overrides, gitignored when Claude Code saves a setting there
* **Managed settings**: organization-wide policy. A plugin set to `false` here is blocked from installation at every scope and hidden from the marketplace

To opt out of a plugin, check which settings enable it:

* **Project settings**: set the plugin to `false` in `.claude/settings.local.json`. Project settings take precedence over a `false` in user settings.
* **Managed settings**: the plugin stays on, because managed settings override local settings.
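
For example, assuming the repository's project settings enable `deployment-tools@team-tools` and managed settings don't mention it, a local entry like this turns it off on your machine only:

```json settings.local.json theme={null}
{
  "enabledPlugins": {
    "deployment-tools@team-tools": false
  }
}
```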

### `extraKnownMarketplaces`

Register additional plugin marketplaces by name, so that people who open the repository, or everyone your managed settings reach, get the marketplace without adding it themselves. Claude Code registers each marketplace it doesn't already know. When [`enabledPlugins`](#enabledplugins) names a plugin from one of these marketplaces, whether that plugin installs depends on its source and on which file enables it; [Enabled in project settings but not installed](/docs/en/plugins/loading#enabled-in-project-settings-but-not-installed) has the rules.

* **Scope**: [`Any file`](#scopes). Claude Code honors entries in a repository's `.claude/settings.json` or `.claude/settings.local.json` only after you accept the workspace trust dialog for that folder; in a folder you haven't trusted, including a `-p` run there, it ignores them without a message.
* **Type**: object mapping a marketplace name to an object with a `source` object and an optional `autoUpdate` Boolean
* **Default**: unset

This example registers a GitHub marketplace and a marketplace from a self-hosted git URL:

```json settings.json theme={null}
{
  "extraKnownMarketplaces": {
    "acme-tools": {
      "source": {
        "source": "github",
        "repo": "acme-corp/claude-plugins"
      }
    },
    "security-plugins": {
      "source": {
        "source": "git",
        "url": "https://git.example.com/security/plugins.git"
      }
    }
  }
}
```

[What runs before you trust a folder](/docs/en/permissions#what-runs-before-you-trust-a-folder) compares the trust gate with the other content a repository can supply. You can also write this key as `additionalMarketplaces`; see [Marketplace key aliases](#marketplace-key-aliases).

Set `"autoUpdate": true` alongside `source` to include that marketplace and its installed plugins in [background auto-update](/docs/en/plugins/loading#when-auto-update-runs). When omitted, `claude-plugins-official` and most other official Anthropic marketplaces default to `true`, and third-party marketplaces default to `false`. See [Configure auto-updates](/docs/en/plugins/install#keep-plugins-updated).
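
This sketch opts the placeholder `acme-tools` marketplace into auto-update. The field sits next to the outer `source` object, not inside it:

```json settings.json theme={null}
{
  "extraKnownMarketplaces": {
    "acme-tools": {
      "source": { "source": "github", "repo": "acme-corp/claude-plugins" },
      "autoUpdate": true
    }
  }
}
```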

When more than one settings file defines a marketplace entry under the same name, Claude Code uses the whole entry from the [highest-precedence file](/docs/en/settings#settings-precedence). That entry replaces the lower-precedence entry and inherits none of its fields, so a redefinition can't combine one file's `source.headers` credential with a URL another file controls. Before v2.1.228, Claude Code merged same-name entries field by field, so an entry in a higher-precedence file could inherit fields it didn't set, including another file's `headers`.
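
As a sketch of that rule, suppose user settings and a trusted repository's project settings both define a hypothetical `internal` marketplace. The URLs and token are placeholders, and the example assumes `headers` maps header names to string values:

```json ~/.claude/settings.json theme={null}
{
  "extraKnownMarketplaces": {
    "internal": {
      "source": {
        "source": "url",
        "url": "https://plugins.example.com/marketplace.json",
        "headers": { "Authorization": "Bearer EXAMPLE_TOKEN" }
      }
    }
  }
}
```

```json .claude/settings.json theme={null}
{
  "extraKnownMarketplaces": {
    "internal": {
      "source": {
        "source": "url",
        "url": "https://other.example.com/marketplace.json"
      }
    }
  }
}
```

On v2.1.228 or later, the project entry should win as written, so the `Authorization` header from user settings isn't attached to the `other.example.com` URL.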

#### Marketplace source types

The `source` object in an `extraKnownMarketplaces` entry takes one of these forms:

* **`github`**: a GitHub repository, with `repo`
* **`git`**: a git repository, with `url`
* **`url`**: a direct URL to a `marketplace.json` file, with `url` and optional `headers` and `headersHelper` for [authenticated access](/docs/en/plugins/host-marketplace#authenticate-archive-downloads). `headersHelper` names a command that prints headers whose values are too short-lived to list in `headers`, and requires Claude Code v2.1.238 or later
* **`file`**: a local path to a `marketplace.json` file, with `path`
* **`directory`**: a local filesystem path, with `path`. Use it for development, or for a marketplace your organization [deploys to each machine](/docs/en/plugins/mods/admin#install-your-organizations-mods)
* **`settings`**: an [inline marketplace](#declare-a-marketplace-inline) in the settings file, with `name` and `plugins`

The `git` source type works with any git hosting service, including self-hosted GitLab and Bitbucket. See [Private repositories](/docs/en/plugins/host-marketplace#grant-access-to-a-private-marketplace) for setup details and [Fields by type](/docs/en/plugins/marketplace-reference#fields-by-type) for more `source` fields.
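
This sketch registers a `url` source that gets short-lived headers from a command, and a `file` source. The marketplace names, URL, and paths are hypothetical placeholders, and it assumes `headersHelper` takes the command as a single string:

```json settings.json theme={null}
{
  "extraKnownMarketplaces": {
    "example-hosted": {
      "source": {
        "source": "url",
        "url": "https://plugins.example.com/marketplace.json",
        "headersHelper": "/opt/example/bin/print-headers"
      }
    },
    "example-local": {
      "source": {
        "source": "file",
        "path": "/opt/example/marketplace.json"
      }
    }
  }
}
```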

#### Declare a marketplace inline

To declare a marketplace without a hosted repository, use a `settings` source whose `name` matches the marketplace key. Its plugins must reference external sources such as GitHub or npm. You still enable each plugin separately in `enabledPlugins`.

This example declares one plugin inline:

```json settings.json theme={null}
{
  "extraKnownMarketplaces": {
    "team-tools": {
      "source": {
        "source": "settings",
        "name": "team-tools",
        "plugins": [
          {
            "name": "code-formatter",
            "source": {
              "source": "github",
              "repo": "acme-corp/code-formatter"
            }
          }
        ]
      }
    }
  }
}
```
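
Declaring the plugin doesn't enable it. A minimal sketch of the matching `enabledPlugins` entry, assuming the `plugin-name@marketplace-name` ID form and the names from the inline marketplace:

```json settings.json theme={null}
{
  "enabledPlugins": {
    "code-formatter@team-tools": true
  }
}
```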

If an inline plugin has an [`archive` source](/docs/en/plugins/marketplace-reference#archive-plugin-source), you can [authenticate its download](/docs/en/plugins/host-marketplace#authenticate-archive-downloads). On the plugin's entry, set `headers` for fixed values, or `headersHelper` for a command that prints short-lived ones. Both fields require Claude Code v2.1.238 or later.

If the plugin's entry is in project, local, or `--add-dir` settings, Claude Code removes request-routing and client-identity headers, such as `Host`, from the ones you set. See also [when Claude Code skips the command](/docs/en/plugins/host-marketplace#when-claude-code-skips-a-headershelper-command-or-drops-its-output).

#### Marketplace key aliases

On Claude Code v2.1.232 or later, you can write `extraKnownMarketplaces` as `additionalMarketplaces` and `strictKnownMarketplaces` as `allowedMarketplaces`. Claude Code treats each alias as follows:

* Earlier versions ignore the alias, so keep the canonical spelling in a file that older versions also read, such as a managed settings file for a fleet with mixed Claude Code versions.
* In any settings file that accepts the canonical key, Claude Code reads the alias exactly as it reads the canonical key.
* Claude Code may rewrite `additionalMarketplaces` to `extraKnownMarketplaces` when it updates the file.
* If you set both spellings in one file, Claude Code uses the canonical value and ignores the alias.
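
This sketch registers a marketplace with the alias spelling, assuming every Claude Code version that reads the file is v2.1.232 or later. The marketplace name and repository are hypothetical placeholders:

```json settings.json theme={null}
{
  "additionalMarketplaces": {
    "example-tools": {
      "source": {
        "source": "github",
        "repo": "acme-corp/example-plugins"
      }
    }
  }
}
```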

### `pluginConfigs`

Store the non-sensitive answers you give in a plugin's [`userConfig`](/docs/en/plugins/manifest-reference#user-configuration) configuration dialog, keyed by plugin ID. Claude Code writes this key to your user settings when you fill in the dialog, so you don't need to edit it by hand. Claude Code stores sensitive options in the macOS Keychain instead. It uses `~/.claude/.credentials.json` when the Keychain rejects the write, and on platforms without a supported keychain.

* **Scope**: [`User or managed`](#scopes)
* **Type**: object keyed by plugin ID. Each value has an `options` field that maps each option name to a string, number, Boolean, or array of strings, and an optional `mcpServers` field that holds per-server user configuration values in the same shape
* **Default**: unset

This example stores the `api_endpoint` option for the `deployer` plugin from `acme-tools`:

```json settings.json theme={null}
{
  "pluginConfigs": {
    "deployer@acme-tools": {
      "options": {
        "api_endpoint": "https://api.example.com"
      }
    }
  }
}
```

Built-in plugins store their options under the same key with an `@builtin` suffix. For example, the [**Project instructions**](/docs/en/memory#choose-which-instruction-files-load) setting that controls whether Claude Code reads `AGENTS.md` files is `pluginConfigs["cc-plugin-agents-md@builtin"].options.instructionFiles`. Before v2.1.285, the plugin's ID was `agents-md@builtin`. Later versions read an entry under either ID.

Claude Code ignores project and local entries because it substitutes these values into plugin hook, MCP, and LSP configurations, and a cloned repository must not be able to supply them.

### `prependPlugins`

List the managed plugins whose [mods](/docs/en/plugins/mods/overview) run before every mod a user installs, in the listed order. When you set this key in managed settings, include `sec-default@builtin` in the list to keep the built-in guard. In managed settings, Claude Code skips an ID whose plugin doesn't count as your organization's. See [Install your organization's mods and set the order](/docs/en/plugins/mods/admin#install-your-organizations-mods) for those conditions and for how the two ordering keys work together.

* **Scope**: [`User or managed`](#scopes). Claude Code reads the key from managed settings. It reads the key from user settings only on a machine with no managed settings or `managed-mcp.json` file, in a session whose credential isn't a Team or Enterprise `/login`. It ignores the key in project and local settings and in a `--settings` file.
* **Type**: array of `plugin-name@marketplace-name` strings
* **Default**: unset

```json managed-settings.json theme={null}
{
  "extraKnownMarketplaces": {
    "acme-tools": {
      "source": { "source": "directory", "path": "/opt/acme/claude-plugins" }
    }
  },
  "enabledPlugins": { "acme-guard@acme-tools": true },
  "prependPlugins": ["acme-guard@acme-tools", "sec-default@builtin"]
}
```

### `appendPlugins`

List the managed plugins whose [mods](/docs/en/plugins/mods/overview) run after every mod a user installs, in the listed order. An ID listed in both `prependPlugins` and `appendPlugins` is prepended. In managed settings, Claude Code skips an ID whose plugin doesn't [count as your organization's](/docs/en/plugins/mods/admin#install-your-organizations-mods).

* **Scope**: [`User or managed`](#scopes). Claude Code reads the key from managed settings. It reads the key from user settings only on a machine with no managed settings or `managed-mcp.json` file, in a session whose credential isn't a Team or Enterprise `/login`. It ignores the key in project and local settings and in a `--settings` file.
* **Type**: array of `plugin-name@marketplace-name` strings
* **Default**: unset

```json managed-settings.json theme={null}
{
  "extraKnownMarketplaces": {
    "acme-tools": {
      "source": { "source": "directory", "path": "/opt/acme/claude-plugins" }
    }
  },
  "enabledPlugins": { "acme-audit@acme-tools": true },
  "appendPlugins": ["acme-audit@acme-tools"]
}
```
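
This sketch combines both ordering keys, reusing the `acme-tools` names from these examples and assuming both plugins count as your organization's:

```json managed-settings.json theme={null}
{
  "extraKnownMarketplaces": {
    "acme-tools": {
      "source": { "source": "directory", "path": "/opt/acme/claude-plugins" }
    }
  },
  "enabledPlugins": {
    "acme-guard@acme-tools": true,
    "acme-audit@acme-tools": true
  },
  "prependPlugins": ["acme-guard@acme-tools", "sec-default@builtin"],
  "appendPlugins": ["acme-audit@acme-tools"]
}
```

With these settings, mods should run in this order: `acme-guard`, `sec-default`, the mods a user installs, then `acme-audit`.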

## MCP

Control which MCP servers Claude Code connects to and which an organization allows. See [Connect to external tools with MCP](/docs/en/mcp) and [Managed MCP configuration](/docs/en/managed-mcp).

### `allowAllClaudeAiMcps`

Load the [claude.ai connectors](/docs/en/mcp#use-mcp-servers-from-claude-ai) that Claude Code fetches itself, even when a `managed-mcp.json` is deployed. Without this key, `managed-mcp.json` takes exclusive control of MCP servers and suppresses those connectors.

* **Scope**: [`Managed`](#scopes). Users can't re-enable connectors that exclusive control suppressed.
* **Type**: Boolean
  * `true`: Claude Code loads the claude.ai connectors alongside a deployed `managed-mcp.json`
  * `false`: a deployed `managed-mcp.json` takes exclusive control of MCP servers and suppresses the claude.ai connectors [Claude Code fetches itself](/docs/en/mcp#how-connectors-reach-claude-code)
* **Default**: `false`, so a deployed `managed-mcp.json` suppresses the claude.ai connectors Claude Code fetches itself

```json managed-settings.json theme={null}
{
  "allowAllClaudeAiMcps": true
}
```

[`allowedMcpServers`](#allowedmcpservers) and [`deniedMcpServers`](#deniedmcpservers) still apply to the connectors this key loads. Connectors delivered to a [cloud session](/docs/en/claude-code-on-the-web) whose host carries a `managed-mcp.json`, such as a self-hosted runner, stay suppressed. See [Allow claude.ai connectors alongside the managed set](/docs/en/managed-mcp#allow-claude-ai-connectors-alongside-the-managed-set).
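
This sketch loads the connectors but blocks one of them by display name. It assumes the connector you want to block is displayed as `claude.ai Slack`:

```json managed-settings.json theme={null}
{
  "allowAllClaudeAiMcps": true,
  "deniedMcpServers": [
    { "serverName": "claude.ai Slack" }
  ]
}
```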

### `allowClaudeInChromeWithManagedMcp`

Let the built-in [Claude in Chrome](/docs/en/chrome) server run alongside a deployed `managed-mcp.json`. Without this key, a deployed `managed-mcp.json` blocks Claude in Chrome in terminal sessions. Requires Claude Code v2.1.282 or later.

* **Scope**: [`Managed`](#scopes), from the device's own managed settings only: an MDM-deployed plist or HKLM registry key, or a system `managed-settings.json` file
* **Type**: Boolean
  * `true`: the built-in Claude in Chrome server can run alongside a deployed `managed-mcp.json`
  * `false`: a deployed `managed-mcp.json` blocks Claude in Chrome in terminal sessions
* **Default**: `false`

```json managed-settings.json theme={null}
{
  "allowClaudeInChromeWithManagedMcp": true
}
```

In terminal sessions, a [`deniedMcpServers`](#deniedmcpservers) entry for `claude-in-chrome` still blocks the server with this key on. See [Allow Claude in Chrome alongside the managed set](/docs/en/managed-mcp#allow-claude-in-chrome-alongside-the-managed-set).

### `allowedMcpConfigFlagServers`

Let an app such as Xcode start Claude Code while you keep the [`disableSideloadFlags`](#disablesideloadflags) setting on. With that setting on, Claude Code exits when the app passes its [MCP servers](/docs/en/mcp) with the [`--mcp-config`](/docs/en/cli-reference#cli-flags) flag. To allow those servers, list their names in `allowedMcpConfigFlagServers`. Requires Claude Code v2.1.359 or later, including in Xcode, which runs a separate copy of Claude Code.

When the app passes a listed server, Claude Code skips any plugins passed with the `--plugin-dir` flag. It still rejects the app's `--mcp-config` servers if you deploy a [`managed-mcp.json`](/docs/en/managed-mcp#servers-passed-with-mcp-config-or-strict-mcp-config) file.

* **Scope**: [`Managed`](#scopes). Set the same list in each [admin source](/docs/en/managed-settings#how-claude-code-combines-managed-sources) that sets `disableSideloadFlags`. If you add the list to a source that doesn't set `disableSideloadFlags`, Claude Code might ignore the rest of your policy.
* **Type**: array of strings, each the exact name of an MCP server
* **Default**: unset

This example allows Xcode's MCP server, which is named `xcode-tools`:

```json managed-settings.json theme={null}
{
  "disableSideloadFlags": true,
  "allowedMcpConfigFlagServers": ["xcode-tools"]
}
```

Claude Code checks only a server's name, so a user can load any server with `--mcp-config` by giving it a name that you list. To limit which servers can run, list their commands or URLs in a [managed allowlist](/docs/en/managed-mcp#restrict-the-allowlist-to-managed-settings-only).

If you set the [`allowedMcpServers`](#allowedmcpservers) allowlist, add the app's server there too. For Xcode in its default location, use `{ "serverCommand": ["/Applications/Xcode.app/Contents/Developer/usr/bin/mcpbridge"] }`, or `{ "serverName": "xcode-tools" }` if you list your other [stdio servers](/docs/en/mcp#option-3-add-a-local-stdio-server) by name.
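
This sketch puts those keys together, assuming Xcode is in its default location. It adds `allowManagedMcpServersOnly` so users can't extend the allowlist, and it matches the server by command so that a different server renamed to `xcode-tools` shouldn't load:

```json managed-settings.json theme={null}
{
  "disableSideloadFlags": true,
  "allowedMcpConfigFlagServers": ["xcode-tools"],
  "allowManagedMcpServersOnly": true,
  "allowedMcpServers": [
    { "serverCommand": ["/Applications/Xcode.app/Contents/Developer/usr/bin/mcpbridge"] }
  ]
}
```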

### `allowedMcpServers`

Allowlist the MCP servers users can add. Claude Code blocks servers that don't match an entry, including plugin servers and servers that a user passes with `--mcp-config`. [Some servers skip the allowlist](/docs/en/managed-mcp#servers-that-skip-the-allowlist-check), such as [`managedMcpServers`](#managedmcpservers) entries. To check which sessions apply the list to claude.ai connectors, see [How connectors reach Claude Code](/docs/en/mcp#how-connectors-reach-claude-code).

* **Scope**: [`Any file`](#scopes). For servers users add, entries from every file merge into one allowlist unless [`allowManagedMcpServersOnly`](#allowmanagedmcpserversonly) is set. To keep users from adding entries, deploy both keys in managed settings.
* **Type**: array of objects, each with exactly one key. Use `serverName`, a string limited to letters, numbers, hyphens, and underscores; `serverCommand`, an array of the command and its arguments matched exactly; or `serverUrl`, a URL pattern with `*` wildcards
* **Default**: unset, so the [`deniedMcpServers`](#deniedmcpservers) setting and [other MCP restrictions](/docs/en/managed-mcp#choose-a-pattern) decide which servers are blocked; an empty merged list blocks every server users add

This example allows only the stdio server that the listed `npx` command starts:

```json settings.json theme={null}
{
  "allowedMcpServers": [
    { "serverCommand": ["npx", "-y", "@modelcontextprotocol/server-filesystem"] }
  ]
}
```

Once the allowlist contains any `serverCommand` entry, a stdio server must match a `serverCommand` entry. Once the allowlist contains any `serverUrl` entry, a remote server must match a `serverUrl` entry. See [Policy-based control with allowlists and denylists](/docs/en/managed-mcp#policy-based-control-with-allowlists-and-denylists).
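
This sketch applies both rules at once. The URL pattern is a hypothetical placeholder:

```json settings.json theme={null}
{
  "allowedMcpServers": [
    { "serverCommand": ["npx", "-y", "@modelcontextprotocol/server-filesystem"] },
    { "serverUrl": "https://mcp.example.com/*" }
  ]
}
```

With this list, a stdio server has to match the `npx` command and its arguments exactly, and a remote server has to match the URL pattern. Adding a `serverName` entry wouldn't be enough to allow either kind.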

### `allowManagedMcpServersOnly`

Make the managed allowlist the only one that applies. Users can still block servers with [`deniedMcpServers`](#deniedmcpservers) entries in their user settings.

* **Scope**: [`Managed`](#scopes)
* **Type**: Boolean
  * `true`: Claude Code reads `allowedMcpServers` from managed settings alone and ignores allowlists in user, project, and local settings
  * `false`: allowlists from every settings scope merge
* **Default**: `false`

This example locks the allowlist to managed settings and allows only the server named `github`:

```json managed-settings.json theme={null}
{
  "allowManagedMcpServersOnly": true,
  "allowedMcpServers": [
    { "serverName": "github" }
  ]
}
```

Users can still add MCP servers of their own; only servers that match the managed allowlist load. See [Restrict the allowlist to managed settings only](/docs/en/managed-mcp#restrict-the-allowlist-to-managed-settings-only).

### `deniedMcpServers`

Block specific MCP servers. An entry in managed or user settings blocks a matching server that Claude Code [loads itself](/docs/en/managed-mcp#how-a-server-is-evaluated). The entry can block servers from `managed-mcp.json` or [`managedMcpServers`](#managedmcpservers), and the claude.ai connectors [Claude Code fetches itself](/docs/en/mcp#how-connectors-reach-claude-code).

* **Scope**: [`Any file`](#scopes). For servers users add, entries from every file merge into one denylist. To keep users from removing entries, deploy them in managed settings.
* **Type**: array of objects, each with exactly [one key](/docs/en/managed-mcp#match-servers-by-url-command-or-name): `serverName`, `serverCommand`, or `serverUrl`. Denylist `serverName` entries also accept a claude.ai connector's display name, such as `"claude.ai Slack"`
* **Default**: unset, so no server is blocked; an empty array also blocks nothing

```json settings.json theme={null}
{
  "deniedMcpServers": [
    { "serverName": "filesystem" }
  ]
}
```

A denied server stays blocked even if it matches an [`allowedMcpServers`](#allowedmcpservers) entry. See [Policy-based control with allowlists and denylists](/docs/en/managed-mcp#policy-based-control-with-allowlists-and-denylists).
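
This sketch carves an exception out of a broad allowlist entry. Both URL patterns are hypothetical placeholders:

```json managed-settings.json theme={null}
{
  "allowedMcpServers": [
    { "serverUrl": "https://*.example.com/*" }
  ],
  "deniedMcpServers": [
    { "serverUrl": "https://staging.example.com/*" }
  ]
}
```

A server at `https://staging.example.com/api` matches both lists, so it stays blocked.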

### `desktopMcpServersListScope`

Choose where the desktop app checks the [MCP servers that users add to it](/docs/en/managed-mcp#local-servers-in-claude-desktop) against your managed [`allowedMcpServers`](#allowedmcpservers) and [`deniedMcpServers`](#deniedmcpservers) lists. Requires Claude Desktop v6.28899.2 or later.

* **Scope**: [`Managed`](#scopes). Set the same value in each source that contains your lists, except a [Claude apps gateway policy](/docs/en/claude-apps-gateway-config#what-goes-in-cli), and don't set it anywhere else.
* **Type**: string, one of:
  * `"code"`: the app checks both lists in local Code tab sessions
  * `"all"`: the app checks both lists in local Code tab sessions, and in Chat and Cowork for servers in `claude_desktop_config.json` but not for desktop extensions. In Claude Desktop v7.37095.0 or later, it also checks them in SSH sessions
  * `"off"`: the app checks only the denylist, in local Code tab sessions
* **Default**: unset, which counts as `"code"`

To use `"off"`, set it in server-managed settings or in an MDM or OS-level policy. Use a managed settings file only on a device with no MDM or OS-level policy and no [Claude Code value in the HKCU registry](/docs/en/managed-settings#where-each-mechanism-stores-the-policy). If you set it elsewhere, or set [`managedSourcesBehavior`](#managedsourcesbehavior) to `"merge"` in any managed source, Claude Desktop can read `"off"` as `"all"`.

This example also checks `claude_desktop_config.json` servers in Chat and Cowork against your allowlist:

```json managed-settings.json theme={null}
{
  "allowedMcpServers": [{ "serverName": "tickets" }],
  "desktopMcpServersListScope": "all"
}
```
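
This sketch uses `"off"`, so the desktop app should check only the denylist, in local Code tab sessions. It assumes a device with no MDM or OS-level policy, no Claude Code value in the HKCU registry, and no managed source that sets `managedSourcesBehavior` to `"merge"`. The denied name `example-blocked` is a hypothetical placeholder:

```json managed-settings.json theme={null}
{
  "allowedMcpServers": [{ "serverName": "tickets" }],
  "deniedMcpServers": [{ "serverName": "example-blocked" }],
  "desktopMcpServersListScope": "off"
}
```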

### `disableDirectMcpSkills`

Turn [skills from MCP servers](/docs/en/mcp#turn-on-skills-for-an-organization) on or off for your organization. This key covers every server except claude.ai connectors. For connectors, an Owner uses the **Skills over MCP** switch in [**Organization settings > Connectors**](https://claude.ai/admin-settings/connectors) instead. Skills from MCP servers require Claude Code v2.1.331 or later, or v2.1.347 or later for connectors.

On January 21, 2027, MCP skills [turn on by default for Team and Enterprise plans](/docs/en/mcp#mcp-skills-default-change). To keep MCP skills off for servers other than connectors, set this key to `true` before that date.

* **Scope**: [`Managed`](#scopes). If you use several [managed sources](/docs/en/managed-settings#how-claude-code-combines-managed-sources), set `false` in the highest-ranked one. Claude Code ignores a `false` in the Windows HKCU registry.
* **Type**: Boolean
  * `true`: turns off skills from these servers. The servers keep their tools, and claude.ai connectors keep their skills
  * `false`: on Team and Enterprise plans, allows these skills. They stay off for servers you lock out with `strictPluginOnlyCustomization`, and if your organization isn't [eligible](/docs/en/mcp#requirements-for-skills-from-mcp-servers). On other plans, `false` is the same as unset
  * `false` on a cloud provider: allows these skills in Claude Code v2.1.347 or later. Read the [endpoint and compliance checks](/docs/en/mcp#mcp-skills-on-cloud-providers) first
* **Default**: unset. These skills are off on cloud providers and for Team and Enterprise members who sign in to claude.ai with `/login`. For other sign-ins, see [MCP skill availability](/docs/en/mcp#requirements-for-skills-from-mcp-servers)

This example allows these skills:

```json managed-settings.json theme={null}
{
  "disableDirectMcpSkills": false
}
```

If any [admin source](/docs/en/managed-settings#keys-read-from-every-admin-source) sets `true`, the skills stay off.
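
A minimal sketch for keeping these skills off past the January 21, 2027 default change, assuming you deploy the file as an admin source:

```json managed-settings.json theme={null}
{
  "disableDirectMcpSkills": true
}
```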

Anthropic doesn't scan these skills. They can contain instructions or code that cause Claude to take unintended actions, including through [prompt injection](/docs/en/security#protect-against-prompt-injection). Set this to `false` only if you trust the servers your members add.

### `disableClaudeAiConnectors`

Turn off the [claude.ai MCP connectors](/docs/en/mcp#use-mcp-servers-from-claude-ai) that [Claude Code fetches itself](/docs/en/mcp#how-connectors-reach-claude-code). A `true` in any settings file applies, so a project-level `false` can't override a user- or managed-level `true`.

* **Scope**: [`Any file`](#scopes)
* **Type**: Boolean
  * `true`: Claude Code turns those connectors off
  * `false`: the same as unset; Claude Code fetches your connectors unless another settings file or `ENABLE_CLAUDEAI_MCP_SERVERS` turns them off
* **Default**: `false`, so Claude Code fetches your connectors
* **Per-session overrides**: [`ENABLE_CLAUDEAI_MCP_SERVERS`](/docs/en/env-vars) set to `false` turns connectors off for one session; whichever of the two turns them off, the other can't turn them back on

```json settings.json theme={null}
{
  "disableClaudeAiConnectors": true
}
```

Servers you pass explicitly with `--mcp-config` are unaffected. To block individual connectors instead of all of them, use [`deniedMcpServers`](#deniedmcpservers). See [Disable claude.ai connectors](/docs/en/mcp#disable-claude-ai-connectors).

### `disabledMcpjsonServers`

Reject specific servers defined in a project's `.mcp.json` file. When you list a server in any settings file that a session loads, the session skips it without asking you.

* **Scope**: [`Any file`](#scopes)
* **Type**: array of strings, the server names as they appear in `.mcp.json`
* **Default**: unset

```json settings.json theme={null}
{
  "disabledMcpjsonServers": ["filesystem"]
}
```

When you reject a server in the approval dialog, Claude Code writes this key to `.claude/settings.local.json`, and the server's [status](/docs/en/mcp#server-status) shows as rejected. Rejection takes precedence over [`enabledMcpjsonServers`](#enabledmcpjsonservers) and [`enableAllProjectMcpServers`](#enableallprojectmcpservers).

### `enableAllProjectMcpServers`

Approve every MCP server defined in project `.mcp.json` files without a prompt. Claude Code writes this key to `.claude/settings.local.json` when you choose to approve all servers in the approval dialog.

* **Scope**: [`Any file`](#scopes). In a folder whose trust dialog you haven't accepted, Claude Code honors this key from user settings, managed settings, and `--settings`, and ignores it in the shared project file. This applies both in the session and to `claude mcp list` and `claude mcp get`. [Project server approvals and workspace trust](/docs/en/mcp#project-server-approvals-and-workspace-trust) explains when an untracked `.claude/settings.local.json` counts too.
* **Type**: Boolean
  * `true`: Claude Code approves every MCP server defined in project `.mcp.json` files without a prompt
  * `false`: interactive terminal sessions ask you to approve each [pending](/docs/en/mcp#server-status) server. Some sessions connect a pending server without asking; see [Project scope](/docs/en/mcp#project-scope) for examples and how to keep the server out. In a trusted folder, a `false` in a higher-precedence file overrides a `true` in a lower one; in a folder you haven't trusted, a `true` in any honored file is enough
* **Default**: unset, so interactive terminal sessions ask you to approve each pending server

```json settings.json theme={null}
{
  "enableAllProjectMcpServers": true
}
```

A [`disabledMcpjsonServers`](#disabledmcpjsonservers) entry still rejects a server.
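
This sketch approves every project server except one, assuming the project's `.mcp.json` defines a server named `filesystem`:

```json settings.json theme={null}
{
  "enableAllProjectMcpServers": true,
  "disabledMcpjsonServers": ["filesystem"]
}
```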

### `enabledMcpjsonServers`

Approve specific servers defined in project `.mcp.json` files so Claude Code connects them without asking. Claude Code writes this key to `.claude/settings.local.json` when you approve a server in the approval dialog.

* **Scope**: [`Any file`](#scopes). In a folder whose trust dialog you haven't accepted, Claude Code honors this key from user settings, managed settings, and `--settings`, and ignores it in the shared project file. This applies both in the session and to `claude mcp list` and `claude mcp get`. [Project server approvals and workspace trust](/docs/en/mcp#project-server-approvals-and-workspace-trust) explains when an untracked `.claude/settings.local.json` counts too.
* **Type**: array of strings, the server names as they appear in `.mcp.json`
* **Default**: unset

This example approves the `memory` and `github` servers from the project's `.mcp.json`:

```json settings.json theme={null}
{
  "enabledMcpjsonServers": ["memory", "github"]
}
```

A [`disabledMcpjsonServers`](#disabledmcpjsonservers) entry still rejects a server.

### `managedMcpServers`

Provide remote MCP servers to every user from managed settings. Users keep the servers they add themselves. They can [turn off the ones you provide](/docs/en/managed-mcp#what-users-can-see-and-change) but can't edit or remove them. Requires Claude Code v2.1.259 or later.

* **Scope**: [`Managed`](#scopes). Claude Code ignores the key with a warning in user, project, and local settings. It doesn't read the key in the Claude Desktop app's Code tab on a third-party deployment or in the app's Cowork sessions.
* **Type**: object keyed by server name. Each entry has the `.mcp.json` shape for an `http` or `sse` server: a required `https://` `url`, and optionally `headers`, `oauth`, and the other HTTP and SSE options. Claude Code drops entries that fail validation, and [What an entry can contain](/docs/en/managed-mcp#what-an-entry-can-contain) lists the conditions
* **Default**: unset, so managed settings provide no servers

This example provides one HTTP server named `search`:

```json managed-settings.json theme={null}
{
  "managedMcpServers": {
    "search": {
      "type": "http",
      "url": "https://search.example.com/mcp"
    }
  }
}
```
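
This sketch provides an SSE server with a fixed header. The server name, URL, and header are hypothetical placeholders, and it assumes the header passes the entry validation rules:

```json managed-settings.json theme={null}
{
  "managedMcpServers": {
    "example-docs": {
      "type": "sse",
      "url": "https://docs.example.com/sse",
      "headers": { "X-Example-Team": "platform" }
    }
  }
}
```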

[Provide servers through managed settings](/docs/en/managed-mcp#provide-servers-through-managed-settings) covers precedence, how provided servers combine with `managed-mcp.json` and the allow and deny lists, and what users see.

## Agents, sessions, and worktrees

Set the default agent, control teammates and cross-session messaging, and configure worktrees. See [Subagents](/docs/en/sub-agents) and [Worktrees](/docs/en/worktrees).

### `agent`

Run the main thread as a named [subagent](/docs/en/sub-agents#invoke-subagents-explicitly), so Claude Code applies that subagent's system prompt, tool restrictions, and model to your session. The same key sets the default agent for sessions you dispatch from `claude agents`.

* **Scope**: [`Any file`](#scopes)
* **Type**: string, the name of a built-in or custom agent
* **Default**: unset
* **Per-session overrides**: `--agent` takes precedence over this key for one session

```json settings.json theme={null}
{
  "agent": "code-reviewer"
}
```

### `crossSessionInbound`

Choose whether this session delivers, holds, or refuses the incoming messages listed under [Control inbound messages](/docs/en/cross-session-messaging#control-inbound-messages), such as a `SendMessage` message from another session.

* **Scope**: [`Any file`](#scopes). A project's files can block more messages than your managed, `--settings`, or user value does, but never fewer:
  * `.claude/settings.local.json`: applies even over managed settings and the `--settings` flag
  * `.claude/settings.json`: applies unless one of these sets the key:
    * The `--settings` flag
    * A `.claude/settings.local.json` that git doesn't track. If this file sets `accept`, Claude Code ignores the key in both project files.
    * Managed settings other than the user-writable [Windows HKCU registry](/docs/en/managed-settings#where-each-mechanism-stores-the-policy)
* **Type**: string, one of:
  * `"accept"`: Claude Code delivers the message to Claude
  * `"hold"`: Claude Code shows a notice for the message without delivering it
  * `"refuse"`: Claude Code discards the message
* **Default**: unset, so Claude Code [decides per message](/docs/en/cross-session-messaging#control-inbound-messages)

This example holds messages from your other sessions:

```json settings.json theme={null}
{
  "crossSessionInbound": "hold"
}
```

Claude Code reads managed settings, the `--settings` flag, and user settings in that order and applies the first value found. When none of those sources sets a value, a project's `hold` or `refuse` replaces the per-message default. Before v2.1.361, no other source could override a `hold` or `refuse` in `.claude/settings.json` to let more messages through.
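
As a sketch of a project tightening a user value, assume that managed settings, the `--settings` flag, and `.claude/settings.local.json` don't set the key. User settings accept messages:

```json ~/.claude/settings.json theme={null}
{
  "crossSessionInbound": "accept"
}
```

The shared project file refuses them:

```json .claude/settings.json theme={null}
{
  "crossSessionInbound": "refuse"
}
```

Sessions in that project should discard incoming messages, because the project value blocks more than the user value does.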

When you set a value Claude Code doesn't recognize, it [warns you](/docs/en/errors#crosssessioninbound-must-be-one-of-accept-hold-refuse) and handles that value according to its source:

* **In a user, project, local, or `--settings` file**: Claude Code treats the value as a `hold` in that file. If your other settings result in `refuse`, it still refuses messages. Fix or remove the unrecognized value to clear the hold.
* **In [managed settings](/docs/en/managed-settings)**: Claude Code treats the value as `refuse` until an administrator fixes it.

### `disableAgentView`

Turn off [background agents and agent view](/docs/en/agent-view): `claude agents`, `--bg`, `/background`, and the on-demand supervisor. Set it in [managed settings](/docs/en/managed-settings) to enforce it for an organization.

* **Scope**: [`Any file`](#scopes)
* **Type**: Boolean
  * `true`: Claude Code turns off `claude agents`, `--bg`, `/background`, and the on-demand supervisor
  * `false`: agent view is available
* **Default**: unset, so agent view is available
* **Per-session overrides**: [`CLAUDE_CODE_DISABLE_AGENT_VIEW`](/docs/en/env-vars) turns agent view off for one session; whichever of the two turns it off, the other can't turn it back on

```json settings.json theme={null}
{
  "disableAgentView": true
}
```

### `isolatePeerMachines`

Require your explicit approval before Claude's `SendMessage` reaches one of your sessions beyond this machine; see [Require approval for cross-machine messages](/docs/en/cross-session-messaging#require-approval-for-cross-machine-messages). The approval prompt appears even in [`bypassPermissions` mode](/docs/en/permission-modes#skip-all-checks-with-bypasspermissions-mode).

* **Scope**: [`Any file`](#scopes). A `true` in managed settings, `--settings`, `.claude/settings.local.json`, or user settings applies over any `false`. A `true` in `.claude/settings.json` applies unless one of these sets `false`:
  * The `--settings` flag
  * A `.claude/settings.local.json` that git doesn't track
  * Managed settings other than the user-writable [Windows HKCU registry](/docs/en/managed-settings#where-each-mechanism-stores-the-policy)
* **Type**: Boolean
  * `true`: Claude Code asks for your approval before Claude's `SendMessage` reaches one of your sessions beyond this machine
  * `false`: cross-machine messages skip this approval
* **Default**: unset, so cross-machine messages skip this approval

```json settings.json theme={null}
{
  "isolatePeerMachines": true
}
```

The cross-machine `SendMessage` approval requires Claude Code v2.1.224 or later. Before v2.1.361, a `true` in `.claude/settings.json` applied over any `false`.
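
This sketch opts out of a project's `true` on your own machine. It assumes v2.1.361 or later, a `true` in `.claude/settings.json`, a local file that git doesn't track, and no `true` in managed settings, `--settings`, or user settings:

```json .claude/settings.local.json theme={null}
{
  "isolatePeerMachines": false
}
```

Under those assumptions, cross-machine messages should skip the approval.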

### `processWrapper`

On macOS and Linux, place a corporate launcher command in front of the [background processes Claude Code starts](/docs/en/corporate-launcher#what-the-launcher-covers). Claude Code appends its own command line when it runs the launcher. The launcher must `exec` into Claude Code and follow the [launcher contract](/docs/en/corporate-launcher#the-launcher-contract). Requires Claude Code v2.1.210 or later.

* **Scope**: [`User or managed`](#scopes)
* **Type**: string, the launcher command as an argv prefix, such as an absolute path with optional arguments
* **Default**: unset, so background processes start unwrapped
* **Per-session overrides**: the [`CLAUDE_CODE_PROCESS_WRAPPER`](/docs/en/env-vars) variable takes precedence over this key. Background sessions use the launcher that the [background service](/docs/en/agent-view#the-supervisor-process) started with

```json settings.json theme={null}
{
  "processWrapper": "/opt/corp/launcher --profile claude"
}
```

### `teammateMode`

Choose where Claude Code shows [agent team](/docs/en/agent-teams) teammates: inside your main terminal pane, or in split panes when your terminal supports them. See [Choose a display mode](/docs/en/agent-teams#choose-a-display-mode).

* **Scope**: [`Any file`](#scopes). Claude Code also reads a value left in `~/.claude.json` by older versions.
* **Type**: string, one of:
  * `"in-process"`: teammates run inside your main terminal pane
  * `"auto"`: split panes when you're running inside tmux, or inside iTerm2 with `it2` on your `PATH` or tmux installed; in-process otherwise
  * `"tmux"`: on macOS, Linux, or WSL, split panes using tmux or iTerm2, detected from your terminal
  * `"iterm2"`: iTerm2 native split panes through the `it2` CLI
* **Default**: `"in-process"`
* **Per-session overrides**: `--teammate-mode` takes precedence over this key for one session

```json settings.json theme={null}
{
  "teammateMode": "auto"
}
```

### `worktree`

Configure how Claude Code creates and manages [git worktrees](/docs/en/worktrees) for `--worktree`, the `EnterWorktree` tool, isolated subagents, and background sessions.

* **Scope**: [`Any file`](#scopes), except [`location`](#worktree-location)
* **Type**: object with `baseRef`, `symlinkDirectories`, `sparsePaths`, `bgIsolation`, and `location`
* **Default**: unset

This example branches new worktrees from your current `HEAD` and symlinks `node_modules` into each one:

```json settings.json theme={null}
{
  "worktree": {
    "baseRef": "head",
    "symlinkDirectories": ["node_modules"]
  }
}
```

To copy gitignored files like `.env` into new worktrees, add a [`.worktreeinclude` file](/docs/en/worktrees#copy-gitignored-files-into-worktrees) to your project root instead of using a setting.

### `worktree.baseRef`

Choose which ref new worktrees branch from. `"fresh"` branches from `origin/<default-branch>` for a clean tree matching the remote; `"head"` branches from your current local `HEAD`, so unpushed commits and feature-branch state are present in the worktree.

* **Scope**: [`Any file`](#scopes)
* **Type**: string, one of:
  * `"fresh"`: new worktrees branch from `origin/<default-branch>`
  * `"head"`: new worktrees branch from your current local `HEAD`, including unpushed commits
* **Default**: `"fresh"`

```json settings.json theme={null}
{
  "worktree": {
    "baseRef": "head"
  }
}
```

Inside a linked worktree, `"head"` resolves to that worktree's `HEAD`, not the main checkout's.

### `worktree.symlinkDirectories`

Symlink directories from the main repository into the git worktrees that the `--worktree` flag, the `EnterWorktree` tool, [isolated subagents](/docs/en/worktrees#isolate-subagents-with-worktrees), and background sessions create, so you don't duplicate large directories on disk.

* **Scope**: [`Any file`](#scopes)
* **Type**: array of strings, directory paths relative to the repository root
* **Default**: unset, so Claude Code symlinks no directories

This example symlinks `node_modules` and `.cache` from the main repository:

```json settings.json theme={null}
{
  "worktree": {
    "symlinkDirectories": ["node_modules", ".cache"]
  }
}
```

### `worktree.sparsePaths`

Use git sparse-checkout to check out only the listed directories in the git worktrees that the `--worktree` flag, the `EnterWorktree` tool, [isolated subagents](/docs/en/worktrees#isolate-subagents-with-worktrees), and background sessions create. Claude Code writes those directories plus root-level files to disk, which is faster than a full checkout in large monorepos; see [Check out only the directories you need](/docs/en/large-codebases#check-out-only-the-directories-you-need).

* **Scope**: [`Any file`](#scopes)
* **Type**: array of strings, directory paths relative to the repository root
* **Default**: unset, so each worktree checks out the whole tree

Include `.claude` in the list so that each worktree also has the repository's `.claude/settings.json` and `.claude/rules/`.

This example checks out `.claude`, `packages/my-app`, and `shared/utils`, plus root-level files:

```json settings.json theme={null}
{
  "worktree": {
    "sparsePaths": [".claude", "packages/my-app", "shared/utils"]
  }
}
```

While a sparse worktree exists, git enables `extensions.worktreeConfig` in the repository's shared `.git/config`.
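In a monorepo, you may want to pair `sparsePaths` with [`symlinkDirectories`](#worktree-symlinkdirectories), because a gitignored directory such as `node_modules` isn't part of any checkout. A minimal sketch, assuming a hypothetical `packages/hypothetical-api` package and dependencies installed in a root-level `node_modules`:

```json settings.json theme={null}
{
  "worktree": {
    "sparsePaths": [".claude", "packages/hypothetical-api"],
    "symlinkDirectories": ["node_modules"]
  }
}
```

Under those assumptions, each worktree holds one package plus root-level files, and shares the main repository's dependencies through the symlink.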

### `worktree.bgIsolation`

Choose how [background sessions](/docs/en/agent-view#how-file-edits-are-isolated) isolate their file edits. A session you moved to the background with `←` or `/background` edits files in place regardless of this key. Set `"none"` for a repository where git worktrees are impractical.

* **Scope**: [`Any file`](#scopes)
* **Type**: string, one of:
  * `"worktree"`: Claude Code blocks `Edit` and `Write` under the session's current directory in the main checkout until the session calls the `EnterWorktree` tool
  * `"none"`: background sessions edit the working copy directly
* **Default**: `"worktree"`

```json settings.json theme={null}
{
  "worktree": {
    "bgIsolation": "none"
  }
}
```

Outside a git repository, if a [`WorktreeCreate` hook](/docs/en/worktrees#non-git-version-control) fails, the block is released so the session can edit the working directory in place.

### `worktree.location`

Choose the folder on a remote machine where [Desktop SSH sessions](/docs/en/desktop-ssh) create their worktrees, instead of `<project-root>/.claude/worktrees/`. Only the desktop app reads this key: `--worktree`, the `EnterWorktree` tool, isolated subagents, and background sessions ignore it. Requires Claude Desktop v1.44121.0 or later.

* **Scope**: [`User`](#scopes), in `~/.claude/settings.json` on the remote machine
* **Type**: string, an absolute path or one that starts with `~/`
* **Default**: unset, so worktrees go inside the project

This example sets the folder to `~/worktrees`:

```json settings.json theme={null}
{
  "worktree": {
    "location": "~/worktrees"
  }
}
```

A **Worktree folder** set on the SSH connection in Desktop takes precedence. If your organization restricts which folders sessions may use, Desktop keeps worktrees inside the project.

## Remote, desktop, and notifications

Configure Remote Control, cloud environments, the desktop app, and the notifications Claude Code sends when it needs you. See [Remote Control](/docs/en/remote-control).

### `agentPushNotifEnabled`

Allow Claude to send a push notification to your phone when it decides one is worth sending, for example when a long task finishes. In a local session, Claude can send one while [Remote Control](/docs/en/remote-control) is connected. Appears in `/config` as **Push when Claude decides**. You see that row only with [feature-flag fetching](/docs/en/env-vars#features-that-need-feature-flag-fetching) on.

* **Scope**: [`Any file`](#scopes). Claude Code also reads a value left in `~/.claude.json` by older versions.
* **Type**: Boolean
* **Default**: unset, so Claude Code uses the value saved to your account, or `false` if none is saved

```json settings.json theme={null}
{
  "agentPushNotifEnabled": true
}
```

Setting this key isn't enough to receive notifications. To set them up, follow the steps in [Mobile push notifications](/docs/en/remote-control#mobile-push-notifications).

If you run sessions under a [`claude remote-control`](/docs/en/remote-control#start-a-remote-control-session) server, they follow the value saved to your account rather than this key. To change that value, run `/config` in a Claude Code session in your terminal and turn **Push when Claude decides** on or off. If the toggle already shows the value you want, change it and change it back so that Claude Code saves that value to your account.

### `awaySummaryEnabled`

Show a one-line session recap when you return to the terminal after a few minutes away. Set it to `false`, or turn off **Session recap** in `/config`, to stop the recap.

* **Scope**: [`Any file`](#scopes)
* **Type**: Boolean
  * `true`: you see a one-line session recap when you return after a few minutes away
  * `false`: Claude Code shows no recap
* **Default**: unset, so the recap is on
* **Per-session overrides**: [`CLAUDE_CODE_ENABLE_AWAY_SUMMARY`](/docs/en/env-vars) takes precedence over this key for one session, in either direction

```json settings.json theme={null}
{
  "awaySummaryEnabled": false
}
```

Claude Code never shows the recap in non-interactive mode.

### `disableArtifact`

> [!WARNING]
>
> Deprecated, and replaced by [`enableArtifact`](#enableartifact). Claude Code still honors `disableArtifact: true` as equivalent to `enableArtifact: false`, and ignores `disableArtifact: false`.

Use [`enableArtifact`](#enableartifact) instead to turn off the [Artifact](/docs/en/artifacts) tool, which publishes session output as a private web page on claude.ai. When you turn the **Artifacts** row off in `/config`, Claude Code writes `enableArtifact` to your user settings and clears this key.

* **Scope**: [`Any file`](#scopes)
* **Type**: Boolean
  * `true`: Claude Code turns the Artifact tool off for every session the file applies to, and no other file turns it back on
  * `false`: ignored; to leave the tool on, remove the key
* **Default**: unset, so the tool follows your account's [availability](/docs/en/artifacts#availability)
* **Per-session overrides**: [`CLAUDE_CODE_DISABLE_ARTIFACT`](/docs/en/env-vars) set to `1` turns the tool off for one session

```json settings.json theme={null}
{
  "disableArtifact": true
}
```

[Disable artifacts](/docs/en/artifacts#disable-artifacts) lists every way to turn the tool off.

### `disableDeepLinkRegistration`

Stop Claude Code from registering the `claude-cli://` protocol handler with the operating system. [Deep links](/docs/en/deep-links) let external tools open a Claude Code session with a pre-filled prompt. Set this in environments where protocol handler registration is restricted or managed separately.

* **Scope**: [`Any file`](#scopes)
* **Type**: the string `"disable"`
* **Default**: unset, so Claude Code registers the handler

```json settings.json theme={null}
{
  "disableDeepLinkRegistration": "disable"
}
```

### `disableDesktopLocalSessions`

Turn off Code sessions that run on the device in the [desktop app](/docs/en/desktop#local-sessions-on-managed-devices), for deployments where developers should work on remote machines over SSH. With the key set to `true`, users see this in the Code tab:

* **Environment selector**: the entry for the user's computer is grayed out and unselectable, with the tooltip **Disabled by your organization**. On Windows the WSL entry is grayed out the same way, though whether WSL sessions run on a managed device at all is [governed separately](/docs/en/admin-setup#wsl-sessions-in-claude-code-desktop).
* **New sessions**: default to the first [SSH connection](/docs/en/desktop-ssh) if one is configured
* **Sessions on the device**: the app refuses to start or resume a session on the device, including an SSH connection back to the same machine
* **SSH sessions to other hosts and cloud sessions**: unaffected

The desktop app reads this key; the terminal CLI ignores it. Requires Claude Desktop v1.37937.0 or later.

* **Scope**: [`Managed`](#scopes). If you deliver server-managed settings, [set it there and on each computer](/docs/en/desktop#keys-that-apply-from-server-managed-settings-and-managed-settings-on-a-computer). Otherwise, the desktop app reads the key from [one managed source](/docs/en/managed-settings#how-claude-code-combines-managed-sources) by default.
* **Type**: Boolean. Use the JSON Boolean `true`.
  * `true`: the desktop app offers no on-device Code sessions; existing local sessions stay listed but can't continue
  * `false`: local sessions stay available, though when you set the key both in server-managed settings and on the computer, a `true` in the other location can turn them off
* **Default**: unset, so local sessions are available

```json managed-settings.json theme={null}
{
  "disableDesktopLocalSessions": true
}
```

Pair it with [`sshConfigs`](#sshconfigs) so users have a working connection, and with [`sshHostAllowlist`](#sshhostallowlist) to limit which hosts they can reach.
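A minimal sketch of that pairing, assuming `dev.example.com` stands in for your own remote host and the `id` and `name` values are hypothetical placeholders:

```json managed-settings.json theme={null}
{
  "disableDesktopLocalSessions": true,
  "sshConfigs": [
    {
      "id": "hypothetical-dev-vm",
      "name": "Hypothetical dev VM",
      "sshHost": "dev.example.com"
    }
  ],
  "sshHostAllowlist": ["dev.example.com"]
}
```

The allowlist matches the hostname after `~/.ssh/config` resolution, so list the resolved name if your SSH configuration maps the host to a different one.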

If you add a device's first [admin source](/docs/en/managed-settings#how-claude-code-combines-managed-sources) to deploy this key, Claude Code can stop applying the policy that Claude Desktop supplies, such as its egress allowlist. To keep that policy, see [Let an embedding host add policy](/docs/en/managed-settings#let-an-embedding-host-add-policy).

### `disableRemoteControl`

Turn off [Remote Control](/docs/en/remote-control): Claude Code then refuses `claude remote-control`, the `--remote-control` flag, auto-start, and the in-session toggle. Place it in [managed settings](/docs/en/managed-settings) for per-device MDM enforcement.

* **Scope**: [`Any file`](#scopes). A `true` from any scope applies even when a higher scope sets `false`, on Claude Code v2.1.339 or later.
* **Type**: Boolean
  * `true`: Claude Code refuses `claude remote-control`, the `--remote-control` flag, auto-start, and the in-session toggle
  * `false`: Remote Control stays available unless another settings source turns it off
* **Default**: `false`

```json settings.json theme={null}
{
  "disableRemoteControl": true
}
```

If you deploy `disableRemoteControl` only to employees' computers, [Desktop SSH sessions](/docs/en/desktop#ssh-sessions) can still connect to Remote Control, because Claude Code runs on the remote machine and reads that machine's settings.

### `disableRemotePreviewScripts`

Keep scripts from running when people [open an HTML file](/docs/en/desktop#preview-html-files-in-ssh-and-wsl-sessions) in an SSH or WSL session, in the desktop app's Browser pane or [**Files** pane](/docs/en/desktop#open-and-edit-files). With the key set to `true`, the file pane shows the file as code. External browsing in the Browser pane is unaffected.

The desktop app reads this key; the terminal CLI ignores it. Requires Claude Desktop v5.1231.0 or later for the Browser pane, and v7.37095.0 or later for the file pane. To stop scripts in the Browser pane's HTML previews on versions before v5.1231.0, also set [`disableBrowserExternalNavigation`](#disablebrowserexternalnavigation), which turns off external browsing too. Before you set `disableBrowserExternalNavigation`, check [how it affects Cowork and chat](/docs/en/desktop#external-browsing-settings-also-apply-to-cowork-and-chat).

* **Scope**: [`Managed`](#scopes). The desktop app doesn't read the key from the remote machine or the WSL distribution.
* **Type**: Boolean; only the JSON Boolean `true` takes effect
  * `true`: in SSH and WSL sessions, HTML previews in the Browser pane don't run scripts. The file pane opens those sessions' HTML files as code.
  * `false`: the key doesn't turn scripts off
* **Default**: unset, so the key has no effect

If the computer that runs the desktop app receives no other Claude Code managed settings, also set [`parentSettingsBehavior`](#parentsettingsbehavior) to `"merge"` in the managed settings that you create. On Windows, if you create a managed settings file, users also lose WSL sessions until you [allow them](/docs/en/admin-setup#wsl-sessions-in-claude-code-desktop). [Turn off scripts in SSH and WSL previews for your organization](/docs/en/desktop#turn-off-scripts-in-ssh-and-wsl-previews-for-your-organization) explains both and says where to set the key.

This example shows the key alone, as you'd add it to managed settings that a computer already receives:

```json managed-settings.json theme={null}
{
  "disableRemotePreviewScripts": true
}
```

The desktop app ignores any value other than `true`. It also logs a warning for a value that isn't a Boolean, such as the string `"true"` or `1`.
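For a computer that receives no other Claude Code managed settings, a minimal sketch adds `parentSettingsBehavior`, assuming this file is the first managed source on the computer:

```json managed-settings.json theme={null}
{
  "disableRemotePreviewScripts": true,
  "parentSettingsBehavior": "merge"
}
```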

### `enableArtifact`

Set this key to `false` to turn off the [Artifact](/docs/en/artifacts) tool, which publishes session output as a private web page on claude.ai. When you turn the **Artifacts** row off in `/config`, Claude Code writes this key to your user settings, so you don't usually edit it by hand.

* **Scope**: [`Any file`](#scopes). Every file can turn the tool off, and none can turn it back on.
* **Type**: Boolean
  * `false`: Claude Code turns the Artifact tool off for every session the file applies to
  * `true`: the same as leaving the key unset, because it never overrides a `false` from another file, from [`CLAUDE_CODE_DISABLE_ARTIFACT`](/docs/en/env-vars), or from your organization's [admin setting](/docs/en/artifacts#manage-artifacts-for-your-organization)
* **Default**: unset, so the tool follows your account's [availability](/docs/en/artifacts#availability)

```json settings.json theme={null}
{
  "enableArtifact": false
}
```

While a source other than your own user settings keeps the tool turned off, Claude Code hides the **Artifacts** row in `/config`, because turning it on there wouldn't change anything. [Disable artifacts](/docs/en/artifacts#disable-artifacts) lists every way to turn the tool off.

### `inputNeededNotifEnabled`

Get a push notification on your phone when a permission prompt or question is waiting for your input. In a local session, Claude Code sends these only while [Remote Control](/docs/en/remote-control) is connected. Appears in `/config` as **Push when actions required**.

* **Scope**: [`Any file`](#scopes). Claude Code also reads a value left in `~/.claude.json` by older versions.
* **Type**: Boolean
* **Default**: unset

```json settings.json theme={null}
{
  "inputNeededNotifEnabled": true
}
```

You see the `/config` row only with [feature-flag fetching](/docs/en/env-vars#features-that-need-feature-flag-fetching) on.

If you set this key in `~/.claude/settings.json`, the **Push when actions required** row in `/config` shows that value. Notifications follow the value saved to your account, and changing the row saves a value there. If the row already shows the value you want, change it and change it back. To set up notifications, follow the steps in [Mobile push notifications](/docs/en/remote-control#mobile-push-notifications).

### `preferredNotifChannel`

Choose how Claude Code notifies you when a task completes or a permission prompt is waiting. A [mod's notifications](/docs/en/plugins/mods/api#show-something-without-starting-a-turn) use the same setting. Appears in `/config` as **Local notifications**.

* **Scope**: [`Any file`](#scopes). Claude Code also reads a value left in `~/.claude.json` by older versions.
* **Type**: string, one of:
  * `"auto"`: Claude Code sends a desktop notification when it detects iTerm2, Ghostty, or Kitty, rings the bell in Terminal.app only when its audible bell is off, and does nothing elsewhere
  * `"terminal_bell"`: Claude Code rings the bell character in any terminal
  * `"iterm2"`: Claude Code sends an iTerm2 desktop notification
  * `"iterm2_with_bell"`: Claude Code sends an iTerm2 desktop notification and rings the bell
  * `"kitty"`: Claude Code sends a Kitty desktop notification
  * `"ghostty"`: Claude Code sends a Ghostty desktop notification
  * `"notifications_disabled"`: Claude Code sends no notification
* **Default**: `"auto"`

```json settings.json theme={null}
{
  "preferredNotifChannel": "terminal_bell"
}
```

Because `"auto"` does nothing outside iTerm2, Ghostty, Kitty, and Terminal.app, set `"terminal_bell"` to ring the bell character in any terminal. See [Get a terminal bell or notification](/docs/en/terminal-config#get-a-terminal-bell-or-notification).

### `remote.defaultEnvironmentId`

Pick the default [cloud environment](/docs/en/cloud-environments) for cloud sessions you create from the CLI, such as with `claude --cloud`. Claude Code writes this key to your user settings when you pick an environment with [`/remote-env`](/docs/en/cloud-environments#select-an-environment-from-the-cli).

* **Scope**: [`Any file`](#scopes). For a self-hosted environment ID, user or managed settings, or the `--settings` flag only.
* **Type**: string, an environment ID such as `env_...` or `ccpool_...`
* **Default**: unset, so Claude Code [picks an environment from your list](/docs/en/cloud-environments#the-default-environment)
* **Per-session overrides**: `--environment` with a `ccpool_` ID takes precedence over this key for the one cloud session it creates

This example picks an Anthropic-hosted environment:

```json settings.json theme={null}
{
  "remote": {
    "defaultEnvironmentId": "env_0123abcd"
  }
}
```

An Anthropic-hosted environment ID, which starts with `env_`, follows the standard settings precedence, so a value in a repository's project settings overrides your user-level pick.

Claude Code ignores a [self-hosted environment](/docs/en/self-hosted-environments) ID, which starts with `ccpool_`, in a repository's project or local settings. This keeps a checked-in file from steering sessions onto a self-hosted environment you didn't choose. Run `/remote-env` to see which value Claude Code ignored.
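To default to a self-hosted environment, put the ID in user or managed settings. A minimal sketch for `~/.claude/settings.json`, assuming `ccpool_hypothetical` is a placeholder for your own environment's ID:

```json settings.json theme={null}
{
  "remote": {
    "defaultEnvironmentId": "ccpool_hypothetical"
  }
}
```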

### `remoteControlAtStartup`

Connect [Remote Control](/docs/en/remote-control) automatically when each interactive session starts, instead of waiting for `/remote-control`. Set it to `true` to turn auto-connect on, `false` to turn it off. Appears in `/config` as **Enable Remote Control for all sessions**.

* **Scope**: [`Any file`](#scopes). Claude Code also reads a value left in `~/.claude.json` by older versions.
* **Type**: Boolean
  * `true`: Claude Code connects Remote Control automatically when each interactive session starts, depending on [where you set the key](/docs/en/remote-control#enable-remote-control-for-all-sessions)
  * `false`: Claude Code waits for `/remote-control`
* **Default**: unset, so the [auto-connect default](/docs/en/remote-control#enable-remote-control-for-all-sessions) applies
* **Per-session overrides**: the `--remote-control` flag turns Remote Control on for one session even when this key is `false`

```json settings.json theme={null}
{
  "remoteControlAtStartup": true
}
```

Claude Code ignores a `true` from project or local settings, so a repository can turn auto-connect off for its checkout but can't turn it on. For the full per-scope behavior, see [Enable Remote Control for all sessions](/docs/en/remote-control#enable-remote-control-for-all-sessions) and the [security keys where the stricter value applies](/docs/en/settings#security-keys-where-the-stricter-value-applies).
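A minimal sketch of a repository opting out, assuming the file is the project's checked-in `.claude/settings.json`:

```json settings.json theme={null}
{
  "remoteControlAtStartup": false
}
```

Sessions in that checkout then wait for `/remote-control`, unless you start one with the `--remote-control` flag.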

### `sshConfigs`

Add SSH connections to the [Desktop](/docs/en/desktop-ssh-admin#pre-configure-ssh-connections-for-your-team) environment selector. Administrators use `sshConfigs` to distribute shared connections to a team. Users can select a managed connection and [set their own **Worktree folder**](/docs/en/desktop-ssh#set-the-worktree-folder-on-an-existing-connection) for it. They can't edit its other fields or delete it in the app.

* **Scope**: [`User or managed`](#scopes). The desktop app reads this key. By default, it reads managed connections from [one managed source](/docs/en/managed-settings#how-claude-code-combines-managed-sources).
* **Type**: array of objects, each with required `id`, `name`, and `sshHost` and optional `sshPort` and `sshIdentityFile`
* **Default**: unset

This example adds one connection named `Dev VM` that connects to `dev.example.com`:

```json settings.json theme={null}
{
  "sshConfigs": [
    {
      "id": "dev-vm",
      "name": "Dev VM",
      "sshHost": "dev.example.com"
    }
  ]
}
```
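A sketch with the optional fields filled in, assuming `sshPort` takes a number and `sshIdentityFile` takes a path to a private key. The `id`, `name`, host, port, and key path are hypothetical placeholders:

```json settings.json theme={null}
{
  "sshConfigs": [
    {
      "id": "hypothetical-build-vm",
      "name": "Hypothetical build VM",
      "sshHost": "build.example.com",
      "sshPort": 2222,
      "sshIdentityFile": "~/.ssh/id_ed25519"
    }
  ]
}
```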

### `sshHostAllowlist`

Limit the hosts a [Desktop SSH session](/docs/en/desktop-ssh-admin#restrict-which-ssh-hosts-users-can-connect-to) can connect to. Only the Desktop app reads this key; the CLI doesn't. Patterns are case-insensitive: `*` matches any host, `*.example.com` matches `example.com` and every subdomain, and anything else is an exact match against the hostname after `~/.ssh/config` resolution. An empty array turns SSH sessions off.

With Claude Desktop v3.1623.0 or later, a session's [jump hosts](/docs/en/desktop-ssh-admin#allow-jump-hosts) have to match a pattern too.

* **Scope**: [`Managed`](#scopes). If you deliver server-managed settings, set the same list there and on each computer: see [Which SSH host allowlists apply](/docs/en/desktop#which-ssh-host-allowlists-apply). Without server-managed settings, Desktop reads the key from [one managed source](/docs/en/managed-settings#how-claude-code-combines-managed-sources) by default. Desktop doesn't read this key from a policy helper, so [set it in the policy or file that names the helper](#keys-that-only-claude-desktop-uses).
* **Type**: array of strings, each a hostname pattern
* **Default**: unset, so any host is allowed. With a [third-party provider](/docs/en/third-party-integrations), SSH sessions are off by default. To turn them on, see [Enable SSH remote sessions](https://claude.com/docs/third-party/claude-desktop/ssh-remote-sessions#enable-ssh-remote-sessions).

This example allows `devboxes.example.com` and its subdomains, plus the exact host `bastion.example.com`:

```json managed-settings.json theme={null}
{
  "sshHostAllowlist": ["*.devboxes.example.com", "bastion.example.com"]
}
```

A value that Desktop can't read as a list of hosts, such as `true` or an object, counts as an empty array until you correct it. The exception is `null`, which counts as unset. This behavior requires Claude Desktop v2.26454.0 or later.

If you set [`managedSourcesBehavior`](#managedsourcesbehavior) to `"merge"` in your highest-ranked source, Desktop combines the lists from every [admin source](/docs/en/managed-settings#how-claude-code-combines-managed-sources) and can allow a host that matches only one of them. If you set an empty array in one source, SSH sessions can stay on for the hosts another source lists.
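A minimal sketch of that merge case, assuming two hypothetical admin sources on one computer, both written here as JSON. The highest-ranked source turns on merging and lists no hosts:

```json managed-settings.json theme={null}
{
  "managedSourcesBehavior": "merge",
  "sshHostAllowlist": []
}
```

A lower-ranked source lists one host:

```json managed-settings.json theme={null}
{
  "sshHostAllowlist": ["bastion.example.com"]
}
```

The combined list contains `bastion.example.com`, so SSH sessions to that host can stay on despite the empty array.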

### `sshHostCommands`

Add SSH connections whose host comes from a command to the [Desktop](/docs/en/desktop-ssh-admin#create-an-ssh-connection-from-a-command) environment selector. When you create a connection or create another machine for it, Desktop runs the entry's command on your computer and connects to the host that the command prints.

Requires Claude Desktop v3.6556.0 or later on macOS or Linux, or v4.16336.0 or later on Windows, signed in with a Claude account. On Windows, Desktop also has to [connect through the OpenSSH client](/docs/en/desktop-ssh#use-your-ssh-configuration).

* **Scope**: [`User or managed`](#scopes). Only the desktop app reads this key. It reads managed entries from [one managed settings file or MDM policy](/docs/en/desktop-ssh-admin#distribute-commands-to-your-team) on the computer, and ignores the key in [server-managed settings](/docs/en/server-managed-settings).
* **Type**: array of objects, each with required `id`, `name`, and `command` and optional `sshIdentityFile` and `startDirectory`. Desktop doesn't read `command` as shell syntax, so pipes and variables don't work: [write it as a program and its arguments](/docs/en/desktop-ssh-admin#write-the-command).
  * `id`: up to 64 ASCII letters, digits, `.`, `_`, and `-`, starting with a letter or digit. Use an `id` that no other entry in `sshHostCommands` or [`sshConfigs`](#sshconfigs) has. Desktop stores the connection's host under the `id`. If you change the `id`, the connection starts over with no host, but its machines keep running and Desktop can [still connect to them](/docs/en/desktop-ssh-admin#remove-an-entry).
  * `name`: the connection's name in the environment selector, up to 200 characters on one line
  * `sshIdentityFile`: path to your private key, such as `~/.ssh/id_ed25519`. Omit it to use your SSH configuration or SSH agent.
  * `startDirectory`: the default folder on the remote machine. Start it with `/` or `~/`, or use `~`.
* **Default**: unset

This example adds one connection named `Dev box`, where `acme-dev create` stands for your own tool:

```json settings.json theme={null}
{
  "sshHostCommands": [
    {
      "id": "devbox",
      "name": "Dev box",
      "command": "acme-dev create"
    }
  ]
}
```
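A sketch of an entry with the optional fields set, assuming the same stand-in `acme-dev` tool. The `id`, `name`, and `~/hypothetical-app` folder are hypothetical placeholders:

```json settings.json theme={null}
{
  "sshHostCommands": [
    {
      "id": "hypothetical-app-box",
      "name": "Hypothetical app box",
      "command": "acme-dev create",
      "sshIdentityFile": "~/.ssh/id_ed25519",
      "startDirectory": "~/hypothetical-app"
    }
  ]
}
```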

On Windows, [start the command with the program's full path](/docs/en/desktop-ssh-admin#write-the-command-on-windows).

Before Claude Code v2.1.307, the Edit tool refused a change that added this key to a valid settings file, with the error `Unrecognized field: sshHostCommands`. On those versions, add the key in a text editor instead; Claude Code loads a file that holds the key. In Desktop, the version that counts is the [Code tab's Claude Code version](/docs/en/desktop#claude-code-version-in-the-code-tab), not your terminal's.

## Authentication and providers

Supply credentials through helper scripts and, for organizations, force a login method or organization. See [Authentication](/docs/en/authentication).

### `allowedAdminConsoleOrgUUIDs`

List the [Enterprise Admin Console](https://claude.com/docs/third-party/claude-desktop/admin-console-claude-code) organizations whose settings a managed machine accepts when a developer signs in. Claude Code refuses a sign-in to any other Enterprise Admin Console organization. Requires Claude Code v2.1.336 or later.

If developers in the listed organizations use `ANTHROPIC_API_KEY`, `ANTHROPIC_AUTH_TOKEN`, or `apiKeyHelper`, set this key and remove [`forceLoginOrgUUID`](#forceloginorguuid) and [`forceLoginMethod`](#forceloginmethod), which [block those credentials](/docs/en/authentication#restrict-login-to-your-organization). The `allowedAdminConsoleOrgUUIDs` key doesn't limit claude.ai or Claude Console logins. On v2.1.337 or later, also list each claude.ai or Claude Console organization whose [server-managed settings](/docs/en/server-managed-settings) should apply in full on the machine.

* **Scope**: [`Managed`](#scopes). Set it in the MDM policy if the machine has one, otherwise in a managed settings file. Claude Code ignores the key in HKCU, in server-managed settings, in `policyHelper` output, and in a source that also sets `forceLoginOrgUUID`.
* **Type**: a string holding one UUID, or an array of strings holding several UUIDs
* **Default**: unset

This example accepts settings from one organization:

```json managed-settings.json theme={null}
{
  "allowedAdminConsoleOrgUUIDs": ["xxxxxxxx-xxxx-xxxx-xxxx-xxxxxxxxxxxx"]
}
```
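A sketch for v2.1.337 or later, assuming two placeholder UUIDs: the first stands for an Enterprise Admin Console organization, and the second for a claude.ai organization whose server-managed settings should apply in full:

```json managed-settings.json theme={null}
{
  "allowedAdminConsoleOrgUUIDs": [
    "xxxxxxxx-xxxx-xxxx-xxxx-xxxxxxxxxxxx",
    "yyyyyyyy-yyyy-yyyy-yyyy-yyyyyyyyyyyy"
  ]
}
```

Leave `forceLoginOrgUUID` out of the same source, or Claude Code ignores this key.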

### `allowedProviders`

List the services a machine may reach Claude through, such as the Anthropic API, Amazon Bedrock, or an LLM gateway. A session on a provider that isn't listed is refused at startup, at login, and when it next contacts the API, so switching to an unlisted provider mid-session is refused too. The [refusal message](/docs/en/errors#managed-settings-dont-allow-this-api-provider) names what selected the provider and the steps to continue. Requires Claude Code v2.1.285 or later.

* **Scope**: [`Managed`](#scopes). A list set by the machine's own admin sources (MDM policies and managed settings files) keeps applying when server-managed settings also deliver one. A session may then use only the providers on both lists, so a server-managed list can narrow what the machine allows but never widen it. Which machine source's `allowedProviders` counts follows [how Claude Code combines managed sources](/docs/en/managed-settings#how-claude-code-combines-managed-sources). A list delivered through server-managed settings alone reaches only the sessions that [fetch server-managed settings](/docs/en/server-managed-settings#platform-availability).
* **Type**: array of strings, each one of:
  * `"anthropic"`: the Anthropic API on Anthropic's own host, through a claude.ai or Console sign-in or an API key. Pair it with [`forceLoginMethod`](#forceloginmethod) or [`forceLoginOrgUUID`](#forceloginorguuid) to also restrict the sign-in. Desktop's Cowork [on the user's machine](/docs/en/managed-settings#where-and-when-a-policy-applies) counts as `"anthropic"` when signed in to claude.ai, so if the machine's list omits `"anthropic"`, Cowork [is refused at start](/docs/en/errors#managed-settings-dont-allow-this-api-provider). Adding `"anthropic"` lets Cowork start, but it also allows direct Anthropic sessions.
  * `"bedrock"`: [Amazon Bedrock](/docs/en/amazon-bedrock)
  * `"vertex"`: [Google Cloud's Agent Platform](/docs/en/google-vertex-ai), formerly Vertex AI
  * `"foundry"`: [Microsoft Foundry](/docs/en/microsoft-foundry)
  * `"anthropicAws"`: [Claude Platform on AWS](/docs/en/claude-platform-on-aws)
  * `"anthropicGoogleCloud"`: [Claude Models on Google Cloud (Anthropic managed)](/docs/en/claude-models-on-google-cloud-anthropic-managed)
  * `"mantle"`: the Amazon Bedrock [Mantle endpoint](/docs/en/amazon-bedrock#use-the-mantle-endpoint). A session that [runs Mantle alongside the Invoke API](/docs/en/amazon-bedrock#run-mantle-alongside-the-invoke-api) uses both providers, so list `"bedrock"` and `"mantle"` together for it
  * `"customEndpoint"`: the Anthropic API or a cloud provider's API sent to another host, such as an [LLM gateway](/docs/en/llm-gateway) named by `ANTHROPIC_BASE_URL` or by a provider's endpoint variable such as `ANTHROPIC_BEDROCK_BASE_URL`. Claude Code admits it only for the exact value a managed [`env`](#env) block pins
  * `"gateway"`: a [Cloud gateway](/docs/en/claude-apps-gateway) sign-in
* **Default**: unset, so any provider can be used

```json managed-settings.json theme={null}
{
  "allowedProviders": ["anthropic", "bedrock"]
}
```

Each cloud provider's entry means that provider's own service, including its regional, FIPS, and private endpoints.

An entry Claude Code doesn't recognize as a provider name is dropped and reported, and the rest of the list stays enforced. With an empty list, or one whose every entry is unrecognized, Claude Code refuses every provider and doesn't start on the machine.
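To predict what a session may use, you can treat the lists as sets. This is a minimal sketch of the rules above, not Claude Code's implementation. The `effective_providers` function is hypothetical, and it assumes the session fetches server-managed settings:

```python
# Provider names from the Type list for allowedProviders.
KNOWN_PROVIDERS = {
    "anthropic", "bedrock", "vertex", "foundry", "anthropicAws",
    "anthropicGoogleCloud", "mantle", "customEndpoint", "gateway",
}


def effective_providers(machine_list=None, server_list=None):
    """Hypothetical helper. None stands for a source that doesn't set the key."""
    allowed = set(KNOWN_PROVIDERS)  # unset everywhere: any provider
    for provider_list in (machine_list, server_list):
        if provider_list is not None:
            # Intersecting drops unrecognized names and can only narrow the set.
            allowed &= set(provider_list)
    return allowed  # an empty set means every provider is refused


print(effective_providers(["anthropic", "bedrock"], ["bedrock", "vertex"]))  # {'bedrock'}
```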

#### Endpoints that need a pin in managed `env`

A pin is an endpoint variable's value set in a managed [`env`](#env) block. When a session sends a provider's traffic somewhere other than that provider's own service, Claude Code admits it only if the session's value is the same as the pin. These endpoints need one:

* **`"customEndpoint"` sessions**: the variable that names the host, such as `ANTHROPIC_BASE_URL`
* **Amazon Bedrock**: the AWS SDK's `AWS_ENDPOINT_URL`, `AWS_ENDPOINT_URL_BEDROCK`, and `AWS_ENDPOINT_URL_BEDROCK_RUNTIME` variables when they point outside Bedrock's own service. The session stays under `"bedrock"` rather than `"customEndpoint"`
* **A gateway sign-in's URL**: the [`forceLoginGatewayUrl`](#forcelogingatewayurl) value in the machine's own managed settings also counts as the pin

Which `env` blocks count as pins depends on where the list is set:

* **An administrator source on the machine sets a list**: only the `env` blocks of the machine's own administrator sources count
* **Only server-managed settings set a list**: an `env` value in those server-managed settings counts too

The list doesn't check a cloud provider's credential and tenancy variables, or network-path settings such as `HTTPS_PROXY` and certificates.
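The `env` pin rules can be sketched as an exact-match lookup. The function, its parameters, and the URL are hypothetical, and the sketch leaves out the `forceLoginGatewayUrl` case:

```python
def endpoint_is_pinned(variable, session_env, machine_env, server_env, machine_sets_list):
    """Hypothetical helper: does the session's value match a pin that counts?"""
    # A list set on the machine trusts only the machine's own env blocks.
    pin_sources = [machine_env] if machine_sets_list else [machine_env, server_env]
    value = session_env.get(variable)
    # Assumption: "the same as the pin" means an exact string match.
    return value is not None and any(env.get(variable) == value for env in pin_sources)


session = {"ANTHROPIC_BASE_URL": "https://llm-gateway.example.com"}  # placeholder URL
server = {"ANTHROPIC_BASE_URL": "https://llm-gateway.example.com"}

# The server-managed pin counts only when the machine sets no list of its own.
print(endpoint_is_pinned("ANTHROPIC_BASE_URL", session, {}, server, True))   # False
print(endpoint_is_pinned("ANTHROPIC_BASE_URL", session, {}, server, False))  # True
```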

### `allowNestedModelAccessUnderForceLogin`

Let `claude -p` commands in a self-hosted runner's sessions use [`--nested-model-access`](/docs/en/self-hosted-environments-reference#runner-cli-flags) on a host whose managed settings set [`forceLoginOrgUUID`](#forceloginorguuid), or set [`forceLoginMethod`](#forceloginmethod) to `"claudeai"`. Requires Claude Code v2.1.327 or later.

Set this key on runner hosts only. Any program on the machine can pose as the runner, so with this key set to `true`, `forceLoginOrgUUID` and `forceLoginMethod` aren't a security boundary.

* **Scope**: [`Managed`](#scopes). Set it in the MDM policy if the machine has one, otherwise in a managed settings file. If a [`policyHelper`](#policyhelper) supplies the machine's settings, set it in the helper's output. Claude Code ignores the key in server-managed settings and the [HKCU registry](/docs/en/managed-settings#where-each-mechanism-stores-the-policy).
* **Type**: Boolean
* **Default**: unset

This example allows nested model access on a host that restricts login to one organization:

```json managed-settings.json theme={null}
{
  "forceLoginOrgUUID": "xxxxxxxx-xxxx-xxxx-xxxx-xxxxxxxxxxxx",
  "allowNestedModelAccessUnderForceLogin": true
}
```

### `apiKeyHelper`

Run your own command to produce the credential Claude Code sends with model requests. Claude Code runs the command through the system shell, `/bin/sh` on macOS and Linux and `cmd` on Windows, and sends its output as both the `X-Api-Key` and `Authorization: Bearer` headers. Use it for dynamic or rotating credentials, such as short-lived tokens fetched from a vault.

* **Scope**: [`Any file`](#scopes)
* **Type**: string, a shell command line
* **Default**: unset, so Claude Code doesn't run a helper

```json settings.json theme={null}
{
  "apiKeyHelper": "/bin/generate_temp_api_key.sh"
}
```

Claude Code caches the value and reruns the command in these cases:

* After the cache lifetime, five minutes by default or the interval you set with [`CLAUDE_CODE_API_KEY_HELPER_TTL_MS`](/docs/en/env-vars).
* When a request to the Anthropic API, directly or through an [LLM gateway](/docs/en/llm-gateway), fails with `401` or `403`.
* When a request through an LLM gateway fails with `401`, but not `403`, and you set [`CLAUDE_CODE_SKIP_VERTEX_AUTH`](/docs/en/env-vars) for Google Cloud's Agent Platform, `CLAUDE_CODE_SKIP_ANTHROPIC_AWS_AUTH` for Claude Platform on AWS, or `CLAUDE_CODE_SKIP_MANTLE_AUTH` for Amazon Bedrock Mantle. Requires Claude Code v2.1.318 or later.
* Before sending a request to the Anthropic API, directly or through an LLM gateway, when the cached output is a JWT that expired after the helper produced it. Requires Claude Code v2.1.246 or later.

The last three cases apply only when the helper's output is the credential Claude Code sends and `ANTHROPIC_AUTH_TOKEN` isn't set.
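The four cases can be sketched as one decision, which helps when you work out why a helper did or didn't rerun. The function, its parameters, and the `target` values are hypothetical, not names Claude Code uses:

```python
DEFAULT_TTL_MS = 5 * 60 * 1000  # five minutes


def should_rerun_helper(age_ms, ttl_ms=DEFAULT_TTL_MS, *, status=None,
                        target="anthropic", jwt_expired_after_produced=False,
                        helper_is_credential=True, auth_token_set=False):
    """Hypothetical model of the apiKeyHelper rerun cases."""
    if age_ms > ttl_ms:  # after the cache lifetime
        return True
    # The remaining cases need the helper's output to be the credential in use.
    if not helper_is_credential or auth_token_set:
        return False
    if target == "anthropic":  # Anthropic API, direct or through an LLM gateway
        return status in (401, 403) or jwt_expired_after_produced
    if target == "gateway_skip_auth":  # gateway with a listed SKIP_*_AUTH variable set
        return status == 401
    return False


print(should_rerun_helper(1000, status=403))                              # True
print(should_rerun_helper(1000, status=403, target="gateway_skip_auth"))  # False
```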

In interactive sessions, when the command comes from project or local settings, Claude Code doesn't run it until you accept the workspace trust prompt. See [Credential management](/docs/en/authentication#credential-management).

### `awsAuthRefresh`

Run your own command, such as `aws sso login`, to refresh the credentials in your `.aws` directory when the ones Claude Code has for [Amazon Bedrock](/docs/en/amazon-bedrock) stop working. Claude Code checks the current credentials against STS first and runs the command only when that check fails, then reads the refreshed `.aws` directory.

When the check fails at the same time in several Claude Code processes that use the same command and credentials, such as separate terminals or IDE windows, one process runs the command and the rest wait for that run instead of starting their own. A process that has waited 60 seconds with a request pending runs the command itself. To turn off this coordination, set [`CLAUDE_CODE_DISABLE_AUTH_REFRESH_LOCK`](/docs/en/env-vars) to `1`.

* **Scope**: [`Any file`](#scopes)
* **Type**: string, a shell command line
* **Default**: unset, so Claude Code doesn't refresh AWS credentials for you

```json settings.json theme={null}
{
  "awsAuthRefresh": "aws sso login --profile myprofile"
}
```

Use this key when your refresh flow writes to `.aws`; use [`awsCredentialExport`](#awscredentialexport) when it prints credentials instead. See [advanced credential configuration](/docs/en/amazon-bedrock#advanced-credential-configuration).
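The check, wait, and timeout behavior can be sketched from one process's point of view. The function, its parameters, and its return values are hypothetical and only model the behavior described for this key:

```python
WAIT_LIMIT_SECONDS = 60


def refresh_action(sts_check_ok, other_process_refreshing=False,
                   waited_seconds=0, request_pending=False, lock_disabled=False):
    """Hypothetical model of what one process does about its AWS credentials."""
    if sts_check_ok:
        return "use current"  # the command runs only when the STS check fails
    if lock_disabled or not other_process_refreshing:
        return "run command"
    if request_pending and waited_seconds >= WAIT_LIMIT_SECONDS:
        return "run command"  # stop waiting for the other process
    return "wait"


print(refresh_action(False, other_process_refreshing=True, waited_seconds=10))  # wait
```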

### `awsCredentialExport`

Run your own command that prints AWS credentials as JSON, so Claude Code can call [Amazon Bedrock](/docs/en/amazon-bedrock) with credentials that don't live in your `.aws` directory. Claude Code accepts the `aws sts` output shape and the flat `aws configure export-credentials` shape, and scopes the credentials to its own Bedrock client. The shell commands Claude runs can still see your ambient credentials.

* **Scope**: [`Any file`](#scopes)
* **Type**: string, a shell command line
* **Default**: unset, so Claude Code uses the ambient AWS credential chain

```json settings.json theme={null}
{
  "awsCredentialExport": "/bin/generate_aws_grant.sh"
}
```

Unlike the [`awsAuthRefresh`](#awsauthrefresh) command, this command always runs when it's set: Claude Code doesn't check the ambient credentials first. See [advanced credential configuration](/docs/en/amazon-bedrock#advanced-credential-configuration).
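A minimal sketch of an export command that prints the `aws sts` output shape. `fetch_credentials` is a hypothetical stand-in for your own credential source, and its values are placeholders:

```python
#!/usr/bin/env python3
import json


def fetch_credentials():
    """Hypothetical placeholder: replace with a call to your credential source."""
    return {
        "AccessKeyId": "PLACEHOLDER_ACCESS_KEY_ID",
        "SecretAccessKey": "PLACEHOLDER_SECRET_ACCESS_KEY",
        "SessionToken": "PLACEHOLDER_SESSION_TOKEN",
        "Expiration": "2030-01-01T00:00:00+00:00",
    }


def sts_output(credentials):
    # The aws sts shape nests the fields under a top-level "Credentials" key.
    return json.dumps({"Credentials": credentials})


if __name__ == "__main__":
    print(sts_output(fetch_credentials()))
```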

### `customHeadersHelper`

Run your own command to generate HTTP headers, for a gateway that requires a short-lived token in an extra header. The command must print a JSON object of string values, such as `{"X-Workspace-Token": "abc123"}`. Sessions that get their provider from [Claude Desktop's configuration](https://claude.com/docs/third-party/claude-desktop/configuration) or the [Enterprise Admin Console](https://claude.com/docs/third-party/claude-desktop/admin-console-claude-code) ignore this key. Requires Claude Code v2.1.341 or later.

Claude Code adds the headers to model requests, including ones that don't go to your gateway. If you set the key in a [managed settings file or MDM policy](/docs/en/managed-settings#delivery-mechanisms), the headers also go on [Claude apps gateway](/docs/en/claude-apps-gateway#send-a-short-lived-token-in-an-extra-header) requests such as sign-in. Other traffic, such as MCP, WebFetch, plugin marketplace, and telemetry requests, doesn't carry the headers. Requests that carry the headers don't follow redirects.

* **Scope**: [`User or managed`](#scopes). If managed settings set [`ANTHROPIC_CUSTOM_HEADERS`](/docs/en/env-vars), Claude Code ignores this key outside managed settings. A command you set in the same managed settings file or MDM policy as [`forceLoginGatewayUrl`](#forcelogingatewayurl) takes precedence over [server-managed settings](/docs/en/server-managed-settings#settings-precedence).
* **Type**: string, an absolute executable path or a shell command line
* **Default**: unset

```json settings.json theme={null}
{
  "customHeadersHelper": "/usr/local/bin/gateway-headers.sh"
}
```
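A minimal sketch of a command this key could point to, assuming your gateway expects the `X-Workspace-Token` header. `fetch_token` is a hypothetical stand-in for your token service:

```python
#!/usr/bin/env python3
import json


def fetch_token():
    """Hypothetical placeholder: replace with a call to your token service."""
    return "abc123"


def build_headers(token):
    # The output must be a JSON object whose values are all strings.
    return json.dumps({"X-Workspace-Token": str(token)})


if __name__ == "__main__":
    print(build_headers(fetch_token()))  # {"X-Workspace-Token": "abc123"}
```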

#### When the `customHeadersHelper` command reruns

Claude Code caches the headers and reruns the command for a request in these cases:

* The headers are older than five minutes, or the interval you set with the [`CLAUDE_CODE_CUSTOM_HEADERS_HELPER_TTL_MS`](/docs/en/env-vars) environment variable
* A JSON Web Token (JWT) in the headers expires within 30 seconds, and had more than 30 seconds left when the command printed it
* The request fails with `401` or `403`. If the new headers differ, Claude Code resends the request once.
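The JWT case has two conditions, sketched here with hypothetical helpers. The sketch assumes the token carries a standard `exp` claim, takes times as Unix seconds, and doesn't verify the signature:

```python
import base64
import json

WINDOW_SECONDS = 30


def jwt_exp(token):
    """Hypothetical helper: read the exp claim without verifying the signature."""
    payload = token.split(".")[1]
    padded = payload + "=" * (-len(payload) % 4)  # JWTs omit base64url padding
    return json.loads(base64.urlsafe_b64decode(padded))["exp"]


def jwt_triggers_rerun(token, printed_at, now):
    """Hypothetical model of the JWT rerun case."""
    exp = jwt_exp(token)
    expiring_now = exp - now <= WINDOW_SECONDS
    was_fresh_when_printed = exp - printed_at > WINDOW_SECONDS
    return expiring_now and was_fresh_when_printed
```

Because of the second condition, a token that already had 30 seconds or less left when the command printed it never triggers this case.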

#### When the `customHeadersHelper` command fails

Your command fails if, for example, it exits with a nonzero code, takes longer than 30 seconds, or sets an `Authorization`, `Host`, `x-api-key`, `If-*`, or `anthropic-*` header.

What happens to requests depends on why the command ran:

* **A rerun after five minutes or [the interval you set](#when-the-customheadershelper-command-reruns)**: requests keep the previous headers
* **The first run, or a rerun for an expiring JWT, `401`, or `403`**: requests go out without the command's headers, and `/status` shows the error
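You can check your command's output before you deploy it. This hypothetical `header_problems` function covers only the output shape and the header names listed above, and it assumes names match case-insensitively, as HTTP header names do:

```python
import json

BLOCKED_NAMES = {"authorization", "host", "x-api-key"}
BLOCKED_PREFIXES = ("if-", "anthropic-")


def header_problems(output):
    """Hypothetical pre-deployment check; returns a list of problems found."""
    try:
        headers = json.loads(output)
    except json.JSONDecodeError:
        return ["output is not valid JSON"]
    if not isinstance(headers, dict):
        return ["output is not a JSON object"]
    problems = []
    for name, value in headers.items():
        lowered = name.lower()  # assumption: case-insensitive matching
        if lowered in BLOCKED_NAMES or lowered.startswith(BLOCKED_PREFIXES):
            problems.append(f"blocked header: {name}")
        if not isinstance(value, str):
            problems.append(f"non-string value: {name}")
    return problems


print(header_problems('{"Authorization": "Bearer abc123"}'))  # ['blocked header: Authorization']
```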

### `enforceAnthropicSignIn`

Require a claude.ai login on Anthropic's API, or an [Enterprise Admin Console](https://claude.com/docs/third-party/claude-desktop/admin-console-claude-code) sign-in. An Enterprise Admin Console sign-in meets the requirement only when you list your organization in [`forceLoginOrgUUID`](#forceloginorguuid) or [`allowedAdminConsoleOrgUUIDs`](#allowedadminconsoleorguuids) and leave [`policyHelper`](#policyhelper) unset. Requires Claude Code v2.1.329 or later.

The key also stops Claude Desktop sessions that run on a cloud provider or gateway, so read [Require the sign-in with managed settings](https://claude.com/docs/third-party/claude-desktop/admin-console-claude-code#require-the-sign-in-with-managed-settings) first.

* **Scope**: [`Managed`](#scopes). Set it in a managed settings file, where it applies even beneath server-managed settings. If the machine also has an MDM policy, set it there. Claude Code ignores the key in server-managed settings, HKCU, and policy helper output.
* **Type**: Boolean
* **Default**: unset

```json managed-settings.json theme={null}
{
  "forceLoginOrgUUID": "xxxxxxxx-xxxx-xxxx-xxxx-xxxxxxxxxxxx",
  "enforceAnthropicSignIn": true
}
```

### `forceLoginMethod`

Restrict which kind of account users can log in with, or send them to a [cloud gateway](/docs/en/claude-apps-gateway) to log in. To keep developers' claude.ai logins inside one organization, set this key in managed settings and pair it with [`forceLoginOrgUUID`](#forceloginorguuid).

If you set it to `"claudeai"` in any settings file, Claude Code also stops offering the [keyless Console sign-in](/docs/en/authentication#sign-in-without-an-api-key) in the sessions that file applies to. With `"console"` alone, people can still reach the keyless sign-in after a failed login. To stop Claude Code from offering it, see [Stop offering the keyless sign-in on managed machines](/docs/en/authentication#stop-offering-the-keyless-sign-in-on-managed-machines), which also lists what else `forceLoginOrgUUID` changes.

* **Scope**: [`Any file`](#scopes). Claude Code honors `"gateway"` from the same sources as [`forceLoginGatewayUrl`](#forcelogingatewayurl).
* **Type**: string, one of:
  * `"claudeai"`: claude.ai sign-in
  * `"console"`: Claude Console sign-in. For Claude Desktop's own sign-in, see [Restrict sign-in to Claude Console](/docs/en/desktop#restrict-sign-in-to-claude-console).
  * `"gateway"`: Claude Code sends people to a cloud gateway instead of a first-party login
* **Default**: unset, so developers pick a login method

```json settings.json theme={null}
{
  "forceLoginMethod": "claudeai"
}
```

The [VS Code extension](/docs/en/vs-code), the Agent SDK, `claude setup-token`, and `/install-github-app` apply the `forceLoginMethod` restriction. The terminal's interactive login screen, reached by `/login` or first-run onboarding, can pre-select the method without enforcing it. See [Restrict login to your organization](/docs/en/authentication#restrict-login-to-your-organization) for how each login path, environment credentials, and third-party providers are handled.

When a managed source on the machine sets `"gateway"`, Claude Code doesn't accept a leftover login, API key, or `apiKeyHelper` credential as a sign-in. See [Administrator policy requires a Cloud gateway sign-in](/docs/en/errors#administrator-policy-requires-a-cloud-gateway-sign-in) for the message each one produces.

These sessions don't need the gateway sign-in:

* A session where you select a cloud provider through `CLAUDE_CODE_USE_BEDROCK` or a similar environment variable
* A session whose host app supplies the provider, such as [Claude Desktop on 3P](https://claude.com/docs/third-party/claude-desktop/overview)

### `forceLoginGatewayUrl`

Set the gateway URL the `/login` Cloud gateway screen connects to, so people reach your [cloud gateway](/docs/en/claude-apps-gateway) without typing its address. The screen has no URL field: with this key set, it shows your gateway URL and connects when the person presses Enter; without it, it tells them to contact their IT administrator.

If you set this key or `forceLoginMethod: "gateway"` in a managed source on the machine, `/login` opens on the Cloud gateway screen with no login-method picker. See [Administrator policy requires a Cloud gateway sign-in](/docs/en/errors#administrator-policy-requires-a-cloud-gateway-sign-in) for what happens to a leftover first-party login or API key. Set both keys so the screen connects.

* **Scope**: [`User or managed`](#scopes). Read from a managed source on the machine: `managed-settings.json`, the macOS plist or Windows HKLM registry, or a policy helper. On a machine with none of those, Claude Code v2.1.295 or later also reads it from [user settings](/docs/en/claude-apps-gateway#set-the-gateway-url-in-user-settings). Claude Code ignores it in HKCU and server-managed settings.
* **Type**: string, a full URL including the scheme
* **Default**: unset

```json managed-settings.json theme={null}
{
  "forceLoginGatewayUrl": "https://claude-gateway.example.com"
}
```

If the value isn't a valid URL, the sign-in screen reports it, and the rest of the managed settings file still applies. See [Set the gateway URL](/docs/en/claude-apps-gateway#set-the-gateway-url).

### `forceLoginOrgUUID`

Set this key in a managed source to require claude.ai account logins to belong to an Anthropic organization that you list. Use a single UUID for one organization, or an array for several. From any settings file, Claude Code also uses a single UUID to pre-select that organization during a claude.ai or Claude Console login.

If you set the key in any settings file, Claude Code stops offering the [keyless Console sign-in](/docs/en/authentication#sign-in-without-an-api-key) in the sessions that file applies to.

* **Scope**: [`Any file`](#scopes). In a settings file that isn't a managed source, Claude Code doesn't check which organization a login belongs to, and a single UUID pre-selects the organization during login.
* **Type**: string for one UUID, or array of strings for several UUIDs
* **Default**: unset, so any organization can log in

This example accepts logins from either of two organizations without pre-selecting one:

```json managed-settings.json theme={null}
{
  "forceLoginOrgUUID": ["xxxxxxxx-xxxx-xxxx-xxxx-xxxxxxxxxxxx", "yyyyyyyy-yyyy-yyyy-yyyy-yyyyyyyyyyyy"]
}
```

If a managed source sets an empty array, or a value that isn't a string or an array of strings, users who sign in with an Anthropic account can't start Claude Code or complete a login. They see a message that names `forceLoginOrgUUID` and tells them to contact their administrator. A [`policyHelper`](#policyhelper) that emits a value of the wrong type [fails its run](#helper-failures) instead.
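How the value's type and source affect a claude.ai login can be sketched as follows. Both functions and the organization IDs are hypothetical, and the sketch leaves out `policyHelper` output and other login paths:

```python
def org_login_allowed(setting, org_uuid, from_managed_source):
    """Hypothetical model. None stands for an unset key."""
    if setting is None or not from_managed_source:
        return True  # only a managed source restricts the organization
    if isinstance(setting, str):
        return org_uuid == setting
    if isinstance(setting, list) and all(isinstance(item, str) for item in setting):
        return org_uuid in setting  # an empty array admits nobody
    return False  # wrong type in a managed source blocks the login


def preselected_org(setting):
    """Hypothetical model: only a single UUID pre-selects an organization."""
    return setting if isinstance(setting, str) else None


print(org_login_allowed(["org-a", "org-b"], "org-b", True))  # True (placeholder IDs)
print(preselected_org(["org-a", "org-b"]))                   # None
```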

See [Restrict login to your organization](/docs/en/authentication#restrict-login-to-your-organization) for how Claude Code treats Claude Console logins, the other login paths, and environment credentials.

### `gatewayInternalNetworks`

Declare the public IPv4 blocks that your organization numbers its internal network from, so `/login` accepts a [cloud gateway](/docs/en/claude-apps-gateway) there. Requires Claude Code v2.1.268 or later.

Without this key, `/login` accepts only gateways on private addresses. With it, `/login` also accepts a gateway inside a listed block, over a direct connection only. The machine's own address on that connection must be inside the same block.

* **Scope**: [`Managed`](#scopes). Read only from a source on the machine: `managed-settings.json`, the macOS plist or Windows HKLM registry, or a policy helper. Claude Code ignores it in HKCU and server-managed settings.
* **Type**: array of strings, at most four IPv4 CIDR blocks, each `/8` to `/32`, not overlapping one another, and none overlapping private space.
* **Default**: unset, so `/login` accepts only gateways on private addresses

```json managed-settings.json theme={null}
{
  "gatewayInternalNetworks": ["203.0.113.0/24"]
}
```

Replace the documentation range in the example with your own block. Claude Code refuses the documentation ranges, the ranges that VPN and NAT64 clients use locally, and reserved space that no network is numbered from, such as multicast.

If an entry is invalid, or the value isn't a list of strings, `/login` names the problem and refuses new gateway sign-ins on the machine until you fix the value. See [Allow a gateway on public address space you own](/docs/en/claude-apps-gateway#allow-a-gateway-on-public-address-space-you-own) for the full rules and what developers see.
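A partial check of your blocks, sketched with Python's `ipaddress` module. Both functions are hypothetical. The sketch uses the six ranges that count as private space, and it doesn't reject the documentation, VPN, NAT64, or reserved ranges that Claude Code also refuses:

```python
from ipaddress import IPv4Address, IPv4Network
from itertools import combinations

# Private space that a listed block must not overlap.
PRIVATE = [IPv4Network(b) for b in (
    "10.0.0.0/8", "172.16.0.0/12", "192.168.0.0/16",
    "127.0.0.0/8", "169.254.0.0/16", "100.64.0.0/10",
)]


def block_problems(entries):
    """Hypothetical check of the count, prefix, and overlap rules only."""
    if not isinstance(entries, list) or not all(isinstance(e, str) for e in entries):
        return ["value is not a list of strings"]
    try:
        networks = [IPv4Network(entry) for entry in entries]
    except ValueError:
        return ["entry is not an IPv4 CIDR block"]
    problems = []
    if len(networks) > 4:
        problems.append("more than four blocks")
    for net in networks:
        if net.prefixlen < 8:
            problems.append(f"{net} is wider than /8")
        if any(net.overlaps(private) for private in PRIVATE):
            problems.append(f"{net} overlaps private space")
    for first, second in combinations(networks, 2):
        if first.overlaps(second):
            problems.append(f"{first} overlaps {second}")
    return problems


def same_listed_block(entries, gateway_ip, machine_ip):
    """Hypothetical check: both ends of the connection sit in one listed block."""
    gateway, machine = IPv4Address(gateway_ip), IPv4Address(machine_ip)
    return any(gateway in net and machine in net for net in map(IPv4Network, entries))
```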

### `gcpAuthRefresh`

Run your own command to refresh Application Default Credentials for a Google Cloud provider, such as [Google Cloud's Agent Platform](/docs/en/google-vertex-ai), when Claude Code finds they've expired or can't be loaded.

When several Claude Code processes that use the same command and credentials, such as separate terminals or IDE windows, find the credentials expired at the same time, one process runs the command and the rest wait for that run instead of starting their own. A process that has waited 60 seconds with a request pending runs the command itself. To turn off this coordination, set [`CLAUDE_CODE_DISABLE_AUTH_REFRESH_LOCK`](/docs/en/env-vars) to `1`.

* **Scope**: [`Any file`](#scopes)
* **Type**: string, a shell command line
* **Default**: unset, so you refresh the credentials yourself

```json settings.json theme={null}
{
  "gcpAuthRefresh": "gcloud auth application-default login"
}
```

See [advanced credential configuration](/docs/en/google-vertex-ai#advanced-credential-configuration).

### `inferenceIdpOidc`

Have developers sign in to your [LLM gateway](/docs/en/llm-gateway) with their company accounts. See [Set up sign-in with company accounts](/docs/en/llm-gateway-rollout#set-up-sign-in-with-company-accounts). Requires Claude Code v2.1.347 or later.

* **Scope**: [`Managed`](#scopes). Read only from a source on the machine: `managed-settings.json`, the macOS plist, or the Windows HKLM registry. Claude Code ignores it in a per-user registry policy, in server-managed settings, and in [policy helper](#policyhelper) output.
* **Type**: object
* **Default**: unset, so developers authenticate with a [gateway credential](/docs/en/llm-gateway-connect#set-the-credential-variable)

This example sets the key together with the gateway's address, which must start with `https`:

```json managed-settings.json theme={null}
{
  "env": {
    "ANTHROPIC_BASE_URL": "https://llm-gateway.example.com"
  },
  "inferenceIdpOidc": {
    "clientId": "YOUR_CLIENT_ID",
    "issuer": "https://login.microsoftonline.com/YOUR_TENANT_ID/v2.0"
  }
}
```

This table lists the fields of the object.

| Field | Type | Description |
| :- | :- | :- |
| `clientId` | string | Required. The client ID that your identity provider gave you |
| `issuer` | string | Your identity provider's issuer URL. Required unless you set both `authorizationUrl` and `tokenUrl` |
| `authorizationUrl` | string | Your identity provider's authorization endpoint |
| `tokenUrl` | string | Your identity provider's token endpoint |
| `bearerTokenType` | string | Which token Claude Code sends to the gateway: `"id_token"`, the default, whose audience is your client ID, or `"access_token"`, whose audience is your gateway |
| `scopes` | string | The scopes to request, separated by spaces. Required when `bearerTokenType` is `"access_token"`. The default is `openid profile email offline_access` |
| `appendOfflineAccess` | Boolean | Whether to add `offline_access` to `scopes` when `bearerTokenType` is `"access_token"`. The default is `true` |
| `resource` | string | The gateway that the access token is for, sent as an RFC 8707 resource indicator |
| `redirectHost` | string | The host in the [redirect address](/docs/en/llm-gateway-rollout#set-up-sign-in-with-company-accounts): `"127.0.0.1"`, the default, or `"localhost"` |
| `redirectPort` | number | The port in the redirect address. By default, Claude Code picks a free port for each sign-in |
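Some fields are required only in combination with others. This sketch restates those dependencies and the scope defaults as code. Both functions and the `gateway.read` scope are hypothetical:

```python
DEFAULT_SCOPES = "openid profile email offline_access"


def oidc_problems(config):
    """Hypothetical check of the required-field rules in the table."""
    problems = []
    if not config.get("clientId"):
        problems.append("clientId is required")
    has_endpoints = config.get("authorizationUrl") and config.get("tokenUrl")
    if not config.get("issuer") and not has_endpoints:
        problems.append("set issuer, or both authorizationUrl and tokenUrl")
    if config.get("bearerTokenType") == "access_token" and not config.get("scopes"):
        problems.append("scopes is required for access_token")
    return problems


def requested_scopes(config):
    """Hypothetical model of how scopes and appendOfflineAccess combine."""
    scopes = config.get("scopes", DEFAULT_SCOPES).split()
    append = (config.get("bearerTokenType") == "access_token"
              and config.get("appendOfflineAccess", True))
    if append:
        scopes.append("offline_access")
    return " ".join(scopes)


# "gateway.read" is a placeholder scope name.
print(requested_scopes({"bearerTokenType": "access_token", "scopes": "gateway.read"}))
```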

In a session that uses company sign-in, Claude Code sends the gateway only that sign-in's token, and not the developer's own API key, auth token, `apiKeyHelper` output, or claude.ai login.

Claude Desktop ignores this key, and reads [one of the same name](https://claude.com/docs/third-party/claude-desktop/configuration#inferenceidpoidc) from its own configuration. If you select a cloud provider through a variable such as `CLAUDE_CODE_USE_BEDROCK`, Claude Code ignores `inferenceIdpOidc`.

### `otelHeadersHelper`

Run your own command to generate the headers Claude Code sends with OpenTelemetry exports over `http/protobuf` or `http/json`, for backends whose tokens rotate. Claude Code runs it at startup and periodically after that, and expects a JSON object of string header values on stdout.

* **Scope**: [`Any file`](#scopes)
* **Type**: string, an executable path or a shell command line
* **Default**: unset

```json settings.json theme={null}
{
  "otelHeadersHelper": "/bin/generate_otel_headers.sh"
}
```

Set the refresh interval with [`CLAUDE_CODE_OTEL_HEADERS_HELPER_DEBOUNCE_MS`](/docs/en/env-vars). See [Dynamic headers](/docs/en/monitoring-usage#dynamic-headers) for the script requirements and what happens when the helper fails.
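A minimal sketch of a helper, assuming your telemetry backend accepts a bearer token in the `Authorization` header. `fetch_telemetry_token` is a hypothetical stand-in for your token source:

```python
#!/usr/bin/env python3
import json


def fetch_telemetry_token():
    """Hypothetical placeholder: replace with a call to your token source."""
    return "PLACEHOLDER_TOKEN"


def otel_headers(token):
    # Assumption: the backend reads a bearer token from Authorization.
    return json.dumps({"Authorization": f"Bearer {token}"})


if __name__ == "__main__":
    # Print only the JSON object on stdout.
    print(otel_headers(fetch_telemetry_token()))
```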

## Updates and versioning

Choose an update channel. If you manage Claude Code for an organization, you can also pin the versions that developers can run. See [Update Claude Code](/docs/en/setup#update-claude-code).

### `autoUpdatesChannel`

Choose which [release channel](/docs/en/setup#configure-release-channel) background auto-updates and `claude update` follow. Set `"stable"` for a version that is typically about one week old and skips releases with major regressions, or `"latest"` for the most recent release.

* **Scope**: [`Any file`](#scopes). Set it in managed settings to enforce one channel across your organization.
* **Type**: string, one of:
  * `"latest"`: updates follow the most recent release
  * `"stable"`: updates follow a version that is typically about one week old and skips releases with major regressions
* **Default**: unset, so Claude Code follows `"latest"`

```json settings.json theme={null}
{
  "autoUpdatesChannel": "stable"
}
```

Claude Code writes `"stable"` to your user settings when you pick it under **Auto-update channel** in `/config`, and removes the key when you switch back to latest there. `claude install stable` and `claude install latest` also save the channel you name. Switching from `"latest"` to `"stable"` in `/config` asks whether to allow a downgrade or stay on your current version; staying sets [`minimumVersion`](#minimumversion).

Homebrew installs ignore this key: the `claude-code` cask tracks stable and `claude-code@latest` tracks latest, and `claude update` defers to `brew upgrade`.

To turn auto-updates off entirely, set [`DISABLE_AUTOUPDATER`](/docs/en/setup#disable-auto-updates) in `env`.

### `minimumVersion`

Keep background auto-updates and `claude update` from installing any version below the one you set. Claude Code writes this key for you when you choose to stay on your current version while switching channels in `/config`, and clears it when you switch back to `"latest"` there.

* **Scope**: [`Any file`](#scopes). Set this key in managed settings to pin an organization-wide minimum that user and project settings can't override.
* **Type**: string, a version number such as `"2.1.323"`; a value that isn't a valid version is ignored
* **Default**: unset

This example follows the stable channel and refuses to install any version below 2.1.323:

```json settings.json theme={null}
{
  "autoUpdatesChannel": "stable",
  "minimumVersion": "2.1.323"
}
```

This key only constrains updates. To make Claude Code refuse to start below a version, also set [`requiredMinimumVersion`](#requiredminimumversion). See [Pin a minimum version](/docs/en/setup#pin-a-minimum-version).

### `requiredMaximumVersion`

Set the newest Claude Code version your organization allows to start. When the running version is newer, Claude Code exits at startup and tells the user to install an approved version through your organization's approved method. Requires Claude Code v2.1.163 or later.

* **Scope**: [`Managed`](#scopes). Claude Code ignores the key elsewhere without a warning.
* **Type**: string, a three-part version number such as `"2.1.345"`; a value that isn't a valid version is ignored
* **Default**: unset, so no ceiling applies

This example blocks startup on versions above 2.1.345:

```json managed-settings.json theme={null}
{
  "requiredMaximumVersion": "2.1.345"
}
```

On native and npm installs, background auto-updates and `claude update` skip versions above the ceiling. `claude update`, `claude install`, and `claude doctor` keep working above the ceiling so users can recover. Pair this key with [`requiredMinimumVersion`](#requiredminimumversion) to enforce a range.

When the desktop app updates, its own copy of Claude Code can be newer than the ceiling, and [local sessions in the Code tab then don't start](/docs/en/desktop#version-above-your-organizations-limit). To keep that copy from changing on macOS and Windows, [turn off the desktop app's auto-updates](/docs/en/desktop#device-management-policies). The Microsoft Store still updates an install that came from it.

### `requiredMinimumVersion`

Set the oldest Claude Code version your organization allows to start. When the running version is older, Claude Code exits at startup and tells the user to update through your organization's approved method. The check runs at startup only, so a session that's already running continues. Requires Claude Code v2.1.163 or later.

* **Scope**: [`Managed`](#scopes). Claude Code ignores the key elsewhere without a warning.
* **Type**: string, a three-part version number such as `"2.1.285"`; a value that isn't a valid version is ignored
* **Default**: unset, so no floor applies

This example blocks startup on versions below 2.1.285:

```json managed-settings.json theme={null}
{
  "requiredMinimumVersion": "2.1.285"
}
```

`claude update`, `claude install`, and `claude doctor` keep working below the floor so users can recover. Pair this key with [`requiredMaximumVersion`](#requiredmaximumversion) to enforce a range.
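The startup check for a range can be sketched as follows. Both functions are hypothetical, and the sketch assumes a valid version is three numeric parts compared number by number:

```python
import re


def parse_version(value):
    """Hypothetical helper: return (major, minor, patch), or None if invalid."""
    # Assumption: a valid version is exactly three dot-separated numbers.
    if isinstance(value, str) and re.fullmatch(r"[0-9]+\.[0-9]+\.[0-9]+", value):
        return tuple(int(part) for part in value.split("."))
    return None


def can_start(running, required_minimum=None, required_maximum=None):
    """Hypothetical model; running must be a valid version string."""
    current = parse_version(running)
    floor = parse_version(required_minimum)    # None: unset or ignored
    ceiling = parse_version(required_maximum)  # None: unset or ignored
    if floor is not None and current < floor:
        return False
    if ceiling is not None and current > ceiling:
        return False
    return True  # both bounds are inclusive


print(can_start("2.1.300", "2.1.285", "2.1.345"))  # True
print(can_start("2.1.99", "2.1.285", "2.1.345"))   # False
```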

## Tools

Control specific tools in the [Claude Code desktop app](/docs/en/desktop). The terminal CLI ignores these keys. For the tools themselves, see [Tools available to Claude](/docs/en/tools-reference).

### `allowMobileSimulatorToolsOutsideSandbox`

Let Claude use its tools for the desktop app's iOS Simulator pane when managed settings require the [sandbox](/docs/en/sandboxing), that is, when they set `sandbox.enabled` to `true` and `sandbox.allowUnsandboxedCommands` to `false`. The desktop app reads this key; the terminal CLI ignores it. Requires Claude Desktop v5.1231.0 or later.

Builds and apps that Claude starts with these tools run outside the sandbox. See [Keep simulator tools on with a required sandbox](/docs/en/desktop-ios-simulator#keep-simulator-tools-on-with-a-required-sandbox) for where to set the key.

* **Scope**: [`Managed`](#scopes)
* **Type**: Boolean; only the Boolean `true` takes effect
* **Default**: unset, so Claude's simulator tools can be off where managed settings require the sandbox

```json managed-settings.json theme={null}
{
  "allowMobileSimulatorToolsOutsideSandbox": true
}
```

### `browserExternalPageTools`

Stop Claude from using its tools to read or act on external pages in the desktop app's [Browser pane](/docs/en/desktop#browse-external-sites). People in your organization can still open external sites themselves, and local dev server previews in the Code tab keep working with Claude's tools. The desktop app reads this key; the terminal CLI ignores it.

With the key set, Claude also can't use its tools on pages in the built-in browser in the desktop app's [Cowork and chat](/docs/en/desktop#external-browsing-settings-also-apply-to-cowork-and-chat), including localhost pages.

* **Scope**: [`Managed`](#scopes)
* **Type**: string, `"disabled"`; the desktop app also accepts `"disable"`, and either value in upper or lower case
* **Default**: unset, so Claude's tools work on external pages

```json managed-settings.json theme={null}
{
  "browserExternalPageTools": "disabled"
}
```

Any other value leaves Claude's tools on, and a non-empty string that isn't one of the two accepted values logs a warning. To block external sites for people and Claude alike, set [`disableBrowserExternalNavigation`](#disablebrowserexternalnavigation) instead. See [Restrict external browsing for your organization](/docs/en/desktop#restrict-external-browsing-for-your-organization).
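The value handling can be sketched as follows. The `page_tools_policy` function is hypothetical, and it assumes the two accepted values match in any letter case:

```python
ACCEPTED = {"disabled", "disable"}


def page_tools_policy(value):
    """Hypothetical model. Returns (tools_on, logs_warning)."""
    # Assumption: matching ignores letter case.
    if isinstance(value, str) and value.lower() in ACCEPTED:
        return False, False
    # Any other value leaves the tools on; only a non-empty string warns.
    return True, isinstance(value, str) and value != ""


print(page_tools_policy("disabled"))  # (False, False)
print(page_tools_policy("off"))       # (True, True)
```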

### `disableBrowserExternalNavigation`

Turn off external browsing in the desktop app's [Browser pane](/docs/en/desktop#browse-external-sites) for people and Claude alike. Localhost dev server previews in the Code tab keep working. In the desktop app's [Cowork and chat](/docs/en/desktop#external-browsing-settings-also-apply-to-cowork-and-chat), the built-in browser is off for people and Claude. The Browser pane's HTML previews in SSH and WSL sessions still open, but they [don't run scripts](/docs/en/desktop#turn-off-scripts-in-ssh-and-wsl-previews-for-your-organization). The desktop app reads this key; the terminal CLI ignores it.

With the key set to `true`, the [**Files** pane](/docs/en/desktop#open-and-edit-files) in SSH and WSL sessions opens HTML files as code. This behavior requires Claude Desktop v7.37095.0 or later.

* **Scope**: [`Managed`](#scopes)
* **Type**: Boolean; only the JSON Boolean `true` takes effect
  * `true`: the desktop app turns off external browsing in the Browser pane for people and Claude alike; localhost previews in the Code tab keep working
  * `false`: external browsing stays on
* **Default**: unset, so external browsing is on

```json managed-settings.json theme={null}
{
  "disableBrowserExternalNavigation": true
}
```

The desktop app ignores any other value, and a value that isn't a Boolean, such as the string `"true"` or `1`, also logs a warning. To leave external browsing on but keep Claude's tools off external pages, set [`browserExternalPageTools`](#browserexternalpagetools) instead. See [Restrict external browsing for your organization](/docs/en/desktop#restrict-external-browsing-for-your-organization).
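
Because a quoted `"true"` or a `1` is easy to deploy by mistake, you might check the file before you ship it. This is a minimal sketch of the rules above, not the desktop app's own code; the `check_setting` helper is hypothetical.

```python
import json

KEY = "disableBrowserExternalNavigation"


def check_setting(raw: str) -> tuple[bool, bool]:
    """Hypothetical helper: return (external browsing off, warning expected)."""
    settings = json.loads(raw)
    if KEY not in settings:
        return False, False  # unset: external browsing stays on, no warning
    value = settings[KEY]
    # Compare with `is`, because 1 == True in Python and only the JSON Boolean counts.
    takes_effect = value is True
    warns = not isinstance(value, bool)
    return takes_effect, warns


print(check_setting('{"disableBrowserExternalNavigation": true}'))    # (True, False)
print(check_setting('{"disableBrowserExternalNavigation": "true"}'))  # (False, True)
```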

If the computer that runs the desktop app receives no other Claude Code managed settings, also set [`parentSettingsBehavior`](#parentsettingsbehavior) to `"merge"` in the managed settings that you create. On Windows, if you create a managed settings file, users also lose WSL sessions until you [allow them](/docs/en/admin-setup#wsl-sessions-in-claude-code-desktop). See [Turn off scripts in SSH and WSL previews for your organization](/docs/en/desktop#turn-off-scripts-in-ssh-and-wsl-previews-for-your-organization) for the reasons.

### `disableMobileSimulatorTools`

Block Claude's tools for the desktop app's [iOS Simulator pane](/docs/en/desktop-ios-simulator#turn-off-simulator-access). Users can still use the pane manually, and nobody can turn the tools back on from inside the app. The desktop app reads this key; the terminal CLI ignores it.

* **Scope**: [`Managed`](#scopes)
* **Type**: Boolean; only the JSON Boolean `true` takes effect
  * `true`: the desktop app blocks Claude's tools for the iOS Simulator pane
  * `false`: Claude's simulator tools follow each person's settings toggle in the desktop app, unless [another organization setting](/docs/en/desktop-ios-simulator#turn-off-simulator-access) turns them off
* **Default**: unset, so Claude's simulator tools follow each person's settings toggle unless another organization setting turns them off

```json managed-settings.json theme={null}
{
  "disableMobileSimulatorTools": true
}
```

## Privacy and telemetry

Control how long Claude Code keeps session data and what it sends. The switches that turn off usage metrics and error reports are environment variables: set `DISABLE_TELEMETRY`, `DISABLE_ERROR_REPORTING`, or `CLAUDE_CODE_DISABLE_NONESSENTIAL_TRAFFIC` in the [`env`](#env) key or in the shell. [Telemetry services](/docs/en/data-usage#telemetry-services) says what each one stops. To turn off the session survey from a settings file, use the [`feedbackSurveyRate`](#feedbacksurveyrate) key.
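
One way to set these variables on several machines is a script that adds them to the `env` key without overwriting the rest of the file. This is a minimal sketch: the `add_env` helper is hypothetical, and it assumes `"1"` is the value that turns each switch on.

```python
import json
from pathlib import Path

# Assumption: "1" turns each switch on.
OPT_OUT = {"DISABLE_TELEMETRY": "1", "DISABLE_ERROR_REPORTING": "1"}


def add_env(path: Path, variables: dict[str, str]) -> dict:
    """Hypothetical helper: merge variables into the `env` key of a settings file."""
    settings = json.loads(path.read_text(encoding="utf-8")) if path.exists() else {}
    # Keep existing variables; only the named ones are added or replaced.
    settings.setdefault("env", {}).update(variables)
    path.parent.mkdir(parents=True, exist_ok=True)
    path.write_text(json.dumps(settings, indent=2) + "\n", encoding="utf-8")
    return settings
```

For example, `add_env(Path.home() / ".claude" / "settings.json", OPT_OUT)` updates your user settings file.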

### `attributionProject`

Set this key so that your organization's usage reports group your Claude Code usage under a claude.ai Project. Requires Claude Code v2.1.305 or later. To report usage by Project, your organization needs a Claude Enterprise plan and must be [eligible for Project tags](https://support.claude.com/en/articles/18251257-track-spend-by-cost-code-with-project-tags).

Claude Code sends this key's Project to Anthropic only in a session that meets all of these conditions:

* You signed in with your claude.ai account
* Claude Code uses the Anthropic API directly, not through an LLM gateway, a [Claude apps gateway](/docs/en/claude-apps-gateway), or a custom `ANTHROPIC_BASE_URL`, and isn't set to use Amazon Bedrock, Claude Platform on AWS, Google Cloud's Agent Platform, or Microsoft Foundry
* The session isn't a [cloud session](/docs/en/claude-code-on-the-web), which has [its own rule](#which-source-sets-the-project)
* [`CLAUDE_CODE_ATTRIBUTION_HEADER`](/docs/en/env-vars#variables) isn't set to `0`

For a Project whose address has a UUID after `/project/`, such as `https://claude.ai/project/<uuid>`, set the key to that UUID.

For a Project whose address has an ID that starts with `chan_` after `/project/`, use that ID, stopping at any question mark. Requires Claude Code v2.1.318 or later.
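
If you script this step, the two address rules can be sketched as follows. The `project_id_from_url` helper and the `chan_example123` ID are hypothetical, and the check is only a rough shape test, not Claude Code's own validation.

```python
from urllib.parse import urlparse
from uuid import UUID


def project_id_from_url(url: str) -> str:
    """Hypothetical helper: return the value to use for `attributionProject`."""
    path = urlparse(url).path  # the path excludes the question mark and what follows
    _, found, rest = path.partition("/project/")
    if not found:
        raise ValueError(f"no /project/ segment in {url}")
    candidate = rest.split("/")[0]
    if not candidate.startswith("chan_"):
        UUID(candidate)  # raises ValueError when the segment isn't a UUID
    return candidate


# chan_example123 is a made-up ID.
print(project_id_from_url("https://claude.ai/project/chan_example123?tab=1"))  # chan_example123
```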

For a Project at `https://claude.ai/project/4b1d7e2a-9c3f-4e8a-b6d1-2f5a7c9e0b13`, add this to `~/.claude/settings.json` to use it for your own sessions by default:

```json ~/.claude/settings.json theme={null}
{
  "attributionProject": "4b1d7e2a-9c3f-4e8a-b6d1-2f5a7c9e0b13"
}
```

The next time you start an interactive session, a line at startup names the Project and the file it came from:

```text theme={null}
This session names claude.ai Project 4b1d7e2a-9c3f-4e8a-b6d1-2f5a7c9e0b13 for usage reports (~/.claude/settings.json)
```

If the line shows a UUID, check that it matches the address of a Project you can open. No startup line appears in any `claude -p` or SDK run.

* **Scope**: [`Any file`](#scopes)
* **Type**: string, a Project UUID or Project ID; on a Claude apps gateway, a billing group
* **Default**: unset, so your usage is reported under a Project only if another [source](#which-source-sets-the-project) names one, such as your organization's default from [`attributionProjectPolicy`](#attributionprojectpolicy)

To use the key from a repository's own settings files, [trust the repository's folder](/docs/en/permissions#project-allow-rules-and-workspace-trust), or a folder above it whose trust covers it. `claude -p` and SDK runs read this key from a repository's files only if that trust is already in place.

#### Set the claude.ai Project for a session

To report this session's usage under a claude.ai Project, run `/project` with the Project's address or ID, such as `/project https://claude.ai/project/4b1d7e2a-9c3f-4e8a-b6d1-2f5a7c9e0b13`. Run `/project` alone to see the current Project. The Project you set applies until Claude Code restarts, unless [another source takes precedence](#which-source-sets-the-project). On v2.1.347 or later, a [background session](/docs/en/agent-view) keeps that Project across restarts. Before v2.1.347, the Project stopped applying when you moved the session to the background.

The `/project` command requires Claude Code v2.1.345 or later, [feature-flag fetching](/docs/en/env-vars#features-that-need-feature-flag-fetching), and a session that meets the [requirements for sending the Project](#attributionproject). It's available on Enterprise plans, depending on your organization's [data and compliance setup](https://support.claude.com/en/articles/18251257-track-spend-by-cost-code-with-project-tags).

You can save or clear a Project you set with `/project`:

* **Save it**: in the terminal, run `/project <id> --save` to keep the Project for later sessions started in the same folder. Sessions in other folders of the repository can use it too. The command's confirmation says which ones do.
* **Clear it**: run `/project clear` to stop using the Project. If you saved it, run `/project clear --save` in the same folder.

To apply a Project to a one-shot `claude -p` run or to [teammates in split panes](/docs/en/agent-teams#choose-a-display-mode), set the `CLAUDE_CODE_ATTRIBUTION_PROJECT` environment variable to the Project's ID before you start Claude Code.
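
From a script, you might set the variable only for the child process so it doesn't affect other runs. This is a minimal sketch that assumes `claude` is on your `PATH`; both helper functions are hypothetical.

```python
import os
import subprocess


def project_env(project_id: str) -> dict[str, str]:
    """Hypothetical helper: copy the current environment and add the Project ID."""
    return {**os.environ, "CLAUDE_CODE_ATTRIBUTION_PROJECT": project_id}


def run_once(prompt: str, project_id: str) -> str:
    """Hypothetical helper: run `claude -p` once and return its output."""
    result = subprocess.run(
        ["claude", "-p", prompt],  # assumes `claude` is on PATH
        env=project_env(project_id),
        capture_output=True,
        text=True,
        check=True,  # raise if the command exits non-zero
    )
    return result.stdout
```

For example, `run_once("Summarize this repository", "4b1d7e2a-9c3f-4e8a-b6d1-2f5a7c9e0b13")` names that Project for a single run.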

#### Usage through a Claude apps gateway

Usage reports can't show Claude apps gateway usage by Project. If your administrator set `admin.billing_group_tag`, set `attributionProject` to one of your IdP groups to log your spend under that billing group. Requires v2.1.327 or later on the gateway and your machine.

The gateway receives the value even when `CLAUDE_CODE_ATTRIBUTION_HEADER` is `0`, and removes it before forwarding the request. In a gateway session, Claude Code skips the Project ID check.

#### Which source sets the Project

In a [cloud session](/docs/en/claude-code-on-the-web), Claude Code sends only the Project that Anthropic's servers assign. Sending it requires Claude Code v2.1.332 or later in the session's environment. If the session doesn't meet the [sign-in, Anthropic API, or `CLAUDE_CODE_ATTRIBUTION_HEADER` requirement](#attributionproject), Claude Code might not send a Project.

In other sessions, when more than one place names a Project, Claude Code sends the first of these with a valid value:

1. For a [Remote Control](/docs/en/remote-control) session running a claude.ai [Project's thread](/docs/en/claude-projects#run-a-thread-on-your-own-computer), the Project that Anthropic's servers assign
2. The [`CLAUDE_CODE_ATTRIBUTION_PROJECT`](/docs/en/env-vars#variables) environment variable
3. A Project you set with [`/project`](#set-the-claude-ai-project-for-a-session), unless your administrator set `attributionProject` in managed settings
4. The highest-precedence [settings file](/docs/en/settings#settings-precedence) that sets `attributionProject`. If that value isn't a valid Project ID, Claude Code skips the lower files and goes to the organization default.
5. Your organization's default from `attributionProjectPolicy`
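
The order above can be sketched as a small model, which shows why an invalid value in a higher settings file falls through to the organization default rather than to a lower file. This isn't Claude Code's implementation: the function names are hypothetical, and treating any UUID or `chan_` string as valid is an assumption.

```python
from uuid import UUID

KEY = "attributionProject"


def is_valid(value) -> bool:
    """Assumption: a valid value is a UUID or starts with chan_."""
    if not isinstance(value, str):
        return False
    if value.startswith("chan_"):
        return True
    try:
        UUID(value)
    except ValueError:
        return False
    return True


def resolve_project(server, env_var, slash_command, files, org_default):
    """Hypothetical model. `files` holds (scope, settings) pairs, highest precedence first."""
    # A managed value disables the /project source (step 3).
    locked = any(scope == "managed" and KEY in s for scope, s in files)
    # Only the highest file that sets the key counts, valid or not (step 4).
    from_file = next((s[KEY] for _, s in files if KEY in s), None)
    candidates = [server, env_var, None if locked else slash_command, from_file, org_default]
    return next((c for c in candidates if is_valid(c)), None)


# All IDs here are made up.
files = [("local", {KEY: "not-an-id"}), ("user", {KEY: "chan_user"})]
print(resolve_project(None, None, None, files, "chan_org"))  # chan_org
```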

If you start Claude Code in a subfolder of your Git checkout, a Project set in that subfolder's `.claude/settings.json` takes precedence over any set in the checkout's root folder. If the subfolder sets none, Claude Code can use one from `.claude/settings.json` in the folders above, up to that root folder. Other keys don't get this upward search. Requires Claude Code v2.1.339 or later.

On Linux and macOS, Claude Code skips the repository's settings files above the subfolder you started in if another operating system account owns the repository.

#### Fix startup line problems in an interactive session

Use the following fixes when the startup line shows a warning or doesn't appear:

* **The line also says `ignored the invalid`**: the value it names isn't valid, so Claude Code used the next source in [the order of sources](#which-source-sets-the-project). Correct that value.
* **The line starts with `No claude.ai Project for usage reports`**: the value it names isn't a Project UUID or Project ID. Copy the ID from the Project's address again, the part after `/project/` and before any question mark. If the line says to ask your administrator, ask them to correct the value in managed settings or the organization default.
* **No line appears**: the session can't send a Project, or nothing names one. Check your Claude Code version and the [requirements for sending the Project](#attributionproject), then check that one of the [sources](#which-source-sets-the-project) holds a value that isn't empty.

### `attributionProjectPolicy`

Set your organization's default Project for usage reports. Claude Code sends the default under the same conditions as [`attributionProject`](#attributionproject), unless an [earlier source](#which-source-sets-the-project) has a valid value. Requires Claude Code v2.1.305 or later.

* **Scope**: [`Managed`](#scopes). Claude Code ignores the key in user, project, and local settings and in `--settings`. On Windows, Claude Code also ignores the key in the user-writable HKCU registry.
* **Type**: object with one field:
  * `default`: string, the Project's UUID or ID
* **Default**: none

```json managed-settings.json theme={null}
{
  "attributionProjectPolicy": {
    "default": "0189c4f2-7d3a-7b1e-9c5d-2f6a8b0e1d34"
  }
}
```

Usage by Project is [self-reported](https://support.claude.com/en/articles/18251257-track-spend-by-cost-code-with-project-tags#h_b16fc7dd98): developers can choose the Project, and Anthropic doesn't check that their work belongs to it. If Claude Code sends a Project that someone can't open in claude.ai, their usage might be reported with no Project.

To stop developers from choosing a different Project with their settings files or `--settings`, set `attributionProject` in managed settings. They can still choose one by setting [`CLAUDE_CODE_ATTRIBUTION_PROJECT`](/docs/en/env-vars#variables) before they start Claude Code.

### `cleanupPeriodDays`

Set how many days Claude Code keeps [session transcripts and other application data](/docs/en/claude-directory#cleaned-up-automatically) before deleting them. Claude Code deletes them in a background sweep that it [sometimes delays or skips](/docs/en/monitoring-usage#retention-sweep-event), so files can outlast this period. The sweep deletes transcripts without showing a message, and a deleted session no longer appears in the [`/resume`](/docs/en/sessions#resume-a-session) picker.

By default, Claude Code keeps transcripts past this period for sessions you started or last continued in Claude Desktop or Cowork, regardless of the value you set for this key outside managed settings. This period [still applies to them in some cases](/docs/en/claude-directory#cleaned-up-automatically), such as under the HIPAA configuration.

* **Scope**: [`Any file`](#scopes)
* **Type**: number of days, a whole number, minimum `1`
* **Default**: `30`

```json settings.json theme={null}
{
  "cleanupPeriodDays": 20
}
```

Setting `0` fails validation, so pick a large value such as `3650` for long retention. To stop Claude Code from writing transcripts at all, see [Plaintext storage](/docs/en/claude-directory#plaintext-storage).

### `desktopSessionCleanupPeriodDays`

Set an age limit in days for the transcripts of sessions you started or last continued in Claude Desktop's Code tab. By default, Claude Code [keeps those transcripts at any age](/docs/en/claude-directory#code-tab-transcript-retention), except in cases such as when you delete a session in Claude Desktop. For the limit to cover sessions that the Code tab still lists, you need Claude Desktop v4.16336.0 or later.

Claude Code deletes each transcript once its modification time is older than both this limit and [`cleanupPeriodDays`](#cleanupperioddays). With `cleanupPeriodDays` at its default of 30, a value of `7` still keeps transcripts for 30 days. For the cases where the `cleanupPeriodDays` setting applies instead, see [Code tab transcript retention](/docs/en/claude-directory#code-tab-transcript-retention). For Cowork, see [Cowork transcript retention](/docs/en/claude-directory#cowork-transcript-retention).

* **Scope**: [`User or managed`](#scopes)
* **Type**: number of days, a whole number, minimum `0`
* **Default**: `0`, which sets no age limit

```json settings.json theme={null}
{
  "desktopSessionCleanupPeriodDays": 90
}
```

Transcripts of old sessions that the Code tab already lists can stay for up to this limit or `cleanupPeriodDays`, whichever is longer, counted from the day the limit takes effect.
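
Being older than both limits is the same as being older than the larger one. This minimal sketch models only that basic rule; `past_limit` is a hypothetical function, and it ignores the exceptions and sweep delays described in the linked pages.

```python
def past_limit(age_days: float, desktop_limit: int, cleanup_period: int = 30) -> bool:
    """Hypothetical model: is a Code tab transcript old enough to delete?"""
    if desktop_limit == 0:
        return False  # 0 sets no age limit
    # The transcript must be older than both limits, so the larger one decides.
    return age_days > max(desktop_limit, cleanup_period)


print(past_limit(20, desktop_limit=7))   # False: the 30-day default still applies
print(past_limit(95, desktop_limit=90))  # True
```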

### `feedbackDrafts`

> [!WARNING]
>
> Removed on December 7, 2026, together with [Claude-drafted feedback](/docs/en/tools-reference#sendfeedback-tool-behavior).

### `feedbackSurveyRate`

Set the probability that the [session quality survey](/docs/en/data-usage#session-quality-surveys) appears when a session is eligible for it. Set `0` to keep the survey from appearing.

* **Scope**: [`Any file`](#scopes)
* **Type**: number between `0` and `1`
* **Default**: unset, so Claude Code uses the rate Anthropic sets remotely, or its built-in rate of `0.005` on Amazon Bedrock, Google Cloud's Agent Platform, and Microsoft Foundry, which don't receive remote configuration
* **Per-session overrides**: [`CLAUDE_CODE_DISABLE_FEEDBACK_SURVEY`](/docs/en/env-vars) set to `1` turns the survey off for one session, regardless of the rate this key sets

```json settings.json theme={null}
{
  "feedbackSurveyRate": 0.05
}
```

The same rate applies to the survey in the VS Code extension.

### `skipWebFetchPreflight`

Skip the [WebFetch domain safety check](/docs/en/data-usage#webfetch-domain-safety-check), which sends each requested hostname to `api.anthropic.com` before fetching. Set `true` in environments that block traffic to Anthropic, such as Amazon Bedrock, Google Cloud's Agent Platform, or Microsoft Foundry deployments with restrictive egress.

* **Scope**: [`Any file`](#scopes)
* **Type**: Boolean
  * `true`: Claude Code skips the WebFetch domain safety check
  * `false`: the check runs
* **Default**: unset, so the check runs

```json settings.json theme={null}
{
  "skipWebFetchPreflight": true
}
```

With the check skipped, WebFetch attempts any URL without consulting the blocklist, so pair it with [`WebFetch` permission rules](/docs/en/permissions#webfetch) if you need to restrict which domains WebFetch can fetch.
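
One way to pair the two is to generate the key and the rules together from domain lists. This is a minimal sketch: the `webfetch_settings` helper and the domains are hypothetical, and it assumes the `WebFetch(domain:...)` rule form, so confirm the syntax on the permissions page.

```python
import json


def webfetch_settings(allowed: list[str], denied: list[str]) -> dict:
    """Hypothetical helper: skip the preflight check and add per-domain rules."""
    return {
        "skipWebFetchPreflight": True,
        "permissions": {
            # Assumption: rules take the form WebFetch(domain:<host>).
            "allow": [f"WebFetch(domain:{host})" for host in allowed],
            "deny": [f"WebFetch(domain:{host})" for host in denied],
        },
    }


# Placeholder domains.
settings = webfetch_settings(["docs.example.com"], ["blocked.example.com"])
print(json.dumps(settings, indent=2))
```

An allow rule approves the listed domain; it doesn't block the domains you leave off the list.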

## Enterprise and managed settings

Keys an organization uses to compute, refresh, and combine managed settings. See [Deploy managed settings](/docs/en/managed-settings).

### `disableSideloadFlags`

Reject the `--plugin-dir`, `--plugin-url`, `--agents`, and `--mcp-config` CLI flags at startup, which users could otherwise pass to bypass the [plugin marketplace allowlist](#strictknownmarketplaces) for a single run. Requires Claude Code v2.1.193 or later.

* **Scope**: [`Managed`](#scopes)
* **Type**: Boolean
  * `true`: Claude Code rejects those flags at startup and exits with an error naming them, except as the [`allowedMcpConfigFlagServers`](#allowedmcpconfigflagservers) setting allows. In [cloud sessions](/docs/en/claude-code-on-the-web), Claude Code instead starts the session and ignores server-delivered `--mcp-config` entries, with exceptions such as in-process `type: "sdk"` entries and a [Claude Tag](/docs/en/claude-tag) session's Slack tools. On v2.1.301 or later, [a self-hosted runner's repository tools](/docs/en/self-hosted-environments-configuration#turn-off-built-in-session-tools) are also exempt
  * `false`: Claude Code accepts those flags
* **Default**: `false`

```json managed-settings.json theme={null}
{
  "disableSideloadFlags": true
}
```

Claude Code still accepts a `--mcp-config` whose servers are all in-process `type: "sdk"` entries, so the VS Code extension keeps working. Users can still add servers with `claude mcp add` or a `.mcp.json` file; for per-server control, set [`allowedMcpServers`](/docs/en/managed-mcp) as well. Requires Claude Code v2.1.193 or later.

To let an app such as Xcode start Claude Code, list the app's MCP server in the [`allowedMcpConfigFlagServers`](#allowedmcpconfigflagservers) setting.

`disableSideloadFlags` also rejects plugin folders from these sources:

* **The [`CLAUDE_CODE_PLUGIN_DIRS`](/docs/en/env-vars#variables) environment variable**: when the variable names a plugin folder, Claude Code exits at startup with an error that names the variable and says to unset it. Requires Claude Code v2.1.280 or later
* **The Agent SDK [`addPlugins`](/docs/en/agent-sdk/typescript#load-more-plugin-folders-with-addplugins) option**: when an application passes plugin folders to `reloadPlugins()` in `addPlugins`, that call fails with an error. The session keeps running with the plugins it already had. Requires Claude Code v2.1.301 or later

In cloud sessions, Claude Code also ignores MCP updates that the server delivers mid-session, which is the path behind cloud session configuration and the SDK `setMcpServers()` calls that reach those sessions. The entries that are exempt at startup are exempt from this too. Before v2.1.268, Claude Code also removed a Claude Tag session's Slack tools, both at startup and mid-session. Before v2.1.239, a server-delivered `--mcp-config` blocked a cloud session from starting.

The desktop app manages some plugins itself, including plugins synced from claude.ai and plugins your organization deploys through the app. If you deploy this key to a device through MDM, OS-level policy, or a managed settings file, the desktop app doesn't pass those plugins to the following sessions on that device:

* **[Code sessions on the user's machine](/docs/en/desktop#environment-configuration)**: they also start without the skills enabled for the user's claude.ai account. Plugins that Claude Code installs from marketplaces in your managed settings still load. In [Claude Desktop on 3P](https://claude.com/docs/third-party/claude-desktop/overview), MCP servers from plugins you deploy to the device's `org-plugins` directory stay available too, because the desktop app connects to them itself. Before Claude Desktop v1.37937.0, these sessions failed at startup instead.
* **[Cowork sessions on the user's machine](/docs/en/managed-settings#where-and-when-a-policy-applies)**: the skills inside those plugins and the skills enabled for the user's claude.ai account stay available. In [Claude Desktop on 3P](https://claude.com/docs/third-party/claude-desktop/overview), MCP servers from plugins you deploy to the device's `org-plugins` directory stay available too, because the desktop app connects to them itself. Before Claude Desktop v1.44121.0, these sessions failed at startup instead.

### `disableWindowsBashCommandSplit`

On Windows, stop Claude Code from splitting a long [Bash command](/docs/en/tools-reference#bash-tool-behavior) into multiple arguments on the Git Bash command line. Set this key to `true` if your endpoint security tools match text in process command lines. A security tool can miss text in a split command, such as text that spans two arguments. Requires Claude Code v2.1.319 or later.

* **Scope**: [`Managed`](#scopes)
* **Type**: Boolean
  * `true`: Claude Code passes a long command as a single argument, where it can be truncated
  * `false`: the key doesn't stop the split. When Claude Code splits a long command, Git Bash reassembles it before running it.
* **Default**: `false`

```json managed-settings.json theme={null}
{
  "disableWindowsBashCommandSplit": true
}
```

Without the split, Bash commands of about 7,000 characters or more can be truncated, as can shorter commands with many quotes.

A truncated command usually fails with a syntax error in the Bash tool's output, such as `unexpected EOF while looking for matching`. If a long command fails with a syntax error, have the developer ask Claude to break it into shorter commands.

### `forceRemoteSettingsRefresh`

Block CLI startup until Claude Code has freshly fetched [server-managed settings](/docs/en/server-managed-settings). If the fetch fails, Claude Code exits instead of continuing with cached or no settings.

When you leave the key unset, developers might start a session [before the fetch succeeds](/docs/en/server-managed-settings#fetch-and-caching-behavior). A Cloud gateway session waits, and exits if the gateway can't be reached.

* **Scope**: [`Managed`](#scopes). Claude Code honors a `true` from any admin-controlled managed source, even one that isn't the highest-priority source.
* **Type**: Boolean
  * `true`: Claude Code blocks startup until it has freshly fetched server-managed settings, and exits if the fetch fails
  * `false`: developers might start a session before the fetch succeeds
* **Default**: `false`

To apply the block the first time a developer starts Claude Code, before any server-managed settings arrive, set the key in an MDM profile or the managed settings file:

```json managed-settings.json theme={null}
{
  "forceRemoteSettingsRefresh": true
}
```

A session that [doesn't fetch server-managed settings](/docs/en/server-managed-settings#platform-availability) starts without waiting. The `claude auth` subcommands are exempt, so users can re-authenticate when expired credentials cause the fetch to fail. See [Enforce fail-closed startup](/docs/en/server-managed-settings#enforce-fail-closed-startup).

### `managedSourcesBehavior`

Choose whether Claude Code applies one [managed source](/docs/en/managed-settings#how-claude-code-combines-managed-sources) or combines every admin source that your organization delivers. Requires Claude Code v2.1.242 or later.

With `"merge"`, Claude Code adds entries from a lower source, such as `permissions.allow` rules, to the policy. Set it only when developers can't create or edit an MDM policy or managed settings file on their machines.

* **Scope**: [`Managed`](#scopes). Claude Code reads this key from the source it [would select under `"first-wins"`](/docs/en/managed-settings#how-claude-code-combines-managed-sources), or from a higher-ranked source that sets the key.
* **Type**: string, one of:
  * `"first-wins"`: the source that Claude Code [selects](/docs/en/managed-settings#how-claude-code-combines-managed-sources) supplies the policy, and lower sources contribute only the [keys Claude Code reads from every admin source](/docs/en/managed-settings#keys-read-from-every-admin-source)
  * `"merge"`: every admin source you deliver contributes its keys, combined by the rules below
* **Default**: `"first-wins"`

To turn on merging, set the key in the highest-priority source you deploy:

```json theme={null}
{
  "managedSourcesBehavior": "merge"
}
```

For a machine that doesn't receive server-managed settings, set the key in its MDM profile too.

This table shows how Claude Code combines keys under `"merge"`. The restriction allowlist row lists every key it covers, and the other rows give examples:

| Kind of key | How Claude Code combines it | Keys |
| :- | :- | :- |
| Lists | Combines entries from every source | [`permissions.allow`](#permissions-allow), [`sandbox.network.allowedDomains`](#sandbox-network-alloweddomains), and other list keys |
| Locks | Applies the strictest value any source sets. When no source sets a strict value, applies a looser value only from the highest source | [`allowManagedPermissionRulesOnly`](#allowmanagedpermissionrulesonly), [`permissions.disableBypassPermissionsMode`](#permissions-disablebypasspermissionsmode), [`availableModelsMatch`](#availablemodelsmatch), [`crossSessionInbound`](#crosssessioninbound), and other boolean or enum locks |
| Restriction allowlists | Takes the list whole from the highest source that sets it, without adding entries from lower sources | [`availableModels`](#availablemodels), [`allowedMcpServers`](#allowedmcpservers), [`allowedProviders`](#allowedproviders), [`strictKnownMarketplaces`](#strictknownmarketplaces), [`allowedChannelPlugins`](#allowedchannelplugins), and the [`fallbackModel`](#fallbackmodel) chain |
| Values taken whole | Takes the value whole from the highest source that sets it, without combining entries or fields from lower sources | [`sandbox.credentials.awsPairs`](#sandbox-credentials-awspairs), [`sandbox.ripgrep`](#sandbox-ripgrep) |
| Provided MCP servers | Combines the server names from every source. When two sources set the same name, applies the higher source's whole entry | [`managedMcpServers`](#managedmcpservers) |
| Read from the selected source only | Reads the key only from the source that Claude Code [would select under `"first-wins"`](/docs/en/managed-settings#how-claude-code-combines-managed-sources), so a lower source's value is ignored even when the selected source sets none | [`apiKeyHelper`](#apikeyhelper), [`awsAuthRefresh`](#awsauthrefresh), [`awsCredentialExport`](#awscredentialexport), [`gcpAuthRefresh`](#gcpauthrefresh), [`otelHeadersHelper`](#otelheadershelper), `proxyAuthHelper`, [`parentSettingsBehavior`](#parentsettingsbehavior), [`modelPicker`](#modelpicker), [`policyHelper`](#policyhelper), [`permissions.defaultMode`](#permissions-defaultmode), `customHeadersHelper`. The [`customHeadersHelper` Scope note](#customheadershelper) gives an exception for a command set in the same source as `forceLoginGatewayUrl`. |
| `env` | [Merges per variable across admin sources](/docs/en/managed-settings#keys-read-from-every-admin-source), under both `"first-wins"` and `"merge"` | [`env`](#env) |
| Other strings, numbers, and Booleans | Takes the value from the highest source that sets it | [`cleanupPeriodDays`](#cleanupperioddays), [`model`](#model) |

Taking `sandbox.credentials.awsPairs` and `sandbox.ripgrep` whole requires Claude Code v2.1.257 or later.
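
Several rows of the table can be sketched as small functions over a list of sources, highest first. This is a model for reasoning about a deployment, not Claude Code's implementation. The function names, flattened dotted keys, name-to-entry server maps, and sample values are hypothetical.

```python
def first_set(sources, key):
    """Allowlists, whole values, and other scalars: the highest source that sets the key wins."""
    return next((s[key] for s in sources if key in s), None)


def merge_list(sources, key):
    """Lists: combine entries from every source."""
    return [item for s in sources for item in s.get(key, [])]


def merge_boolean_lock(sources, key):
    """Locks whose strict value is True: a looser value counts only from the highest source."""
    if any(s.get(key) is True for s in sources):
        return True
    return sources[0].get(key)


def merge_servers(sources, key):
    """Provided MCP servers: names combine, and the higher source's whole entry wins."""
    merged = {}
    for s in reversed(sources):  # apply lowest first so higher sources overwrite
        merged.update(s.get(key, {}))
    return merged


# Hypothetical sources with flattened keys, highest first.
higher = {"permissions.allow": ["Read"], "availableModels": ["sonnet"]}
lower = {
    "permissions.allow": ["Grep"],
    "availableModels": ["opus"],
    "allowManagedPermissionRulesOnly": True,
}
sources = [higher, lower]

print(merge_list(sources, "permissions.allow"))                        # ['Read', 'Grep']
print(first_set(sources, "availableModels"))                           # ['sonnet']
print(merge_boolean_lock(sources, "allowManagedPermissionRulesOnly"))  # True
```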

A few keys add a condition that the table doesn't show:

* **[`modelOverrides`](#modeloverrides)**: pairs with `availableModels`. Claude Code takes `modelOverrides` from the highest source that sets it, unless a higher source sets `availableModels` without `modelOverrides`. In that case it ignores `modelOverrides` from every source.
* **Login keys**, such as [`forceLoginOrgUUID`](#forceloginorguuid) and [`forceLoginGatewayUrl`](#forcelogingatewayurl): see [Which managed source supplies login keys](/docs/en/managed-settings#which-managed-source-supplies-login-keys).
* **[`enforceAnthropicSignIn`](#enforceanthropicsignin), [`allowedAdminConsoleOrgUUIDs`](#allowedadminconsoleorguuids), [`allowedMcpConfigFlagServers`](#allowedmcpconfigflagservers), and [`allowNestedModelAccessUnderForceLogin`](#allownestedmodelaccessunderforcelogin)**: each entry's Scope note says which sources supply the key.
* **[`allowedProviders`](#allowedproviders)**: after the table's rule, the machine's own list still limits the result, as its entry's Scope note states.
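
The `modelOverrides` condition amounts to scanning from the highest source down and stopping at the first one that sets either key. A minimal sketch, with a hypothetical function name and placeholder values:

```python
def pick_model_overrides(sources):
    """Hypothetical model. `sources` is ordered highest first."""
    for s in sources:
        if "modelOverrides" in s:
            return s["modelOverrides"]  # highest source that sets it
        if "availableModels" in s:
            return None  # a higher allowlist without overrides discards them all
    return None


# Placeholder values; only the presence of each key matters here.
allowlist_only = {"availableModels": ["model-a"]}
overrides_only = {"modelOverrides": {"model-a": "provider-id"}}

print(pick_model_overrides([allowlist_only, overrides_only]))  # None
print(pick_model_overrides([overrides_only, allowlist_only]))  # {'model-a': 'provider-id'}
```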

To confirm which sources combined on a machine, run `/status` and [read the `Setting sources` line](/docs/en/managed-settings#read-the-source-in-/status).

### `parentSettingsBehavior`

Choose whether Claude Code applies managed settings supplied by an embedding host process, such as the Agent SDK or an IDE extension, when an admin-deployed managed tier is also present. Set `"merge"` when a host needs to pass its own restrictions to the sessions it launches, for example Claude Desktop delivering a gateway's egress allowlist.

* **Scope**: [`Managed`](#scopes). Claude Code reads this key from the admin source that it [selects by rank](/docs/en/managed-settings#how-claude-code-combines-managed-sources).
* **Type**: string, one of:
  * `"first-wins"`: Claude Code can ignore the host-supplied settings when an admin source supplies the policy
  * `"merge"`: Claude Code applies the host-supplied settings under the admin tier through a filter that keeps restrictive keys. Unless you [set the `allowManaged*Only` locks](/docs/en/claude-apps-gateway#restrict-parent-settings), permission allow rules and sandbox allowlists pass too
* **Default**: `"first-wins"`. In a Claude Desktop Code tab session where [a gateway's `code` settings apply](/docs/en/claude-apps-gateway-config#apply-code-settings-in-the-code-tab), the default is `"merge"`.

```json managed-settings.json theme={null}
{
  "parentSettingsBehavior": "merge"
}
```

This key has no effect when no admin-deployed managed tier exists: the host's settings then apply as the only managed tier, still filtered.

### `policyHelper`

Run an executable you deploy that computes managed settings at startup, so you can derive policy from device posture, identity, or a remote service instead of a static file. Claude Code runs the helper before it accepts the first prompt and treats the settings it emits as the managed settings for the session.

* **Scope**: [`Managed`](#scopes). Read from the macOS plist, the Windows HKLM registry, or the managed settings file. Claude Code reads the key from the managed source it [would select under `"first-wins"`](/docs/en/managed-settings#how-claude-code-combines-managed-sources) and runs the helper only when that source is one of those three.
* **Type**: object with `path`, `timeoutMs`, and `refreshIntervalMs`
* **Default**: unset, so no helper runs

When server-managed settings deliver the policy at launch, they take precedence over the helper's source and the helper doesn't run.

If a later settings fetch reports the server-managed settings removed, Claude Code runs the helper at that point rather than waiting for the next launch. Its output governs the rest of the session, and a run that fails ends the session with the same message as a [failed startup run](#helper-failures).

This example runs the helper with a 5-second timeout and re-runs it every five minutes:

```json managed-settings.json theme={null}
{
  "policyHelper": {
    "path": "/usr/local/bin/claude-policy",
    "timeoutMs": 5000,
    "refreshIntervalMs": 300000
  }
}
```

#### Write the helper output

Claude Code runs the helper with no arguments, sets `CLAUDE_CODE_VERSION` in its environment, and reads a JSON envelope from stdout, capped at 1 MiB.

Put the settings under a `managedSettings` key. A bare settings object with no `managedSettings` key parses with `managedSettings` undefined and applies nothing, and Claude Code reports no error. A correctly wrapped envelope looks like this:

```json theme={null}
{
  "managedSettings": {
    "permissions": { "deny": ["Read(//etc/secrets/**)"] }
  }
}
```

When the helper emits `managedSettings`, that object becomes the managed settings source for the run. Claude Code reads the [cross-source keys](/docs/en/managed-settings#keys-read-from-every-admin-source) from it and doesn't merge [parent settings](/docs/en/managed-settings#parent-settings-from-embedding-hosts). It ignores the MDM, file, and HKCU sources, apart from keys such as these:

* **[`forceRemoteSettingsRefresh`](#forceremotesettingsrefresh)**: the startup check runs before the helper and reads any admin source
* **[`enforceAnthropicSignIn`](#enforceanthropicsignin)**: Claude Code reads it from the MDM policy or managed settings file
* **[`inferenceIdpOidc`](#inferenceidpoidc)**: Claude Code reads it, and the gateway address that goes with it, from the MDM policy or managed settings file that names the helper

A helper that exits `0` with an envelope that omits `managedSettings` contributes no managed settings, and the other sources apply as usual.

#### Keys that only Claude Desktop uses

Claude Desktop reads the keys that only it uses, such as [`sshHostAllowlist`](#sshhostallowlist) and [`disableDesktopLocalSessions`](#disabledesktoplocalsessions), without running the helper, so it treats a key that only the helper emits as unset. Set those keys in the MDM policy or managed settings file that names the helper.
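
To catch this mistake before you deploy, you could compare the helper's envelope with the file that names the helper. This sketch assumes both are already parsed into dictionaries, uses a hypothetical function name, and covers only the two keys named above.

```python
# Assumption: only these two keys are checked; other Desktop-only keys may exist.
DESKTOP_ONLY_KEYS = {"sshHostAllowlist", "disableDesktopLocalSessions"}


def keys_desktop_misses(policy_file, envelope):
    """Hypothetical check: list Desktop-only keys set by the helper alone."""
    emitted = envelope.get("managedSettings", {})
    return sorted(
        key for key in DESKTOP_ONLY_KEYS
        if key in emitted and key not in policy_file
    )
```

Any key it returns needs to be added to the MDM policy or managed settings file.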

#### Helper failures

A helper run fails when:

* `path` breaks the rules in [`policyHelper.path`](#policyhelper-path).
* No regular file is at `path`. Claude Code checks for the file before starting the helper, within the same `timeoutMs` budget, so an unresponsive network mount can cause the run to fail.
* The helper exits non-zero, is still running when `timeoutMs` elapses, or doesn't start at all, for example because it isn't executable.
* The helper writes more than 1 MiB to stdout or to stderr.
* stdout isn't a single JSON object, or its `managedSettings` has a [schema violation Claude Code can't repair](/docs/en/managed-settings#find-entries-claude-code-dropped).
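
You can test a helper against most of these conditions before rolling it out. This rough pre-deployment check uses hypothetical function names and messages, and it skips the `path` rules and the schema validation that Claude Code performs.

```python
import json
import os
import subprocess

MAX_BYTES = 1024 * 1024  # 1 MiB limit on each of stdout and stderr


def check_output(returncode, stdout, stderr):
    """Hypothetical check: return a failure reason, or None if the run passes."""
    if returncode != 0:
        return f"exited with status {returncode}"
    if len(stdout) > MAX_BYTES or len(stderr) > MAX_BYTES:
        return "wrote more than 1 MiB"
    try:
        envelope = json.loads(stdout)
    except ValueError:
        return "stdout is not a single JSON object"
    if not isinstance(envelope, dict):
        return "stdout is not a single JSON object"
    return None


def check_helper(path, timeout_ms=10000):
    """Run the helper with no arguments and classify the result."""
    if not os.path.isfile(path):
        return "no regular file at path"
    try:
        run = subprocess.run(
            [path],
            capture_output=True,
            timeout=timeout_ms / 1000,
        )
    except subprocess.TimeoutExpired:
        return "timed out"
    except OSError as err:
        return f"did not start: {err}"
    return check_output(run.returncode, run.stdout, run.stderr)
```

Call `check_helper("/usr/local/bin/claude-policy", 5000)` with the same values you plan to deploy. If your helper reads `CLAUDE_CODE_VERSION`, export it first, because the check only passes along its own environment.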

When the startup run fails, Claude Code prints the reason and refuses to start. After a non-zero exit, the reason includes the helper's stderr, or its stdout when stderr is empty. After a timeout, the reason names the `timeoutMs` limit and includes none of the helper's output. The refusal covers interactive sessions, `claude -p`, Agent SDK sessions, [background sessions](/docs/en/agent-view), and most subcommands.

The refusal is deliberate, so a helper that needs outage resilience should serve from its own cache and exit `0`.
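
One way to sketch that fallback, assuming a hypothetical `fetch` callable that returns the settings object or raises, and a cache path you choose:

```python
import json
import os
import sys


def resolve_envelope(fetch, cache_path):
    """Return fresh envelope text, else cached text, else None."""
    try:
        # fetch is hypothetical: it contacts your policy service.
        envelope = json.dumps({"managedSettings": fetch()})
    except Exception as err:
        print(f"fetch failed, trying cache: {err}", file=sys.stderr)
        try:
            with open(cache_path, encoding="utf-8") as cache:
                return json.dumps(json.load(cache))
        except (OSError, ValueError):
            return None  # No usable cache.
    try:
        # Write to a temporary file, then rename, so the cache is never partial.
        tmp_path = cache_path + ".tmp"
        with open(tmp_path, "w", encoding="utf-8") as tmp:
            tmp.write(envelope)
        os.replace(tmp_path, cache_path)
    except OSError as err:
        print(f"cache not updated: {err}", file=sys.stderr)
    return envelope


def main(fetch, cache_path):
    """Print the envelope and return the exit status."""
    envelope = resolve_envelope(fetch, cache_path)
    if envelope is None:
        print("no policy available", file=sys.stderr)
        return 1
    print(envelope)
    return 0
```

End the script with `sys.exit(main(your_fetch, your_cache_path))`. Give `fetch` its own timeout shorter than `timeoutMs` so the fallback has time to run. If the user can write to the cache location, they can also edit the cached policy, so you may want to verify its integrity before serving it.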

When a background refresh fails, Claude Code keeps the last successful policy in effect, and `/status` shows the failing refresh with its reason until a refresh succeeds. Each refresh runs under the same `timeoutMs` and failure rules as the startup run.
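
The difference between a startup failure and a refresh failure can be modeled in a few lines. This is an illustration of the described behavior with hypothetical names, not Claude Code's source.

```python
class HelperFailure(Exception):
    """Hypothetical error for any of the failure conditions."""


class PolicyState:
    def __init__(self, run_helper):
        self.run_helper = run_helper
        # Startup: a failure propagates, so no session is created.
        self.policy = run_helper()
        self.refresh_error = None

    def refresh(self):
        try:
            self.policy = self.run_helper()
            self.refresh_error = None  # A success clears the reported failure.
        except HelperFailure as err:
            # Refresh: keep the last policy and record the reason.
            self.refresh_error = str(err)
```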

With `--debug`, Claude Code writes the helper's stderr from every run to the [debug log](/docs/en/debug-your-config).

Claude Code reports an invalid `policyHelper` value as a [dropped entry](/docs/en/managed-settings#find-entries-claude-code-dropped) and starts the session on the remaining managed settings without running a helper. Invalid values include a bare path string and a `timeoutMs` below [its minimum](#policyhelper-timeoutms).

To turn a helper off, remove the key from the source that sets it.

### `policyHelper.path`

Name the helper executable Claude Code runs. For what happens when the path breaks the rules below, see [Helper failures](#helper-failures).

* **Scope**: [`Managed`](#scopes). Read from the macOS plist, the Windows HKLM registry, or the managed settings file, wherever [`policyHelper`](#policyhelper) is read.
* **Type**: string, an absolute path in normalized form, without `.` or `..` segments; on Windows, a drive-letter or UNC path that ends in `.exe`
* **Default**: none; required when `policyHelper` is set

```json managed-settings.json theme={null}
{
  "policyHelper": {
    "path": "/usr/local/bin/claude-policy"
  }
}
```
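
A rough check for these rules, with a hypothetical function name. It looks for an absolute path with no `.` or `..` segments and, on Windows, a drive-letter or UNC path that ends in `.exe`; Claude Code's own check may differ in edge cases.

```python
import ntpath


def path_follows_rules(path, windows=False):
    """Hypothetical approximation of the policyHelper.path rules."""
    if windows:
        # splitdrive returns "C:" or "\\server\share" as the drive part.
        drive, rest = ntpath.splitdrive(path)
        segments = rest.replace("/", "\\").split("\\")
        return (
            bool(drive)
            and rest.startswith("\\")
            and path.endswith(".exe")
            and not any(s in (".", "..") for s in segments)
        )
    # An absolute path with no "." or ".." segments.
    return path.startswith("/") and not any(s in (".", "..") for s in path.split("/"))
```

In a JSON file, escape each backslash in a Windows path, as in the hypothetical `"C:\\Tools\\claude-policy.exe"`.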

### `policyHelper.timeoutMs`

Set how long Claude Code waits for the helper before treating the run as failed. A timed-out run fails the same way as a non-zero exit, so at startup Claude Code refuses to start.

* **Scope**: [`Managed`](#scopes). Read from the macOS plist, the Windows HKLM registry, or the managed settings file, wherever [`policyHelper`](#policyhelper) is read.
* **Type**: integer, milliseconds, minimum `1000`
* **Default**: `10000`

```json managed-settings.json theme={null}
{
  "policyHelper": {
    "path": "/usr/local/bin/claude-policy",
    "timeoutMs": 5000
  }
}
```

### `policyHelper.refreshIntervalMs`

Have Claude Code re-run the helper in the background on an interval so policy changes reach a running session. When a refresh succeeds, its output replaces the previous managed settings without a restart; when a refresh fails, Claude Code keeps the policy it already has.

* **Scope**: [`Managed`](#scopes). Read from the macOS plist, the Windows HKLM registry, or the managed settings file, wherever [`policyHelper`](#policyhelper) is read.
* **Type**: integer, milliseconds: `0` to disable refresh, otherwise at least `60000`
* **Default**: unset, so Claude Code runs the helper once at startup

This example re-runs the helper every five minutes:

```json managed-settings.json theme={null}
{
  "policyHelper": {
    "path": "/usr/local/bin/claude-policy",
    "refreshIntervalMs": 300000
  }
}
```
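
To check both timing values before you deploy, a sketch along these lines could work. The function name and messages are hypothetical; the limits and defaults come from the `timeoutMs` and `refreshIntervalMs` entries.

```python
def timing_errors(helper):
    """Hypothetical check: list timing problems in a policyHelper object."""
    errors = []
    timeout = helper.get("timeoutMs", 10000)
    # type() rather than isinstance() so that booleans are rejected.
    if type(timeout) is not int or timeout < 1000:
        errors.append("timeoutMs must be an integer of at least 1000")
    # Unset means no refresh, so it is treated like 0 here.
    refresh = helper.get("refreshIntervalMs", 0)
    if type(refresh) is not int or (refresh != 0 and refresh < 60000):
        errors.append("refreshIntervalMs must be 0 or at least 60000")
    return errors
```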

### `wslInheritsWindowsSettings`

Have Claude Code on WSL read managed settings from the Windows policy chain. HKLM and the Windows managed settings file take priority over `/etc/claude-code`, and HKCU ranks below it. Claude Code honors this key only when it's set in the HKLM registry key or in a managed settings file or drop-in under `C:\Program Files\ClaudeCode\`. Writing to either location requires Windows administrator rights.

* **Scope**: [`Managed`](#scopes). In an admin-controlled Windows source.
* **Type**: Boolean
  * `true`: Claude Code on WSL reads managed settings from the Windows policy chain. It reads the `/etc/claude-code/managed-settings.json` file and the files in `/etc/claude-code/managed-settings.d/` only when [no Windows admin document is present](/docs/en/managed-settings#present-admin-documents)
  * `false`: WSL reads only `/etc/claude-code`
* **Default**: `false`, so WSL reads only `/etc/claude-code`

```json managed-settings.json theme={null}
{
  "wslInheritsWindowsSettings": true
}
```

Once an admin source turns the chain on, HKCU policy joins it on WSL only when HKCU also sets the key to `true`. A Windows source that contains only this key, set to `true` or `false`, doesn't count as a policy source, so a lower-priority source still supplies the policy. This key has no effect on native Windows.

In v2.1.282 and later, Claude Code reads `true` and `false` with or without quotes and reads `null` as removing the key. On those versions, Claude Code also skips `/etc/claude-code` in these cases:

* **An admin-controlled Windows source sets this key to a value other than `true`, `false`, or `null`**: the source counts as a [present admin document](/docs/en/managed-settings#present-admin-documents) with the chain turned on. Claude Code skips HKCU too, and a startup warning names the key.
* **A managed settings file under `C:\Program Files\ClaudeCode\` exists but can't be read, or the HKLM value is too large to read**: the skip applies whether the chain is on or off.
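
The way an admin source's value is read on those versions can be sketched as follows. The function name and result labels are hypothetical.

```python
def read_wsl_value(value):
    """Hypothetical model of how a parsed JSON value is interpreted."""
    if value is None:
        return "removed"
    # "is" keeps 1 and 0 from matching the booleans.
    # true and false count with or without quotes.
    if value is True or value == "true":
        return "chain on"
    if value is False or value == "false":
        return "chain off"
    # Anything else turns the chain on, skips /etc/claude-code and HKCU, and warns.
    return "invalid"
```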

## Global config settings

Save these keys in `~/.claude.json`, not in a settings file. Claude Code ignores them anywhere else. Claude Code and `/config` write most of them for you, and you can also edit them by hand.
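
Each example in this section shows a single key, so merge it into the existing file rather than replacing the file's contents. A minimal sketch with a hypothetical function name, assuming the file holds valid JSON:

```python
import json
from pathlib import Path


def set_global_key(key, value, path=None):
    """Hypothetical helper: set one key and keep every other key in the file."""
    path = Path(path) if path else Path.home() / ".claude.json"
    # Start from the existing contents, or from an empty object if none exist.
    config = json.loads(path.read_text(encoding="utf-8")) if path.exists() else {}
    config[key] = value
    text = json.dumps(config, indent=2, ensure_ascii=False) + "\n"
    path.write_text(text, encoding="utf-8")
    return config
```

For example, `set_global_key("autoConnectIde", True)` sets that one key. Because Claude Code writes to this file too, it's safer to quit running sessions first.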

### `autoConnectIde`

Connect to a running IDE automatically when you start Claude Code from an external terminal. Appears in `/config` as **Auto-connect to IDE (external terminal)** when you run Claude Code outside a VS Code or JetBrains terminal.

* **Scope**: [`Global config`](#scopes)
* **Type**: Boolean
  * `true`: Claude Code connects to a running IDE automatically when you start it from an external terminal
  * `false`: Claude Code doesn't connect automatically from an external terminal; inside a VS Code or JetBrains terminal, or with `--ide`, it still connects
* **Default**: `false`
* **Per-session overrides**: [`CLAUDE_CODE_AUTO_CONNECT_IDE`](/docs/en/env-vars) takes precedence over this key for one session, in either direction

```json ~/.claude.json theme={null}
{
  "autoConnectIde": true
}
```

Claude Code ignores this key in `settings.json`.

### `autoInstallIdeExtension`

Let [`/ide`](/docs/en/commands#all-commands) install the Claude Code IDE extension in a running VS Code, Cursor, or Devin Desktop when you run the command from an external terminal. Claude Code doesn't install or update the extension when you start `claude`. Versions before v2.1.318 install or update the extension when you start `claude` in one of those editors' terminals, unless this key is `false`.

Appears in `/config` as **Auto-install IDE extension** when you run Claude Code inside a VS Code or JetBrains terminal.

* **Scope**: [`Global config`](#scopes)
* **Type**: Boolean
  * `true`: `/ide` installs the extension
  * `false`: `/ide` doesn't install the extension
* **Default**: `true`
* **Per-session overrides**: [`CLAUDE_CODE_IDE_SKIP_AUTO_INSTALL`](/docs/en/env-vars) set to `1` skips the install for one session even when this key is `true`

```json ~/.claude.json theme={null}
{
  "autoInstallIdeExtension": false
}
```

Claude Code ignores this key in `settings.json`.

### `claudeInChromeDefaultEnabled`

Start every interactive CLI session with [Chrome integration](/docs/en/chrome) on, without passing `--chrome` each time. If you run [`claude remote-control`](/docs/en/remote-control#start-a-remote-control-session), a session it starts for one of your [project](/docs/en/claude-projects) threads follows this key too, except in `bypassPermissions` mode. With Claude Code v2.1.287 or later, this key also applies to sessions in the [VS Code extension](/docs/en/vs-code-guide#automate-browser-tasks-with-chrome): see [Enable Chrome by default](/docs/en/chrome#enable-chrome-by-default).

You set this key when you turn Chrome on by default from `/chrome` or answer the ["Claude in Chrome extension detected" dialog](/docs/en/chrome#answer-the-startup-dialog). Appears in `/config` as **Claude in Chrome enabled by default**.

* **Scope**: [`Global config`](#scopes)
* **Type**: Boolean
  * `true`: Claude Code turns on Chrome integration when an interactive CLI session starts, as it does when you pass `--chrome`. In the VS Code extension, sessions connect to the browser as they start
  * `false`: interactive CLI sessions start with Chrome integration off, and Claude Code stops [offering to set it up](/docs/en/chrome#install-the-extension-when-claude-asks). Pass `--chrome` to turn it on for one interactive session. In the VS Code extension, a session connects when you type `@browser`, as when the key is unset
* **Default**: unset, so Chrome integration is off and Claude Code can still offer to set it up
* **Per-session overrides**: `--chrome` and [`--no-chrome`](/docs/en/cli-reference#cli-flags) take precedence over this key for one interactive session

```json ~/.claude.json theme={null}
{
  "claudeInChromeDefaultEnabled": true
}
```

Claude Code ignores this key in `settings.json`.
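
Because unset and `false` behave differently, it can help to see the cases for an interactive CLI session side by side. This sketch uses a hypothetical function name and labels, with `None` standing in for an unset key.

```python
def chrome_at_startup(setting=None, flag=None):
    """Hypothetical model for one interactive CLI session."""
    # The command-line flags take precedence over the key.
    if flag == "--chrome":
        return "on"
    if flag == "--no-chrome":
        return "off"
    if setting is None:
        return "off, may offer setup"
    return "on" if setting else "off, no setup offer"
```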

### `copyFullResponse`

Make [`/copy`](/docs/en/commands#all-commands) copy the full response every time, without showing the picker that lets you choose a single block. Selecting **Always copy full response** in that picker sets this key to `true`. Appears in `/config` as **Skip the /copy picker**.

* **Scope**: [`Global config`](#scopes)
* **Type**: Boolean
  * `true`: `/copy` copies the full response without showing the picker
  * `false`: when the response contains code blocks or blockquotes, `/copy` shows a picker where you choose one block or the full response
* **Default**: `false`

```json ~/.claude.json theme={null}
{
  "copyFullResponse": true
}
```

Claude Code ignores this key in `settings.json`.

### `copyOnSelect`

Copy text to your clipboard automatically when you finish selecting it with the mouse in [fullscreen rendering](/docs/en/fullscreen#use-the-mouse) or [agent view](/docs/en/agent-view). Appears in `/config` as **Copy on select** while fullscreen rendering is on.

* **Scope**: [`Global config`](#scopes)
* **Type**: Boolean
  * `true`: Claude Code copies text to your clipboard when you finish selecting it
  * `false`: selecting text leaves your clipboard unchanged, and you [copy the selection with a keyboard shortcut](/docs/en/fullscreen#use-the-mouse) instead
* **Default**: `true`

```json ~/.claude.json theme={null}
{
  "copyOnSelect": false
}
```

Claude Code ignores this key in `settings.json`.

### `defaultToAgentsView`

Open [agent view](/docs/en/agent-view) instead of a new conversation when you run `claude` with no arguments. Appears in `/config` as **Open agents view by default** unless agent view is [turned off](#disableagentview).

* **Scope**: [`Global config`](#scopes)
* **Type**: Boolean
  * `true`: `claude` with no arguments opens agent view, unless agent view is [turned off](#disableagentview)
  * `false`: `claude` with no arguments starts a new conversation
* **Default**: `false`

```json ~/.claude.json theme={null}
{
  "defaultToAgentsView": true
}
```

Claude Code ignores this key in `settings.json`.

### `diffTool`

Choose where Claude Code shows the diff of an `Edit` or `Write` change that it asks you to approve when a [VS Code](/docs/en/vs-code) or [JetBrains](/docs/en/jetbrains#features) IDE is connected. Appears in `/config` as **Diff tool** only while Claude Code is connected to a VS Code or JetBrains IDE.

* **Scope**: [`Global config`](#scopes)
* **Type**: string, one of:
  * `"auto"`: Claude Code opens a diff awaiting your approval in a connected VS Code or JetBrains IDE's diff viewer
  * `"terminal"`: Claude Code keeps the diff in the terminal
* **Default**: `"auto"`

```json ~/.claude.json theme={null}
{
  "diffTool": "terminal"
}
```

Claude Code ignores this key in `settings.json`.

### `externalEditorContext`

When you press `Ctrl+G`, Claude Code opens the prompt you're typing in your [external editor](/docs/en/interactive-mode#general-controls). With this key on, the editor buffer starts with Claude's previous response as `#` comment lines, so you can read it while you write, and Claude Code strips those lines when you save. Appears in `/config` as **Show last response in external editor**.

* **Scope**: [`Global config`](#scopes)
* **Type**: Boolean
  * `true`: the editor buffer starts with Claude's previous response as `#` comment lines, which Claude Code strips when you save
  * `false`: the editor buffer opens with only your prompt
* **Default**: `false`

```json ~/.claude.json theme={null}
{
  "externalEditorContext": true
}
```

With the key on, the buffer Claude Code opens looks like this. Only the text below the marker line is sent as your prompt:

```text theme={null}
# ─── Claude's last response (for reference; removed on save) ───
# I added the retry loop to fetchUser in src/api.ts and a test
# for the timeout case. Want me to wire the same retry into
# fetchOrders?
# ─── Write your reply below this line ──────────────────────────

Yes, and cap it at three attempts.
```

Claude Code keeps the last 50 lines of the response and marks the cut with `# … (earlier output truncated)`.
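
A sketch of how such a buffer could be built and read back, with hypothetical function names.

```python
HEADER = "# ─── Claude's last response (for reference; removed on save) ───"
MARKER = "# ─── Write your reply below this line ──────────────────────────"
TRUNCATED = "# … (earlier output truncated)"


def build_buffer(response, draft):
    """Prefix the draft with the last 50 response lines as comments."""
    lines = response.splitlines()
    notice = [TRUNCATED] if len(lines) > 50 else []
    comments = [f"# {line}".rstrip() for line in lines[-50:]]
    return "\n".join([HEADER, *notice, *comments, MARKER, "", draft])


def extract_prompt(buffer):
    """Return only the text below the marker line."""
    lines = buffer.splitlines()
    return "\n".join(lines[lines.index(MARKER) + 1:]).strip()
```

Splitting on the marker, rather than dropping every `#` line, leaves any `#` lines in your own reply intact.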

Claude Code ignores this key in `settings.json`.

### `leftArrowOpensAgents`

Press `←` on an empty prompt to [background the session and open agent view](/docs/en/agent-view#switch-sessions-without-leaving-the-terminal). Set this key to `false` to turn the shortcut off. Appears in `/config` as **← opens agents** when agent view is available.

* **Scope**: [`Global config`](#scopes)
* **Type**: Boolean
  * `true`: pressing `←` on an empty prompt in a session you started in the terminal backgrounds it and opens agent view
  * `false`: Claude Code turns the shortcut off; in a session you [attached to from agent view](/docs/en/agent-view#attach-to-a-session), `←` on an empty prompt still detaches
* **Default**: `true`

```json ~/.claude.json theme={null}
{
  "leftArrowOpensAgents": false
}
```

Claude Code ignores this key in `settings.json`.

### `permissionExplainerEnabled`

> [!WARNING]
>
> Removed in v2.1.257, together with the `Ctrl+E` command explanation on Bash and PowerShell permission prompts. Setting it has no effect on current versions.

Through v2.1.256, you could press `Ctrl+E` on a Bash or PowerShell permission prompt to see a model-generated explanation of the command, and set this key to `false` to turn that shortcut off.

* **Scope**: [`Global config`](#scopes). On v2.1.256 and earlier.
* **Type**: Boolean
* **Default**: `true`

### `prStatusFooterEnabled`

Show a badge in the prompt footer for the current branch's open pull request or merge request, with a colored underline that shows its [status](/docs/en/interactive-mode#pr-review-status). Appears in `/config` as **Show PR status footer**.

* **Scope**: [`Global config`](#scopes)
* **Type**: Boolean
  * `true`: the footer shows the badge under the conditions in [PR review status](/docs/en/interactive-mode#pr-review-status)
  * `false`: Claude Code skips the footer's pull request and merge request check and doesn't show that badge. A session you [attached to from agent view](/docs/en/agent-view#attach-to-a-session) can still show a plain link to a pull request [linked to it](/docs/en/agent-view#pull-request-status)
* **Default**: `true`

```json ~/.claude.json theme={null}
{
  "prStatusFooterEnabled": false
}
```

Claude Code ignores this key in `settings.json`.

### `showNotificationPreviews`

Choose whether [desktop notifications from your terminal](/docs/en/terminal-config#get-a-terminal-bell-or-notification) preview the conversation. Previews are rolling out gradually. When the rollout reaches you, `/config` lists the **Show previews in local notifications** row. Requires Claude Code v2.1.348 or later.

* **Scope**: [`Global config`](#scopes)
* **Type**: Boolean
  * `true`: a notification can show the session's name and the start of Claude's reply or question
  * `false`: a notification shows a generic message, such as `Claude is waiting for your input`
* **Default**: `true`

```json ~/.claude.json theme={null}
{
  "showNotificationPreviews": false
}
```

Claude Code ignores this key in `settings.json`.

### `teammateDefaultModel`

> [!WARNING]
>
> Removed in v2.1.234, together with its `/config` row **Default teammate model**. Setting it has no effect on current versions.

Through v2.1.233, this key set the model for [agent team](/docs/en/agent-teams#specify-teammates-and-models) teammates when your prompt didn't name one: an alias such as `"sonnet"`, or `null` to follow the lead's model. For the model Claude Code picks for such teammates now, see [Specify teammates and models](/docs/en/agent-teams#specify-teammates-and-models).

* **Scope**: [`Global config`](#scopes). On v2.1.233 and earlier.
* **Type**: string, a model alias or full model ID, or `null`
* **Default**: unset

## See also

* [Configure permissions](/docs/en/permissions): rule syntax, permission modes, and workspace trust
* [Environment variables](/docs/en/env-vars): variables that control Claude Code
* [Tools available to Claude](/docs/en/tools-reference): the built-in tools and how each one behaves
* [Example settings files](/docs/en/settings-example): a personal file, a team file, and an organization's managed file
* [Set up Claude Code for your organization](/docs/en/admin-setup): how organizations decide what to enforce
* [Deploy managed settings](/docs/en/managed-settings): delivery mechanisms, precedence within the managed tier, and invalid entries in managed settings
* [Debug your configuration](/docs/en/debug-your-config): find invalid settings files with the `claude doctor` command