# Advanced setup
Source: https://code.claude.com/docs/en/setup

System requirements, platform-specific installation, version management, and uninstallation for Claude Code.

This page covers system requirements, platform-specific installation details, updates, and uninstallation. For a guided walkthrough of your first session, see the [quickstart](/docs/en/quickstart). If you've never used a terminal before, see the [terminal guide](/docs/en/terminal-guide).

## System requirements

Claude Code runs on the following platforms and configurations:

* **Operating system**:
  * macOS 13.0+
  * Windows 10 1809+ or Windows Server 2019+
  * Ubuntu 20.04+
  * Debian 10+
  * Alpine Linux 3.19+
* **Hardware**: 4 GB+ RAM, x64 or ARM64 processor
* **Network**: internet connection required. See [network configuration](/docs/en/network-config#network-access-requirements).
* **Shell**: Bash, Zsh, PowerShell, or CMD.
* **Location**: [Anthropic supported countries](https://www.anthropic.com/supported-countries)

### Additional dependencies

* **ripgrep**: usually included with Claude Code. If search fails, see [search troubleshooting](/docs/en/troubleshooting#search-and-discovery-issues).
* **Git**: optional. Two features need git 2.31 or later: [`claude plugin eval`](/docs/en/plugin-evals#requirements), when git is installed, and [uploads of a local repository to a cloud session](/docs/en/claude-code-on-the-web#send-local-repositories-without-github) from macOS, Linux, or WSL. Run `git --version` to see your version.
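
To check the 2.31 requirement from a script, you can compare the version numbers yourself. This is a minimal sketch, assuming `git --version` prints a line of the form `git version X.Y.Z`. The `git_meets_minimum` helper is hypothetical and not part of Claude Code.

```bash
# Hypothetical helper: succeeds when a "git version X.Y.Z" line reports 2.31 or later.
# Assumption: the version number is the third space-separated field.
git_meets_minimum() {
  echo "$1" | awk '{
    split($3, v, ".")
    exit !(v[1] + 0 > 2 || (v[1] + 0 == 2 && v[2] + 0 >= 31))
  }'
}

if command -v git >/dev/null 2>&1 && git_meets_minimum "$(git --version)"; then
  echo "git is 2.31 or later"
else
  echo "git is missing or older than 2.31"
fi
```

The comparison is numeric, so `2.4` counts as older than `2.31`.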

## Install Claude Code

> [!TIP]
>
> Prefer a graphical interface? The [Desktop app](/docs/en/desktop-quickstart) lets you use Claude Code without the terminal. Download it for [macOS](https://claude.ai/claude-code/desktop-download?platform=mac\&utm_source=claude_code\&utm_medium=docs), [Windows](https://claude.ai/claude-code/desktop-download?platform=win\&utm_source=claude_code\&utm_medium=docs), or [Linux](/docs/en/desktop-linux).

To install Claude Code, open a terminal and run the command for your system. If you haven't used a terminal before, the [terminal guide](/docs/en/terminal-guide) shows how to open one and paste the command.

> [tab] Native Install (Recommended)
>
> **macOS, Linux, WSL:**
>
> ```bash theme={null}
> curl -fsSL https://claude.ai/install.sh | bash
> ```
>
> On Windows, your prompt shows `PS C:\` when you're in PowerShell and `C:\` without the `PS` when you're in CMD.
>
> **Windows PowerShell:**
>
> ```powershell theme={null}
> irm https://claude.ai/install.ps1 | iex
> ```
>
> **Windows CMD:**
>
> ```batch theme={null}
> curl -fsSL https://claude.ai/install.cmd -o install.cmd && install.cmd && del install.cmd
> ```
>
> The install command shows no progress while it downloads Claude Code. When the installer finishes, open a new terminal window and run `claude --version`. A working installation prints a version number.
>
> If the install or `claude --version` fails, the fix depends on the error:
>
> * **`command not found` or `not recognized` for `claude`**: see [Verify your PATH](/docs/en/troubleshoot-install#verify-your-path).
> * **`The token '&&' is not a valid statement separator`**: you're in PowerShell, so run the PowerShell command.
> * **`'irm' is not recognized as an internal or external command`**: you're in CMD, so run the CMD command.
> * **`syntax error near unexpected token '<'`, a `403`, or any other error**: see [Troubleshoot installation](/docs/en/troubleshoot-install#find-your-error) to match the error to a fix and for alternative install methods.
>
> [Git for Windows](https://git-scm.com/downloads/win) is recommended on native Windows so Claude Code can use the Bash tool. If Git for Windows is not installed, Claude Code uses PowerShell as the shell tool instead. WSL setups do not need Git for Windows.
>
> > [!NOTE]
> >
> > Native installations automatically update in the background to keep you on the latest version.

> [tab] Homebrew
>
> ```bash theme={null}
> brew install --cask claude-code
> ```
>
> Homebrew offers two casks. `claude-code` tracks the stable release channel, which is typically about a week behind and skips releases with major regressions. `claude-code@latest` tracks the latest channel and receives new versions as soon as they ship.
>
> > [!NOTE]
> >
> > Homebrew installations do not auto-update. Run `brew upgrade claude-code` or `brew upgrade claude-code@latest`, depending on which cask you installed, to get the latest features and security fixes.

> [tab] WinGet
>
> ```powershell theme={null}
> winget install Anthropic.ClaudeCode
> ```
>
> > [!NOTE]
> >
> > WinGet installations do not auto-update. Run `winget upgrade Anthropic.ClaudeCode` periodically to get the latest features and security fixes.

You can also install with [apt, dnf, or apk](/docs/en/setup#install-with-linux-package-managers) on Debian, Fedora, RHEL, and Alpine.

After installation completes, open a terminal in the project you want to work in and start Claude Code:

```bash theme={null}
claude
```

Claude Code opens an interactive session in your terminal.

If you encounter any issues during installation, see [Troubleshoot installation and login](/docs/en/troubleshoot-install).

### Set up on Windows

You can run Claude Code natively on Windows or inside WSL. Pick based on where your projects are located and which features you need:

| Option | Requires | [Sandboxing](/docs/en/sandboxing) | When to use |
| - | - | - | - |
| [Native Windows](#install-on-native-windows) | None; [Git for Windows](https://git-scm.com/downloads/win) is optional | Not supported | Windows-native projects and tools |
| [WSL 2](#install-in-wsl) | WSL 2 enabled | Supported | Linux toolchains or sandboxed command execution |
| [WSL 1](#install-in-wsl) | WSL 1 enabled | Not supported | If WSL 2 is unavailable |

#### Install on native Windows

Run the [install command](#install-claude-code) from PowerShell or CMD. You do not need to run as Administrator. Installing [Git for Windows](https://git-scm.com/downloads/win) is optional. It provides Git Bash, which the [Bash tool](/docs/en/tools-reference#bash-tool-behavior) and the [Monitor tool](/docs/en/tools-reference#monitor-tool) need.

The choice between PowerShell and CMD affects only which install command you run. Your prompt shows `PS C:\Users\YourName>` in PowerShell and `C:\Users\YourName>` without the `PS` in CMD. If you're new to the terminal, the [terminal guide](/docs/en/terminal-guide#windows) walks through each step.

The tool that Claude Code uses to run shell commands depends on whether Git for Windows is installed:

* **Without Git for Windows**, Claude Code runs shell commands via the [PowerShell tool](/docs/en/tools-reference#powershell-tool).
* **With Git for Windows**, Claude Code uses Git Bash for the [Bash tool](/docs/en/tools-reference#bash-tool-behavior). If Claude Code can't find Git Bash, set the path in your [settings.json file](/docs/en/settings):

  ```json theme={null}
  {
    "env": {
      "CLAUDE_CODE_GIT_BASH_PATH": "C:\\Program Files\\Git\\bin\\bash.exe"
    }
  }
  ```

When Git for Windows is installed, the PowerShell tool is available alongside Bash. It is on by default for claude.ai and Console accounts. In Amazon Bedrock, Google Cloud's Agent Platform, and Microsoft Foundry sessions, enable it with `CLAUDE_CODE_USE_POWERSHELL_TOOL=1`. Set the variable to `0` to turn the tool off. See [PowerShell tool](/docs/en/tools-reference#powershell-tool) for setup and limitations.
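
As a sketch, the settings below enable the PowerShell tool and point to Git Bash. They assume the variable can be set through the `env` key of `settings.json` like `CLAUDE_CODE_GIT_BASH_PATH`, and that Git is installed at the path shown.

```json
{
  "env": {
    "CLAUDE_CODE_GIT_BASH_PATH": "C:\\Program Files\\Git\\bin\\bash.exe",
    "CLAUDE_CODE_USE_POWERSHELL_TOOL": "1"
  }
}
```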

#### Install in WSL

Open your WSL distribution and run the Linux installer from the [install instructions](#install-claude-code). You install and launch `claude` inside the WSL terminal, not from PowerShell or CMD.

### Alpine Linux and musl-based distributions

On Alpine and other musl-based distributions, the [install command](#install-claude-code) requires `bash` and `curl`, and Claude Code itself requires `bash` or `zsh`. Alpine doesn't include `bash` or `curl` by default, so the documented install command fails with a `not found` error until you install them.

This example installs the required packages on Alpine:

```bash theme={null}
apk add bash curl
```
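
If you provision several machines or containers, you may want to check for these commands before running the installer. This minimal sketch uses only POSIX `sh`, so it should run before `bash` is installed. The `missing_commands` helper is hypothetical.

```sh
# Hypothetical helper: prints each argument that is not an available command.
missing_commands() {
  for cmd in "$@"; do
    command -v "$cmd" >/dev/null 2>&1 || printf '%s\n' "$cmd"
  done
}

missing=$(missing_commands bash curl)
if [ -n "$missing" ]; then
  # Left unquoted on purpose so the names print on one line.
  echo "Install first: apk add" $missing
fi
```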

## Verify your installation

To confirm Claude Code is working after you install it, run this command in a new terminal window:

```bash theme={null}
claude --version
```

A working installation prints a version number such as `2.1.211 (Claude Code)`.

If the command fails with `command not found` or `not recognized`, see [Verify your PATH](/docs/en/troubleshoot-install#verify-your-path). For any other error, see [Troubleshoot installation and login](/docs/en/troubleshoot-install).
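
In a setup script or CI job, the same check could be automated as follows. This sketch assumes the output keeps starting with a three-part version number, as in `2.1.211 (Claude Code)`. The `check_claude` function name is hypothetical.

```bash
# Hypothetical helper: prints the installed version number, or fails.
check_claude() {
  if ! command -v claude >/dev/null 2>&1; then
    echo "claude is not on PATH" >&2
    return 1
  fi
  output=$(claude --version) || return 1
  # Assumption: the line starts with X.Y.Z. grep fails if it doesn't.
  printf '%s\n' "$output" | grep -Eo '^[0-9]+\.[0-9]+\.[0-9]+'
}

check_claude || echo "Installation check failed"
```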

For a more detailed check of your installation and configuration, run [`claude doctor`](/docs/en/troubleshooting#get-more-help):

```bash theme={null}
claude doctor
```

`claude doctor` prints read-only installation and settings diagnostics without starting a session, including install health, settings-file validation errors, and any warnings with suggested fixes.

## Authenticate

Claude Code requires a Pro, Max, Ultra, Team, Enterprise, or Console account. The free claude.ai plan does not include Claude Code access. You can also use Claude Code with a third-party API provider like [Amazon Bedrock](/docs/en/amazon-bedrock), [Google Cloud's Agent Platform](/docs/en/google-vertex-ai), or [Microsoft Foundry](/docs/en/microsoft-foundry).

After installing, log in by running `claude` and following the browser prompts. If you've set the `ANTHROPIC_API_KEY` environment variable and you approve the key when Claude Code asks whether to use it, Claude Code skips the login prompt. See [Authentication](/docs/en/authentication) for all account types and team setup options.

## Update Claude Code

Native installations automatically update in the background. You can [configure the release channel](#configure-release-channel) to control whether you receive updates immediately or on a delayed stable schedule, or [disable auto-updates](#disable-auto-updates) entirely. Homebrew, WinGet, and [Linux package manager](#install-with-linux-package-managers) installations require manual updates by default.

### Auto-updates

Claude Code checks for updates on startup and periodically while running. Updates download and install in the background, then take effect the next time you start Claude Code.

Run `claude doctor` in your shell to see the result of the last update attempt Claude Code recorded. On a native installation, if it reports a failed attempt, see [`Auto-update failed` in the session footer](/docs/en/troubleshoot-install#auto-update-failed) for what to do next.

If an npm global install can't auto-update because the npm global directory isn't writable, Claude Code shows a one-time notice at startup, and `claude doctor` lists the available fixes. See [permission errors during installation](/docs/en/troubleshoot-install#permission-errors-during-installation) for details.

> [!NOTE]
>
> Homebrew, WinGet, apt, dnf, and apk installations do not auto-update by default; see below to opt in for Homebrew and WinGet. To upgrade Homebrew manually, run `brew upgrade claude-code` or `brew upgrade claude-code@latest`, depending on which cask you installed. For WinGet, run `winget upgrade Anthropic.ClaudeCode`. For Linux package managers, see the upgrade commands in [Install with Linux package managers](#install-with-linux-package-managers).
>
> To have Claude Code run the upgrade command for you on Homebrew or WinGet, set [`CLAUDE_CODE_PACKAGE_MANAGER_AUTO_UPDATE`](/docs/en/env-vars) to `1`. Claude Code then runs the upgrade in the background when a new version is available and shows a restart prompt on success. The upgrade targets only the Claude Code package and does not affect other software you have installed.
>
> On WinGet the upgrade may fail while Claude Code is running because Windows locks the executable. In that case Claude Code shows the manual command instead. apt, dnf, and apk continue to require a manual upgrade because those commands need elevated privileges.
>
> **Known issue:** Claude Code may notify you of updates before the new version is available in these package managers. If an upgrade fails, wait and try again later.
>
> Homebrew keeps old versions on disk after upgrades. Run `brew cleanup` periodically to reclaim disk space.
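
One way to opt in to package manager upgrades is sketched below. It assumes the variable can be set through the `env` key of `settings.json`, the same way as the other environment variables on this page.

```json
{
  "env": {
    "CLAUDE_CODE_PACKAGE_MANAGER_AUTO_UPDATE": "1"
  }
}
```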

#### Custom launchers

On macOS and Linux, the native installer manages the launcher at `~/.local/bin/claude` as a symlink into `~/.local/share/claude/versions/`. If you replace it with your own script, your script stays in place through auto-update and `claude update`. New versions still install under `versions/`, but you keep running whichever version your launcher starts.

With a custom launcher, Claude Code also keeps every installed version on disk because it can't tell which version the launcher needs. `claude doctor` reports that the launcher `was not created by the native installer`.
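
As an illustration, a custom launcher can be a short script that always starts one installed version. This is a minimal sketch, assuming each entry under `versions/` is the executable for that version. The `write_launcher` helper is hypothetical.

```bash
# Hypothetical helper: writes a launcher at path $1 that always runs version $2.
write_launcher() {
  # Remove the symlink first. Writing through it would overwrite the binary it points to.
  rm -f "$1"
  # Assumption: versions/<version> is the executable itself.
  cat > "$1" <<EOF
#!/bin/sh
exec "\$HOME/.local/share/claude/versions/$2" "\$@"
EOF
  chmod +x "$1"
}

# Example, using a version that is already installed:
# write_launcher ~/.local/bin/claude 2.1.89
```

`exec` replaces the script with the binary, so arguments and the exit code pass straight through.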

#### Restore the managed launcher

To let Claude Code manage `~/.local/bin/claude` again, replace your custom launcher with a symlink to an installed version:

1. If you want to keep your launcher, copy `~/.local/bin/claude` to another folder. Step 3 overwrites it.

2. In your shell, list the installed versions:

   ```bash theme={null}
   ls ~/.local/share/claude/versions/
   ```

3. Create the symlink. For `VERSION`, use a version number from the list.

   ```bash theme={null}
   ln -sfn ~/.local/share/claude/versions/VERSION ~/.local/bin/claude
   ```

4. Run `claude doctor` and check that the launcher warning is gone.
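
Steps 1 and 3 can be sketched as one function that also refuses to link to a version that isn't installed. The `restore_launcher` name and the `~/claude-launcher.bak` backup path are hypothetical choices for this example.

```bash
# Hypothetical helper: points ~/.local/bin/claude at installed version $1.
restore_launcher() {
  target="$HOME/.local/share/claude/versions/$1"
  launcher="$HOME/.local/bin/claude"
  if [ ! -e "$target" ]; then
    echo "Version $1 is not installed" >&2
    return 1
  fi
  # Back up a custom script (a regular file, not a symlink). The backup path is an assumption.
  if [ -f "$launcher" ] && [ ! -L "$launcher" ]; then
    cp -p "$launcher" "$HOME/claude-launcher.bak" || return 1
  fi
  ln -sfn "$target" "$launcher"
}

# Example: restore_launcher 2.1.89 && claude doctor
```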

### Configure release channel

Use the `autoUpdatesChannel` setting to control which release channel Claude Code follows for auto-updates and `claude update`:

* `"latest"`, the default: receive new features, including support for new models, as soon as they're released
* `"stable"`: use a version that is typically about one week old, skipping releases with major regressions

Configure this via `/config` → **Auto-update channel**, or add it to your [settings.json file](/docs/en/settings):

```json theme={null}
{
  "autoUpdatesChannel": "stable"
}
```

If you choose the stable channel, a native installation can move down to a version that's older than yours. To avoid the downgrade, also [pin a minimum version](#pin-a-minimum-version).

For enterprise deployments, you can enforce a consistent release channel across your organization using [managed settings](/docs/en/managed-settings).

Homebrew installations choose a channel by cask name instead of this setting: `claude-code` tracks stable and `claude-code@latest` tracks latest.

Installations from the apt, dnf, and apk repositories choose a channel by repository instead of this setting. To switch one, follow [Install with Linux package managers](#install-with-linux-package-managers).

### Pin a minimum version

To move a native installation to the `"stable"` [release channel](#configure-release-channel) without a downgrade, set [`minimumVersion`](/docs/en/settings-reference#minimumversion) to the version you're running. Background auto-updates and `claude update` refuse to install any version below the minimum.

Set the minimum in `/config` to have Claude Code fill in your current version, or in your settings file to type the number yourself:

* **In `/config`**: switch **Auto-update channel** to stable, then select the option to stay on your current version. If you switch back to latest in `/config`, Claude Code clears the minimum.
* **In your [settings file](/docs/en/settings)**: run `claude --version` in your shell, and set `minimumVersion` to the number at the start of the output. In the same edit, set `autoUpdatesChannel` to `"stable"`.

This `~/.claude/settings.json` switches an installation on version 2.1.323 to stable:

```json theme={null}
{
  "autoUpdatesChannel": "stable",
  "minimumVersion": "2.1.323"
}
```

The installation stays on 2.1.323 until the stable channel serves a newer version.
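
To avoid copying the number by hand, you could generate these two keys from the `claude --version` output. This sketch assumes the version number is the first word of that output. The hypothetical `stable_pin_settings` helper only prints JSON; merge it into your existing settings file yourself.

```bash
# Hypothetical helper: prints settings that pin the version reported in $1.
stable_pin_settings() {
  # Assumption: the version number is everything before the first space.
  version=${1%% *}
  printf '{\n  "autoUpdatesChannel": "stable",\n  "minimumVersion": "%s"\n}\n' "$version"
}

# On a real installation: stable_pin_settings "$(claude --version)"
stable_pin_settings "2.1.323 (Claude Code)"
```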

#### Set version limits for your organization

To enforce an organization-wide minimum that user and project settings can't override, set the `minimumVersion` key in [managed settings](/docs/en/managed-settings).

The `minimumVersion` pin only constrains updates. To make Claude Code refuse to start outside a version range, also set the managed settings [`requiredMinimumVersion`](/docs/en/settings-reference#requiredminimumversion) and [`requiredMaximumVersion`](/docs/en/settings-reference#requiredmaximumversion).
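
A managed settings file that combines these keys might look like the sketch below. The version numbers are placeholders, and the example assumes both `required` keys take version strings in the same format as `minimumVersion`. Check the linked settings reference before you deploy it.

```json
{
  "autoUpdatesChannel": "stable",
  "minimumVersion": "2.1.211",
  "requiredMinimumVersion": "2.1.211",
  "requiredMaximumVersion": "2.1.323"
}
```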

### Disable auto-updates

To turn off background updates, set the `DISABLE_AUTOUPDATER` variable to `"1"` in the `env` key of your [`settings.json`](/docs/en/settings-reference#env) file:

```json theme={null}
{
  "env": {
    "DISABLE_AUTOUPDATER": "1"
  }
}
```

On a native or npm installation, confirm the change took effect by running `claude doctor` and checking that the `Auto-updates` line shows `disabled (set by env: DISABLE_AUTOUPDATER)` instead of `enabled`.

To also block `claude update` and `claude install`, set the [`DISABLE_UPDATES`](/docs/en/env-vars) variable instead. Use this when you distribute Claude Code through your own channels and need users to stay on the version you provide.
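
A minimal sketch of that setting, assuming `DISABLE_UPDATES` is set through the `env` key and takes the value `"1"` like `DISABLE_AUTOUPDATER`:

```json
{
  "env": {
    "DISABLE_UPDATES": "1"
  }
}
```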

### Update manually

To apply an update immediately without waiting for the next background check, run:

```bash theme={null}
claude update
```

When an update installs, the command prints a line that ends with `to version <new version>`. If you're already on the newest version, it reports `Claude Code is up to date (<version>)`. Installs managed by Homebrew, WinGet, or apk report `Claude is up to date!` instead.

## Advanced installation options

These options are for installing a specific version, Linux package managers, npm, network storage, and verifying binary integrity.

### Install a specific version

The native installer accepts either a specific version number or a release channel (`latest` or `stable`). The channel you choose at install time becomes your default for auto-updates. See [configure release channel](#configure-release-channel) for more information.

To install the latest version (default):

> [tab] macOS, Linux, WSL
>
> ```bash theme={null}
> curl -fsSL https://claude.ai/install.sh | bash
> ```

> [tab] Windows PowerShell
>
> ```powershell theme={null}
> irm https://claude.ai/install.ps1 | iex
> ```

> [tab] Windows CMD
>
> ```batch theme={null}
> curl -fsSL https://claude.ai/install.cmd -o install.cmd && install.cmd && del install.cmd
> ```

To install the stable version:

> [tab] macOS, Linux, WSL
>
> ```bash theme={null}
> curl -fsSL https://claude.ai/install.sh | bash -s stable
> ```

> [tab] Windows PowerShell
>
> ```powershell theme={null}
> & ([scriptblock]::Create((irm https://claude.ai/install.ps1))) stable
> ```

> [tab] Windows CMD
>
> ```batch theme={null}
> curl -fsSL https://claude.ai/install.cmd -o install.cmd && install.cmd stable && del install.cmd
> ```

To install a specific version number:

> [tab] macOS, Linux, WSL
>
> ```bash theme={null}
> curl -fsSL https://claude.ai/install.sh | bash -s 2.1.89
> ```

> [tab] Windows PowerShell
>
> ```powershell theme={null}
> & ([scriptblock]::Create((irm https://claude.ai/install.ps1))) 2.1.89
> ```

> [tab] Windows CMD
>
> ```batch theme={null}
> curl -fsSL https://claude.ai/install.cmd -o install.cmd && install.cmd 2.1.89 && del install.cmd
> ```

To confirm which version was installed, run `claude --version`. If you passed a version number, the command prints that exact version, such as `2.1.89 (Claude Code)`.

### Install with Linux package managers

Claude Code publishes signed apt, dnf, and apk repositories. Each repository offers two channels: `stable` serves a version that is typically about one week old, skipping releases with major regressions, and `latest` serves every release as soon as it ships. The commands below configure the `stable` channel, which fits most users; each tab also shows the `latest` repository URL. Package manager installations do not auto-update through Claude Code; updates arrive through your normal system upgrade workflow.

All repositories are signed with the [Claude Code release signing key](#binary-integrity-and-code-signing). Before trusting the key, verify it as described in each tab.

> [tab] apt
>
> For Debian and Ubuntu. The install commands below download the signing key with `curl` and verify it with `gpg`, which fresh Debian and Ubuntu installations may not include. If either command reports `command not found`, install both first:
>
> ```bash theme={null}
> sudo apt install curl gnupg
> ```
>
> Create a directory for the signing key, then download the key into it:
>
> ```bash theme={null}
> sudo install -d -m 0755 /etc/apt/keyrings
> sudo curl -fsSL https://downloads.claude.ai/keys/claude-code.asc \
>   -o /etc/apt/keyrings/claude-code.asc
> ```
>
> If this download fails, `apt update` later fails with `NO_PUBKEY BAA929FF1A7ECACE`. Confirm the key downloaded and belongs to Anthropic before continuing:
>
> ```bash theme={null}
> gpg --show-keys /etc/apt/keyrings/claude-code.asc
> ```
>
> The only fingerprint gpg prints should be `31DDDE24DDFAB679F42D7BD2BAA929FF1A7ECACE`. If gpg prints one of these errors instead, fix it and rerun the `gpg` command:
>
> * **`No such file or directory` or `no valid OpenPGP data found`**: the download failed or returned the wrong content. Confirm your network can reach `downloads.claude.ai`, then rerun the download command.
> * **`Permission denied`**: your system saved the key so that only root can read it. Because apt reads the key as a non-root user, `apt update` would fail with `is not signed`. Make the key readable by all users:
>
>   ```bash theme={null}
>   sudo chmod a+r /etc/apt/keyrings/claude-code.asc
>   ```
>
> Register the repository on the `stable` channel and install:
>
> ```bash theme={null}
> echo "deb [signed-by=/etc/apt/keyrings/claude-code.asc] https://downloads.claude.ai/claude-code/apt/stable stable main" \
>   | sudo tee /etc/apt/sources.list.d/claude-code.list
> sudo apt update
> sudo apt install claude-code
> ```
>
> To use the `latest` channel instead, both the URL path and the suite name change. Use this `deb` line:
>
> ```bash theme={null}
> echo "deb [signed-by=/etc/apt/keyrings/claude-code.asc] https://downloads.claude.ai/claude-code/apt/latest latest main" \
>   | sudo tee /etc/apt/sources.list.d/claude-code.list
> ```
>
> To upgrade later, run `sudo apt update && sudo apt upgrade claude-code`.

> [tab] dnf
>
> For Fedora and RHEL. The following commands configure the `stable` channel:
>
> ```bash theme={null}
> sudo tee /etc/yum.repos.d/claude-code.repo <<'EOF'
> [claude-code]
> name=Claude Code
> baseurl=https://downloads.claude.ai/claude-code/rpm/stable
> enabled=1
> gpgcheck=1
> gpgkey=https://downloads.claude.ai/keys/claude-code.asc
> EOF
> sudo dnf install claude-code
> ```
>
> To use the `latest` channel instead, set `baseurl` to the `latest` repository:
>
> ```ini theme={null}
> baseurl=https://downloads.claude.ai/claude-code/rpm/latest
> ```
>
> dnf downloads the key on first install and prompts you to confirm the fingerprint. Verify it matches `31DD DE24 DDFA B679 F42D 7BD2 BAA9 29FF 1A7E CACE` before accepting.
>
> To upgrade later, run `sudo dnf upgrade claude-code`.

> [tab] apk
>
> For Alpine Linux. The following commands configure the `stable` channel:
>
> ```sh theme={null}
> wget -O /etc/apk/keys/claude-code.rsa.pub \
>   https://downloads.claude.ai/keys/claude-code.rsa.pub
> echo "https://downloads.claude.ai/claude-code/apk/stable" >> /etc/apk/repositories
> apk add bash claude-code
> ```
>
> To switch to the `latest` channel, remove the `stable` repository line and add the `latest` repository:
>
> ```sh theme={null}
> sed -i '\|downloads.claude.ai/claude-code/apk/stable|d' /etc/apk/repositories
> echo "https://downloads.claude.ai/claude-code/apk/latest" >> /etc/apk/repositories
> ```
>
> Before you run `apk add`, verify the downloaded key with `sha256sum /etc/apk/keys/claude-code.rsa.pub`, which should report `395759c1f7449ef4cdef305a42e820f3c766d6090d142634ebdb049f113168b6`.
>
> To upgrade later, run `apk update && apk upgrade claude-code`.
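
For unattended apt installs, the fingerprint check can be scripted against gpg's machine-readable output. This is a minimal sketch: it reads a `--with-colons` listing, where a `fpr` record carries the fingerprint in field 10, and passes only when the file holds exactly one primary key with the expected fingerprint. The `only_expected_key` helper is hypothetical.

```bash
EXPECTED_FPR=31DDDE24DDFAB679F42D7BD2BAA929FF1A7ECACE

# Hypothetical helper: reads gpg colon output on stdin.
only_expected_key() {
  # Keep the first fpr record after each pub record, which skips subkey fingerprints.
  found=$(awk -F: '$1 == "pub" { want = 1 } $1 == "fpr" && want { print $10; want = 0 }')
  [ "$found" = "$EXPECTED_FPR" ]
}

# Example:
# gpg --show-keys --with-colons /etc/apt/keyrings/claude-code.asc | only_expected_key \
#   || echo "Unexpected key, stop here"
```

An empty listing or a second primary key makes the comparison fail.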

### Install with npm

> [!NOTE]
>
> If `npm --version` prints a version starting with `12` in your shell, follow [Fix an npm 12 install](/docs/en/troubleshoot-install#fix-an-npm-12-install) instead. Don't install with `sudo`. Claude Code runs npm without `sudo` when it updates itself, so an install that needs `sudo` can't update automatically.

You can also install Claude Code as a global npm package. The npm package requires [Node.js 18 or later](https://nodejs.org/en/download). On an older Node.js version, npm by default prints an `EBADENGINE` warning and completes the install.

```bash theme={null}
npm install -g @anthropic-ai/claude-code@latest
```

The npm package installs the same native binary as the standalone installer. npm pulls the binary in through a per-platform optional dependency such as `@anthropic-ai/claude-code-darwin-arm64`, and a postinstall step links it into place. The installed `claude` binary does not itself invoke Node.

Supported npm install platforms are `darwin-arm64`, `darwin-x64`, `linux-x64`, `linux-arm64`, `linux-x64-musl`, `linux-arm64-musl`, `win32-x64`, and `win32-arm64`. Your package manager must allow optional dependencies. See [troubleshooting](/docs/en/troubleshoot-install#native-binary-not-found-after-npm-install) if the binary is missing after install.

To upgrade an npm installation, run `npm install -g @anthropic-ai/claude-code@latest`. Avoid `npm update -g`, which respects the semver range from the original install and may not move you to the newest release.

> [!WARNING]
>
> Do NOT use `sudo npm install -g`, because it can cause permission issues and security risks. If you encounter permission errors, see [troubleshooting permission errors](/docs/en/troubleshoot-install#permission-errors-during-installation).
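
The npm 12 and `sudo` caveats can be checked before you install. This sketch treats a writable global prefix, as reported by `npm prefix -g`, as a rough sign that `sudo` won't be needed; that is an assumption and may not cover every setup. The `npm_preflight` helper is hypothetical.

```bash
# Hypothetical helper: $1 is the npm version, $2 is the global prefix directory.
npm_preflight() {
  case $1 in
    12.*) echo "npm 12 detected: follow the npm 12 instructions"; return 1 ;;
  esac
  # Assumption: a writable prefix means the global install won't need sudo.
  if [ ! -w "$2" ]; then
    echo "Global prefix is not writable: fix permissions instead of using sudo"
    return 1
  fi
  echo "ok"
}

# Example: npm_preflight "$(npm --version)" "$(npm prefix -g)"
```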

### Install on network storage

A running session reads parts of the Claude Code executable from disk as it works, not only at startup. If the file becomes unreadable mid-session, for example because it was truncated or deleted on network storage, the session crashes. On Linux, your shell reports this as a `Bus error`.

When home directories live on network storage, such as an NFS home mounted on several machines, lay out installs so that each session's executable stays readable until the session ends:

* **Install on local disk**: put the binary on each machine's local filesystem, for example with a [Linux package manager](#install-with-linux-package-managers) or your own deployment tooling. A per-user npm prefix and the native installer's default `~/.local/share/claude/versions/` directory both sit in the home directory.
* **Keep each version in its own directory**: upgrading an npm installation in place with `npm install -g` deletes the previous binary. On storage that several machines share, that removes the file that sessions on the other machines are still running. Install each new version next to the old ones and move users to it.
* **Delete an old version only when no machine can still be running it**: a machine can't see processes running on other machines, so checking for running processes before you delete isn't enough.
* **Turn off Claude Code's own updates**: set [`DISABLE_UPDATES`](/docs/en/env-vars) and install new versions with your own tooling. Otherwise an auto-update of an npm installation on one machine runs the same in-place upgrade and removes the binary that sessions on other machines are running. Setting `DISABLE_AUTOUPDATER` alone isn't enough, because users can still run `claude update` and `claude install`. See [Disable auto-updates](#disable-auto-updates).
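
The side-by-side layout in this list could be sketched as follows. The `add_version` helper, the `/opt/claude` root, and the `current` symlink are all hypothetical choices for your own deployment tooling, not paths that Claude Code uses.

```bash
# Hypothetical helper: installs binary $3 as version $2 under root directory $1.
add_version() {
  dest="$1/$2"
  # Never overwrite a version in place: a running session may still be reading it.
  if [ -e "$dest" ]; then
    echo "Version $2 already exists" >&2
    return 1
  fi
  mkdir -p "$dest" &&
    cp "$3" "$dest/claude" &&
    chmod 0755 "$dest/claude" &&
    ln -sfn "$2" "$1/current" # New sessions start from current/claude.
}

# Example (root path is an assumption): add_version /opt/claude 2.1.89 ./claude
```

Moving the symlink changes only which version new sessions start. Older binaries stay on disk until you delete them.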

The native installer deletes old versions from `~/.local/share/claude/versions/` on its own, which matters when that directory is on shared storage. Besides the version the launcher points to and any version a session on the same machine is running, it keeps the two newest versions and can delete the rest.

A session on another machine that is running a deleted version loses its binary. With a [custom launcher](#custom-launchers), Claude Code keeps every installed version and leaves cleanup to you.

### Binary integrity and code signing

Each release publishes a `manifest.json` containing SHA256 checksums for every platform binary. The manifest is signed with an Anthropic GPG key. After you verify the manifest's signature, a binary whose checksum matches its manifest entry is verified too.

#### Verify the manifest signature

Steps 1-3 require a POSIX shell with `gpg` and `curl`. On Windows, run them in Git Bash or WSL. Step 4 includes a PowerShell option.

**1. Download and import the public key**

The release signing key is published at a fixed URL.

```bash theme={null}
curl -fsSL https://downloads.claude.ai/keys/claude-code.asc | gpg --import
```

Display the fingerprint of the imported key.

```bash theme={null}
gpg --fingerprint security@anthropic.com
```

Confirm the output includes this fingerprint:

```text theme={null}
31DD DE24 DDFA B679 F42D  7BD2 BAA9 29FF 1A7E CACE
```

**2. Download the manifest and signature**

Set `VERSION` to the release you want to verify.

```bash theme={null}
REPO=https://downloads.claude.ai/claude-code-releases
VERSION=2.1.89
curl -fsSLO "$REPO/$VERSION/manifest.json"
curl -fsSLO "$REPO/$VERSION/manifest.json.sig"
```

**3. Verify the signature**

Verify the detached signature against the manifest.

```bash theme={null}
gpg --with-fingerprint --verify manifest.json.sig manifest.json
```

A valid result reports `Good signature from "Anthropic Claude Code Release Signing <security@anthropic.com>"`. With default settings, `gpg` also prints `WARNING: This key is not certified with a trusted signature!` for a freshly imported key. This is expected. The `Good signature` line confirms the cryptographic check passed.

To check that Anthropic's key signed the manifest, compare the `Primary key fingerprint` line at the end of the output with the fingerprint this page lists in Step 1. If they match and the output shows no `BAD signature`, continue to Step 4. Otherwise, don't use this manifest.

**4. Check the binary against the manifest**

Compare the SHA256 checksum of the binary with the value listed under `platforms.<platform>.checksum` in `manifest.json`. The commands below assume a `claude` binary in the current directory. To verify an installed native binary instead, run the command against `~/.local/share/claude/versions/VERSION`, replacing `VERSION` with the release you set in Step 2.

> [tab] Linux
>
> ```bash theme={null}
> sha256sum claude
> ```

> [tab] macOS
>
> ```bash theme={null}
> shasum -a 256 claude
> ```

> [tab] Windows PowerShell
>
> ```powershell theme={null}
> (Get-FileHash claude.exe -Algorithm SHA256).Hash.ToLower()
> ```
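
To compare the values in a script rather than by eye, a sketch like this may help on Linux and macOS. The helper names are hypothetical. The usage lines assume `jq` is installed and that the manifest uses platform keys such as `linux-x64`; check your `manifest.json` for the exact key.

```bash
# Hypothetical helper: prints the SHA256 of file $1, using sha256sum or shasum.
sha256_of() {
  if command -v sha256sum >/dev/null 2>&1; then
    sha256sum "$1"
  else
    shasum -a 256 "$1"
  fi | awk '{ print $1 }'
}

# Hypothetical helper: succeeds when file $1 matches the non-empty checksum $2.
checksum_matches() {
  [ -n "$2" ] && [ "$(sha256_of "$1")" = "$2" ]
}

# Example (jq and the platform key are assumptions):
# expected=$(jq -r '.platforms["linux-x64"].checksum' manifest.json)
# checksum_matches ./claude "$expected" && echo "match"
```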

> [!NOTE]
>
> Manifest signatures are available for releases from `2.1.89` onward. Earlier releases publish checksums in `manifest.json` without a detached signature.

#### Platform code signatures

In addition to the signed manifest, individual binaries carry platform-native code signatures where supported.

* **macOS**: signed by "Anthropic PBC" and notarized by Apple. Verify with `codesign --verify --verbose ./claude`.
* **Windows**: signed by "Anthropic, PBC". Verify with `Get-AuthenticodeSignature .\claude.exe`.
* **Linux**: binaries are not individually code-signed. If you download directly from the `claude-code-releases` bucket or use the native installer, verify integrity with the manifest signature above. If you install with [apt, dnf, or apk](#install-with-linux-package-managers), your package manager verifies signatures automatically using the repository signing key.

#### Allowlist Claude Code in macOS endpoint security software

If endpoint security software blocks Claude Code on macOS, allowlist it by its Team ID and signing identifier so your allowlist rule keeps matching after an update. The Claude Code CLI and the binary bundled in the [VS Code extension](/docs/en/vs-code) are both signed with these values:

* **Team ID**: `Q6L2SF6YDW`, which other Anthropic apps such as Claude Desktop also use
* **Signing identifier**: `com.anthropic.claude-code`

If your rule matches a file hash or an exact path, an update can break it. Each release has a new hash, and the native installer, Homebrew, and the VS Code extension put each version's binary at a new path.
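
Before you write the rule, you can confirm that a binary carries these values. This sketch reads the output of `codesign -dv`, which prints signature details to standard error, and assumes it contains `Identifier=` and `TeamIdentifier=` lines. The `signed_as_claude_code` helper is hypothetical.

```bash
# Hypothetical helper: reads `codesign -dv` output on stdin.
signed_as_claude_code() {
  details=$(cat)
  # Assumption: each value appears on its own line in KEY=VALUE form.
  printf '%s\n' "$details" | grep -qxF 'TeamIdentifier=Q6L2SF6YDW' &&
    printf '%s\n' "$details" | grep -qxF 'Identifier=com.anthropic.claude-code'
}

# Example on macOS:
# codesign -dv ./claude 2>&1 | signed_as_claude_code && echo "values match"
```

`codesign -dv` only displays signature details. Use `codesign --verify` to check that the signature is valid.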

## Uninstall Claude Code

To remove Claude Code, follow the instructions for your installation method. If `claude` still runs afterward, you likely have a second installation or a leftover shell alias from an older installer. See [Check for conflicting installations](/docs/en/troubleshoot-install#check-for-conflicting-installations) to find and remove it.
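
On macOS, Linux, or WSL, one quick way to spot a second installation is to list every `claude` executable on your `PATH`. This is a minimal sketch, and the `list_on_path` helper is hypothetical.

```bash
# Hypothetical helper: prints every executable named $1 on PATH, in lookup order.
list_on_path() {
  printf '%s\n' "$PATH" | tr ':' '\n' | while IFS= read -r dir; do
    if [ -x "$dir/$1" ]; then
      echo "$dir/$1"
    fi
  done
}

list_on_path claude
```

This finds files only. To see aliases as well, run `type -a claude` in an interactive Bash or Zsh shell.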

### Uninstall a native installation

To uninstall a native installation of Claude Code, remove the binary and version files:

> [tab] macOS, Linux, WSL
>
> ```bash theme={null}
> rm -f ~/.local/bin/claude
> rm -rf ~/.local/share/claude
> ```
>
> To remove the `PATH` entry that the installer added, check your shell startup files, such as `~/.zshrc`. In each file that has the comment `# Added by Claude Code's installer`, delete the comment and the `PATH` line under it.

> [tab] Windows PowerShell
>
> ```powershell theme={null}
> Remove-Item -Path "$env:USERPROFILE\.local\bin\claude.exe" -Force
> Remove-Item -Path "$env:USERPROFILE\.local\share\claude" -Recurse -Force
> ```
>
> To remove the `PATH` entry that the installer added, open **System Properties > Environment Variables** and edit your user `Path` variable. Delete any entry that ends in `.local\share\claude\bin`.
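
On macOS, Linux, or WSL, the startup file cleanup could be previewed with a sketch like this one. It assumes the installer's comment starts its line and the `PATH` line comes directly after it. The hypothetical `strip_installer_path` helper prints the cleaned file and doesn't modify the original.

```bash
# Hypothetical helper: prints file $1 without the installer's comment and PATH line.
strip_installer_path() {
  awk -v marker="# Added by Claude Code's installer" '
    index($0, marker) == 1 { skip = 1; next }
    # Assumption: the PATH line follows the comment. Any other line is kept.
    skip { skip = 0; if ($0 ~ /PATH/) next }
    { print }
  ' "$1"
}

# Example: review the changes before editing the file.
# strip_installer_path ~/.zshrc | diff ~/.zshrc -
```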

### Uninstall with Homebrew

Remove the Homebrew cask you installed. If you installed the stable cask:

```bash theme={null}
brew uninstall --cask claude-code
```

If you installed the latest cask:

```bash theme={null}
brew uninstall --cask claude-code@latest
```

### Uninstall with WinGet

Remove the WinGet package:

```powershell theme={null}
winget uninstall Anthropic.ClaudeCode
```

### Uninstall with apt, dnf, or apk

To uninstall Claude Code with apt, dnf, or apk, remove the package and the repository configuration:

> [tab] apt
>
> ```bash theme={null}
> sudo apt remove claude-code
> sudo rm /etc/apt/sources.list.d/claude-code.list /etc/apt/keyrings/claude-code.asc
> ```

> [tab] dnf
>
> ```bash theme={null}
> sudo dnf remove claude-code
> sudo rm /etc/yum.repos.d/claude-code.repo
> ```

> [tab] apk
>
> ```sh theme={null}
> apk del claude-code
> sed -i '\|downloads.claude.ai/claude-code/apk|d' /etc/apk/repositories
> rm /etc/apk/keys/claude-code.rsa.pub
> ```

### Uninstall with npm

Remove the global npm package:

```bash theme={null}
npm uninstall -g @anthropic-ai/claude-code
```

### Remove configuration files

> [!WARNING]
>
> Removing configuration files deletes all your settings, allowed tools, MCP server configurations, and session history.

The VS Code extension, the JetBrains plugin, and the Desktop app also write to `~/.claude/`. If any of them is still installed, the directory is recreated the next time it runs. To remove Claude Code completely, uninstall the [VS Code extension](/docs/en/vs-code-settings#uninstall-the-extension), the JetBrains plugin, and the Desktop app before deleting these files.
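
If you might want these settings again, you could copy them first. This is a minimal sketch for macOS, Linux, or WSL that covers the user-level files only. The `backup_claude_config` helper and the backup folder name are hypothetical.

```bash
# Hypothetical helper: copies user-level Claude Code files into directory $1.
backup_claude_config() {
  # Restrict access, since the copy includes data such as session history.
  mkdir -p -m 700 "$1" || return 1
  for item in .claude .claude.json; do
    if [ -e "$HOME/$item" ]; then
      cp -Rp "$HOME/$item" "$1/" || return 1
    fi
  done
}

# Example (folder name is an assumption): backup_claude_config ~/claude-config-backup
```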

To remove Claude Code settings and cached data:

> [tab] macOS, Linux, WSL
>
> ```bash theme={null}
> # Remove user settings and state
> rm -rf ~/.claude
> rm ~/.claude.json
>
> # Remove project-specific settings (run from your project directory)
> rm -rf .claude
> rm -f .mcp.json
> ```

> [tab] Windows PowerShell
>
> ```powershell theme={null}
> # Remove user settings and state
> Remove-Item -Path "$env:USERPROFILE\.claude" -Recurse -Force
> Remove-Item -Path "$env:USERPROFILE\.claude.json" -Force
>
> # Remove project-specific settings (run from your project directory)
> Remove-Item -Path ".claude" -Recurse -Force
> Remove-Item -Path ".mcp.json" -Force
> ```