# Enterprise deployment overview
Source: https://code.claude.com/docs/en/third-party-integrations

Learn how Claude Code integrates with third-party services and infrastructure to meet enterprise deployment requirements.

Organizations can deploy Claude Code through Anthropic directly or through a cloud provider. This page helps you choose the right configuration.

**Deploying Claude Code across your organization?** Talk to sales about enterprise plans, SSO, and centralized billing.

## Compare deployment options

For most organizations, Claude for Teams or Claude for Enterprise provides the best experience. Team members get access to both Claude Code and Claude on the web with a single subscription, centralized billing, and no infrastructure setup required.

**Claude for Teams** is self-service and includes collaboration features, admin tools, SSO, billing management, and [server-managed settings](/docs/en/server-managed-settings) for organization-wide Claude Code configuration. Best for smaller teams that need to get started quickly.

**Claude for Enterprise** adds domain capture, role-based permissions, and compliance API access. Best for larger organizations with security and compliance requirements.

Learn more about [Team plans](https://support.claude.com/en/articles/9266767-what-is-the-team-plan) and [Enterprise plans](https://support.claude.com/en/articles/9797531-what-is-the-enterprise-plan).

The deployment options compared below cover where model inference runs. To run Claude Code [cloud sessions](/docs/en/claude-code-on-the-web) on compute your organization operates, see [self-hosted environments](/docs/en/self-hosted-environments).

If your organization has specific infrastructure requirements, compare the options below:

<table>
  <thead>
    <tr>
      <th>Feature</th>
      <th>Claude for Teams/Enterprise</th>
      <th>Anthropic Console</th>
      <th>Amazon Bedrock</th>
      <th>Claude Platform on AWS</th>
      <th>Google Cloud's Agent Platform, formerly Vertex AI</th>
      <th>Microsoft Foundry</th>
    </tr>
  </thead>

  <tbody>
    <tr>
      <td>Best for</td>
      <td>Most organizations (recommended)</td>
      <td>Individual developers</td>
      <td>AWS-native deployments</td>
      <td>AWS Marketplace billing with Claude API features</td>
      <td>GCP-native deployments</td>
      <td>Azure-native deployments</td>
    </tr>

    <tr>
      <td>Billing</td>
      <td>**Teams:** per-seat subscription with pay-as-you-go (PAYG) available, see [pricing](https://claude.com/pricing?utm_source=claude_code&utm_medium=docs&utm_content=third_party_pricing#team-&-enterprise)<br />
      **Enterprise:** [Contact Sales](https://claude.com/contact-sales?utm_source=claude_code&utm_medium=docs&utm_content=third_party_enterprise)</td>
      <td>PAYG</td>
      <td>PAYG through AWS</td>
      <td>PAYG through AWS Marketplace</td>
      <td>PAYG through GCP</td>
      <td>PAYG through Azure</td>
    </tr>

    <tr>
      <td>Regions</td>
      <td>Supported [countries](https://www.anthropic.com/supported-countries)</td>
      <td>Supported [countries](https://www.anthropic.com/supported-countries)</td>
      <td>Multiple AWS [regions](https://docs.aws.amazon.com/bedrock/latest/userguide/models-regions.html)</td>
      <td>Multiple AWS regions</td>
      <td>Multiple GCP [regions](https://cloud.google.com/vertex-ai/generative-ai/docs/learn/locations)</td>
      <td>Multiple Azure [regions](https://azure.microsoft.com/en-us/explore/global-infrastructure/products-by-region/)</td>
    </tr>

    <tr>
      <td>Prompt caching</td>
      <td>Enabled by default</td>
      <td>Enabled by default</td>
      <td>Enabled by default</td>
      <td>Enabled by default</td>
      <td>Enabled by default</td>
      <td>Enabled by default</td>
    </tr>

    <tr>
      <td>Authentication</td>
      <td>claude.ai SSO or email</td>
      <td>API key or a [Console sign-in without one](/docs/en/authentication#sign-in-without-an-api-key)</td>
      <td>API key or AWS credentials</td>
      <td>API key or AWS credentials</td>
      <td>GCP credentials</td>
      <td>API key or Microsoft Entra ID</td>
    </tr>

    <tr>
      <td>Cost tracking</td>
      <td>Usage dashboard</td>
      <td>Usage dashboard</td>
      <td>AWS Cost Explorer</td>
      <td>AWS Cost Explorer</td>
      <td>GCP Billing</td>
      <td>Azure Cost Management</td>
    </tr>

    <tr>
      <td>Includes Claude on the web</td>
      <td>Yes</td>
      <td>No</td>
      <td>No</td>
      <td>No</td>
      <td>No</td>
      <td>No</td>
    </tr>

    <tr>
      <td>Enterprise features</td>
      <td>Team management, SSO, usage monitoring</td>
      <td>None</td>
      <td>IAM policies, CloudTrail</td>
      <td>IAM policies, CloudTrail</td>
      <td>IAM roles, Cloud Audit Logs</td>
      <td>RBAC policies, Azure Monitor</td>
    </tr>
  </tbody>
</table>

For a feature-by-feature breakdown of what's available on each option, see [Feature availability](/docs/en/feature-availability).

Select a deployment option to view setup instructions:

* [Claude for Teams or Enterprise](/docs/en/authentication#claude-for-teams-or-enterprise)
* [Anthropic Console](/docs/en/authentication#claude-console-authentication)
* [Claude apps gateway](/docs/en/claude-apps-gateway), a self-hosted gateway that adds identity provider (IdP) sign-in in front of your cloud provider or the Anthropic API
* [Amazon Bedrock](/docs/en/amazon-bedrock)
* [Claude Platform on AWS](/docs/en/claude-platform-on-aws)
* [Claude Models on Google Cloud (Anthropic managed)](/docs/en/claude-models-on-google-cloud-anthropic-managed)
* [Google Cloud's Agent Platform](/docs/en/google-vertex-ai)
* [Microsoft Foundry](/docs/en/microsoft-foundry)

For Amazon Bedrock and Google Cloud's Agent Platform (formerly Vertex AI), you can also run `claude` and select **3rd-party platform** at the login prompt to launch an interactive setup wizard.

## Configure proxies and gateways

You may need to configure a corporate proxy or LLM gateway if your organization has specific network or management requirements. The two are configured separately, and you can use them together:

* **Corporate proxy**: Routes traffic through an HTTP/HTTPS proxy. Use this if your organization requires all outbound traffic to pass through a proxy server for security monitoring, compliance, or network policy enforcement. Configure with the `HTTPS_PROXY` or `HTTP_PROXY` environment variables. Learn more in [Enterprise network configuration](/docs/en/network-config).
* **LLM gateway**: A service that sits between Claude Code and the model provider to handle authentication and routing. Use this if you need centralized usage tracking across teams, custom rate limiting or budgets, or centralized authentication management. Configure with the `ANTHROPIC_BASE_URL`, `ANTHROPIC_BEDROCK_BASE_URL`, `ANTHROPIC_AWS_BASE_URL`, `ANTHROPIC_VERTEX_BASE_URL`, or `ANTHROPIC_FOUNDRY_BASE_URL` environment variables. Learn more in [LLM gateways](/docs/en/llm-gateway).
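
A minimal sketch of using both at once: it builds an environment that sets a proxy and a gateway side by side. The helper name and both URLs are hypothetical placeholders, and any credentials your gateway needs are left out.

```python
import os
from collections.abc import Mapping


def proxied_gateway_env(base: Mapping[str, str]) -> dict[str, str]:
    """Hypothetical helper: copy `base` and add proxy and gateway settings."""
    env = dict(base)
    # Hypothetical proxy URL: the network hop that outbound traffic passes through.
    env["HTTPS_PROXY"] = "http://proxy.example.com:8080"
    # Hypothetical gateway URL: the endpoint that API requests are addressed to.
    env["ANTHROPIC_BASE_URL"] = "https://llm-gateway.example.com"
    return env


env = proxied_gateway_env(os.environ)
print(env["HTTPS_PROXY"], env["ANTHROPIC_BASE_URL"])
```

A wrapper script could then start a session with `subprocess.run(["claude"], env=env)`. The two variables don't conflict because one sets how traffic leaves your network and the other sets where it is sent.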

For the per-provider environment variables that route Amazon Bedrock, Microsoft Foundry, or Google Cloud's Agent Platform through an LLM gateway, see [route to a cloud provider through a gateway](/docs/en/llm-gateway-connect#route-to-a-cloud-provider-through-a-gateway). Run `/status` in Claude Code to verify which provider, base URL, and proxy a session is using.
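
As a rough sketch, a provisioning script might pick the base URL variable from the provider. The pairing of provider to variable is assumed from the variable names, and the provider labels, helper, and gateway URL are hypothetical. Each provider may need more variables than the base URL, so check the linked page.

```python
import shlex

# Assumption: pairing inferred from variable names. The keys are hypothetical labels.
BASE_URL_VARS = {
    "anthropic-api": "ANTHROPIC_BASE_URL",
    "amazon-bedrock": "ANTHROPIC_BEDROCK_BASE_URL",
    "claude-platform-aws": "ANTHROPIC_AWS_BASE_URL",
    "google-agent-platform": "ANTHROPIC_VERTEX_BASE_URL",
    "microsoft-foundry": "ANTHROPIC_FOUNDRY_BASE_URL",
}


def gateway_export(provider: str, url: str) -> str:
    """Hypothetical helper: return a shell line that points `provider` at a gateway."""
    return f"export {BASE_URL_VARS[provider]}={shlex.quote(url)}"


# Hypothetical gateway URL.
print(gateway_export("amazon-bedrock", "https://llm-gateway.example.com/bedrock"))
```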

If your organization uses [customer-managed encryption keys](https://platform.claude.com/docs/en/manage-claude/cmek) (CMEK) and routes Claude Code through an LLM gateway or a custom `ANTHROPIC_BASE_URL`, CMEK doesn't apply to Claude Code's operational telemetry on those sessions. To turn telemetry off for every developer, deliver `DISABLE_TELEMETRY` through managed settings as shown in [Turn telemetry off for your organization](/docs/en/managed-settings#turn-telemetry-off-for-your-organization).
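
A minimal sketch of adding the variable to existing managed settings without dropping other entries. It assumes the variable goes in a managed `env` block with the value `"1"`; confirm both against the linked page. The helper and the proxy URL are hypothetical.

```python
import json


def with_telemetry_disabled(settings: dict) -> dict:
    """Hypothetical helper: return a copy of `settings` with telemetry turned off."""
    # Assumption: the variable lives under "env" and "1" turns telemetry off.
    env = {**settings.get("env", {}), "DISABLE_TELEMETRY": "1"}
    return {**settings, "env": env}


# Hypothetical existing managed settings that already set a proxy.
existing = {"env": {"HTTPS_PROXY": "http://proxy.example.com:8080"}}
print(json.dumps(with_telemetry_disabled(existing), indent=2))
```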

## Best practices for organizations

### Invest in documentation and memory

Invest in documentation so that Claude Code understands your codebase. Organizations can deploy CLAUDE.md files at multiple levels. See [where CLAUDE.md files can live](/docs/en/memory#choose-where-to-put-claude-md-files) and [how to deploy an organization-wide CLAUDE.md](/docs/en/memory#deploy-organization-wide-claude-md).

### Simplify deployment

If you have a custom development environment, provide a one-click way to install Claude Code. Removing manual setup steps is key to growing adoption across your organization.
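
One possible shape for such an installer is a script that is safe to rerun: it skips installation when `claude` is already on the `PATH`, then verifies the result. The `internal-pkg` command and the helpers are hypothetical stand-ins for your own packaging tool.

```python
import shlex
import shutil
import subprocess

# Hypothetical internal packaging command; replace with your own tooling.
INSTALL_CMD = ["internal-pkg", "install", "claude-code"]


def install_steps(already_installed: bool) -> list[list[str]]:
    """Hypothetical helper: list the commands to run, in order."""
    steps = [] if already_installed else [INSTALL_CMD]
    steps.append(["claude", "--version"])  # Confirm the binary starts.
    return steps


def run_installer(dry_run: bool = True) -> None:
    """Print each step, and execute it only when `dry_run` is False."""
    for step in install_steps(shutil.which("claude") is not None):
        print(shlex.join(step))
        if not dry_run:
            subprocess.run(step, check=True)


run_installer(dry_run=True)
```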

### Start with guided usage

Encourage new users to start with codebase Q&A, small bug fixes, or small feature requests. Have them ask Claude Code to make a plan, check its suggestions, and give feedback when it goes off track. As users get familiar with this workflow, they become more effective at letting Claude Code run more agentically.

### Pin model versions for cloud providers

If you deploy through [Amazon Bedrock](/docs/en/amazon-bedrock), [Google Cloud's Agent Platform](/docs/en/google-vertex-ai), [Microsoft Foundry](/docs/en/microsoft-foundry), or [Claude Platform on AWS](/docs/en/claude-platform-on-aws), pin specific model versions using `ANTHROPIC_DEFAULT_FABLE_MODEL`, `ANTHROPIC_DEFAULT_OPUS_MODEL`, `ANTHROPIC_DEFAULT_SONNET_MODEL`, and `ANTHROPIC_DEFAULT_HAIKU_MODEL`. Without pinning, model aliases resolve to Claude Code's built-in default for that provider, which can lag the newest release and may not yet be enabled in your account. Pinning lets you control when your users move to a new model. See [Model configuration](/docs/en/model-config#pin-models-for-third-party-deployments) for what each provider does when the default is unavailable.
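
A minimal sketch of pinning all four variables at once, assuming you deliver them through a managed `env` block. The model IDs are hypothetical placeholders: substitute the IDs your provider has enabled in your account.

```python
import json

FAMILIES = ("FABLE", "OPUS", "SONNET", "HAIKU")


def pinned_settings(model_ids: dict[str, str]) -> dict:
    """Hypothetical helper: build settings that pin every model family."""
    missing = [name for name in FAMILIES if name not in model_ids]
    if missing:
        # Fail early so no alias is left on the built-in default by accident.
        raise ValueError(f"unpinned model families: {missing}")
    # Assumption: the variables are delivered under the "env" key.
    env = {f"ANTHROPIC_DEFAULT_{name}_MODEL": model_ids[name] for name in FAMILIES}
    return {"env": env}


# Hypothetical placeholder IDs, not real model identifiers.
pins = {name: f"your-{name.lower()}-model-id" for name in FAMILIES}
print(json.dumps(pinned_settings(pins), indent=2))
```

With this setup, moving users to a new model means changing one ID and redeploying the settings after you enable that model in your account.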

### Configure security policies

To control what Claude Code is allowed to do, set [permission rules in managed settings](/docs/en/permissions#managed-settings).
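
For example, a minimal sketch that denies reads of sensitive files. The `permissions.deny` layout and the `Read(...)` rule syntax are assumptions to confirm on the linked page, and the paths and helper are hypothetical.

```python
import json


def deny_reads(paths: list[str]) -> dict:
    """Hypothetical helper: build settings that deny reading the given paths."""
    # Assumption: deny rules live under permissions.deny and use Read(<path>) syntax.
    return {"permissions": {"deny": [f"Read({path})" for path in paths]}}


# Hypothetical sensitive paths.
policy = deny_reads(["./.env", "./secrets/**"])
print(json.dumps(policy, indent=2))
```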

To limit which API providers a managed machine may use, set the [`allowedProviders`](/docs/en/settings-reference#allowedproviders) key in [endpoint-managed settings](/docs/en/managed-settings#choose-a-delivery-mechanism). This key requires Claude Code v2.1.285 or later.

This example allows only Amazon Bedrock:

```json managed-settings.json
{
  "allowedProviders": ["bedrock"]
}
```

If you also enable the Mantle endpoint, list `"mantle"` too. For some endpoints, also [set an endpoint variable in a managed `env` block](/docs/en/settings-reference#endpoints-that-need-a-pin-in-managed-env).
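
Because `allowedProviders` has a minimum version, a rollout script may want to check each machine first. A minimal sketch, assuming the output of `claude --version` contains a `major.minor.patch` number; the helper and sample strings are hypothetical.

```python
import re

MIN_VERSION = (2, 1, 285)


def supports_allowed_providers(version_output: str) -> bool:
    """Hypothetical helper: check a version string against the minimum version."""
    # Assumption: the first major.minor.patch match is the Claude Code version.
    match = re.search(r"(\d+)\.(\d+)\.(\d+)", version_output)
    if match is None:
        raise ValueError(f"no version number in {version_output!r}")
    return tuple(int(part) for part in match.groups()) >= MIN_VERSION


print(supports_allowed_providers("2.1.285"))  # True
print(supports_allowed_providers("2.1.99"))   # False
```

The comparison uses integer tuples because a plain string comparison would rank `2.1.99` above `2.1.285`.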

> [!NOTE]
>
> With Desktop signed in to claude.ai, a Cowork session [running directly on the user's machine](/docs/en/managed-settings#where-and-when-a-policy-applies) counts as [`"anthropic"`](/docs/en/settings-reference#allowedproviders). If you omit `"anthropic"` from `allowedProviders` in an MDM policy or managed settings file, that session is refused. If you include it, the list also allows sessions sent to Anthropic directly.
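
The trade-off in this note can be sketched as a simplified model of the allowlist, not Claude Code's actual enforcement logic. The provider values come from this page; the helpers and their parameters are hypothetical.

```python
def build_allowlist(mantle: bool, local_cowork: bool) -> list[str]:
    """Hypothetical helper: build allowedProviders for a Bedrock deployment."""
    providers = ["bedrock"]
    if mantle:
        providers.append("mantle")
    if local_cowork:
        # Local Cowork sessions count as "anthropic", so allowing them
        # also allows sessions sent to Anthropic directly.
        providers.append("anthropic")
    return providers


def is_allowed(provider: str, allowlist: list[str]) -> bool:
    """Simplified model (assumption): a session runs only if its provider is listed."""
    return provider in allowlist


print(is_allowed("anthropic", build_allowlist(mantle=True, local_cowork=False)))  # False
print(is_allowed("anthropic", build_allowlist(mantle=True, local_cowork=True)))   # True
```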

### Use MCP for integrations

The Model Context Protocol (MCP) gives Claude Code more information by connecting it to sources such as ticket management systems or error logs. Have one central team configure MCP servers and check a `.mcp.json` configuration into the codebase so that all users benefit. [Learn more](/docs/en/mcp).
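
A minimal sketch of generating a shared `.mcp.json` with one remote server. The `mcpServers` layout and `${VAR}` expansion are assumptions to confirm on the MCP page, and the server name, URL, and `TICKETS_TOKEN` variable are hypothetical.

```python
import json

# Assumption: servers are keyed by name under "mcpServers".
config = {
    "mcpServers": {
        # Hypothetical ticket management server and URL.
        "tickets": {
            "type": "http",
            "url": "https://mcp.example.com/tickets",
            # Assumption: ${VAR} is expanded from each user's environment.
            "headers": {"Authorization": "Bearer ${TICKETS_TOKEN}"},
        }
    }
}

mcp_json = json.dumps(config, indent=2)
print(mcp_json)  # Save this output as .mcp.json in the repository root.
```

Referencing a variable instead of a literal token keeps credentials out of version control.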

## Next steps

Once you've chosen a deployment option and configured access for your team:

1. **Roll out to your team**: Share installation instructions and have team members [install Claude Code](/docs/en/setup) and authenticate with their credentials.
2. **Set up shared configuration**: Create a [CLAUDE.md file](/docs/en/memory) in your repositories to help Claude Code understand your codebase and coding standards.
3. **Configure permissions**: Review [security settings](/docs/en/security) to define what Claude Code can and cannot do in your environment.