# Zero data retention
Source: https://code.claude.com/docs/en/zero-data-retention

Learn about Zero Data Retention (ZDR) for Claude Code, available to qualified accounts on Claude for Enterprise, including scope, disabled features, and how to request enablement.

Zero Data Retention (ZDR) for Claude Code is available to qualified accounts on Claude for Enterprise. When ZDR is enabled, prompts and model responses generated during Claude Code sessions are processed in real time and not stored by Anthropic after the response is returned, except where needed to comply with law or combat misuse.

> [!NOTE]
>
> ZDR is not included in the standard Claude for Enterprise plan and cannot be enabled from your admin settings. It is available to qualified accounts and requires separate enablement by Anthropic. If your organization requires ZDR, [contact sales](https://www.anthropic.com/contact-sales?utm_source=claude_code&utm_medium=docs&utm_content=zero_data_retention_request) or your Anthropic account team to confirm eligibility.

Claude for Enterprise organizations that have enabled HIPAA can bring local sessions under their Business Associate Agreement (BAA) without ZDR. This covers local sessions in the Claude Code CLI and in the Code tab in Claude Desktop, and takes effect once either the unified HIPAA configuration or the earlier (local mode) configuration is applied. See [Set up Claude Code for a HIPAA-ready organization](/docs/en/hipaa-setup). Organizations without the HIPAA configuration still need ZDR for BAA coverage of Claude Code. See the [Implementation Guide](https://trust.anthropic.com/resources?s=l1wrssd9hsbi4gak0tp5a6&name=%5Banthropic%5D-hipaa-ready-offering-implementation-guide) for a list of Eligible Services.

ZDR on Claude for Enterprise lets you use Claude Code with zero data retention and gives you access to these administrative capabilities:

* Cost controls per user
* [Analytics](/docs/en/analytics) dashboard
* [Server-managed settings](/docs/en/server-managed-settings)
* Audit logs

ZDR for Claude Code on Claude for Enterprise applies only to Anthropic's direct platform. For Claude deployments on Amazon Bedrock, Google Cloud's Agent Platform, or Microsoft Foundry, refer to those platforms' data retention policies.

## ZDR scope

ZDR covers Claude Code inference on Claude for Enterprise.

> [!WARNING]
>
> ZDR is enabled per organization and does not automatically apply to new organizations created under the same account. Contact your Anthropic account team to enable ZDR separately for each new organization.

### Route Claude Code traffic to your ZDR organization

ZDR applies to requests that authenticate into a ZDR-enabled organization. If a developer signs in to Claude Code with a personal account or with an API key from a different organization, those sessions are not covered. To require that developers' claude.ai logins belong to your ZDR organization, deploy the `forceLoginMethod` and `forceLoginOrgUUID` managed settings; see [Restrict login to your organization](/docs/en/authentication#restrict-login-to-your-organization), which also explains how these keys treat Claude Console logins.
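
The following minimal sketch generates a managed settings payload containing these two keys. The key names come from this page. The value `"claudeai"` is an assumption to confirm against the authentication page, the `build_login_settings` helper is hypothetical, and the all-zero UUID is a placeholder for your own organization ID.

```python
import json
import uuid


def build_login_settings(org_uuid: str) -> str:
    """Hypothetical helper: return settings JSON that pins logins to one organization."""
    # uuid.UUID raises ValueError on a malformed ID, so it fails before deployment.
    normalized = str(uuid.UUID(org_uuid))
    settings = {
        # Assumption: "claudeai" is the value that selects claude.ai login.
        "forceLoginMethod": "claudeai",
        "forceLoginOrgUUID": normalized,
    }
    return json.dumps(settings, indent=2)


# Placeholder UUID: replace it with the ID of your ZDR-enabled organization.
print(build_login_settings("00000000-0000-0000-0000-000000000000"))
```

The check validates only the format of the ID. It cannot tell you whether that organization has ZDR enabled.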

### What ZDR covers

ZDR covers model inference calls made through Claude Code on Claude for Enterprise. When you use Claude Code in your terminal, the prompts you send and the responses Claude generates are not retained by Anthropic. This applies to every model available to your ZDR organization. Some models require data retention by default; see [Model availability under ZDR](#model-availability-under-zdr).

### What ZDR does not cover

ZDR does not extend to the following, even for organizations with ZDR enabled. Except where a row says otherwise, these features follow [standard data retention policies](/docs/en/data-usage#data-retention):

| Feature | Details |
| - | - |
| Chat | Chat conversations are not covered by ZDR, including on claude.ai, in Claude Desktop, and in the Claude mobile apps. |
| Cowork | Cowork sessions are not covered by ZDR. |
| Artifacts | Artifacts in chat conversations and Cowork sessions are not covered by ZDR, and are kept until deleted unless your organization sets a retention period for them. This includes [Claude Docs](https://support.claude.com/en/articles/16923645-get-started-with-claude-docs) and [Claude Sheets](https://support.claude.com/en/articles/18324300-get-started-with-claude-sheets). Artifacts are not available in Claude Code with ZDR. |
| Claude in Chrome | The [Claude in Chrome](https://support.claude.com/en/articles/13065128-claude-in-chrome-admin-controls) browser extension is not covered by ZDR. It is [not available in Claude Code](/docs/en/chrome#chrome-availability-with-hipaa-or-zero-data-retention) with ZDR, but members can still use it outside Claude Code where your organization allows it. |
| Claude Code Analytics | Does not store prompts or model responses, but collects productivity metadata such as account emails and usage statistics. Contribution metrics are not available for ZDR organizations; the [analytics dashboard](/docs/en/analytics) shows usage metrics only. |
| User and seat management | Administrative data such as account emails and seat assignments is retained under standard policies. |
| Third-party integrations | Data processed by third-party tools, MCP servers, or other external integrations is not covered by ZDR. Review those services' data handling practices independently. |
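
Taken together, the scope rules on this page amount to three conditions that must all hold. The sketch below is a simplified model of those conditions for reasoning about coverage, not an Anthropic API. The `Request` type, the `covered_by_zdr` function, and all label strings and organization IDs are hypothetical.

```python
from dataclasses import dataclass
from typing import Optional, Set


@dataclass(frozen=True)
class Request:
    """Hypothetical description of one request; all labels are illustrative."""

    org_id: Optional[str]  # None models a personal account
    platform: str  # e.g. "anthropic", "bedrock", "google_cloud", "foundry"
    surface: str  # e.g. "claude_code_inference", "chat", "cowork", "mcp_server"


def covered_by_zdr(request: Request, zdr_orgs: Set[str]) -> bool:
    """Return True only when all three scope conditions hold."""
    return (
        request.org_id in zdr_orgs  # ZDR is enabled per organization
        and request.platform == "anthropic"  # Anthropic's direct platform only
        and request.surface == "claude_code_inference"  # Claude Code inference only
    )


zdr_orgs = {"org-a"}  # hypothetical ID of a ZDR-enabled organization
print(covered_by_zdr(Request("org-a", "anthropic", "claude_code_inference"), zdr_orgs))  # True
print(covered_by_zdr(Request("org-a", "anthropic", "chat"), zdr_orgs))  # False
print(covered_by_zdr(Request(None, "anthropic", "claude_code_inference"), zdr_orgs))  # False
```

The model treats any surface other than Claude Code inference as uncovered, and it leaves out retention required by law or for Usage Policy violations.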

## Features disabled under ZDR

When ZDR is enabled for a Claude Code organization on Claude for Enterprise, the following features, which require storing prompts or completions, are automatically disabled on the backend:

| Feature | Reason |
| - | - |
| [Cloud sessions](/docs/en/claude-code-on-the-web), including those started from the [Desktop app](/docs/en/desktop#cloud-sessions) | Requires server-side storage of session data, including conversation history with prompts and completions. |
| [Chat and Cowork unified](https://support.claude.com/en/articles/17444462-set-up-and-manage-the-new-unified-claude-experience-for-your-enterprise-organization) | Requires cloud sessions. |
| [Claude Tag](https://claude.com/docs/claude-tag) | Retains channel memory and session transcripts. |
| [Artifacts](/docs/en/artifacts) in Claude Code, including [Claude Docs](https://support.claude.com/en/articles/16923645-get-started-with-claude-docs) and [Claude Sheets](https://support.claude.com/en/articles/18324300-get-started-with-claude-sheets) | Requires storing their content on Anthropic-operated infrastructure. |
| Feedback submission (`/feedback`, `/bug`, `/share`) | Submitting feedback sends conversation data to Anthropic. |
| [Remote Control](/docs/en/remote-control) | Stores the session transcript on Anthropic servers to sync the conversation across devices. |

The backend blocks these features regardless of what the client displays. A disabled feature may still appear in the Claude Code terminal during startup, but attempting to use it returns an error stating that the organization's policies do not allow that action.

Future features may also be disabled if they require storing prompts or completions.
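
Before requesting ZDR, it can help to check which parts of a team's workflow depend on a disabled feature. This minimal sketch compares a list of features in use against the table above. The slash commands come from the table, while the other labels, the `blocked_under_zdr` helper, and the sample workflow are hypothetical.

```python
from typing import Iterable, List

# Snapshot of the table on this page. Labels other than the slash commands
# are hypothetical shorthand, and the set may grow over time.
DISABLED_UNDER_ZDR = frozenset({
    "cloud_sessions",
    "chat_cowork_unified",
    "claude_tag",
    "artifacts",
    "/feedback",
    "/bug",
    "/share",
    "remote_control",
})


def blocked_under_zdr(features_in_use: Iterable[str]) -> List[str]:
    """Hypothetical helper: return the used features that ZDR disables, sorted."""
    return sorted(DISABLED_UNDER_ZDR.intersection(features_in_use))


# Hypothetical workflow for one team.
workflow = ["local_sessions", "remote_control", "/share", "/model"]
print(blocked_under_zdr(workflow))  # ['/share', 'remote_control']
```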

### Model availability under ZDR

Claude Fable 5.2, Fable 5.1, and Fable 5 are [Covered Models](https://support.claude.com/en/articles/15425695-covered-models) that [require data retention](https://platform.claude.com/docs/en/manage-claude/api-and-data-retention#model-specific-data-retention-requirements) by default. The Covered Models policies, not Claude Code, determine whether a ZDR organization or workspace can use them. If your organization can't use them, the models are either absent from the `/model` picker or shown as disabled, and the server rejects requests for them regardless of client configuration.

Claude Opus 5.6, the [default model](/docs/en/model-config#default-model-setting) on most plans, is also a Covered Model. It requires data retention unless two conditions are met: Anthropic confirms that your organization is eligible to run it under ZDR for internal use, and you accept any required terms. To check your eligibility, contact your Anthropic account team or see [Model-specific data retention requirements](https://platform.claude.com/docs/en/manage-claude/api-and-data-retention#model-specific-data-retention-requirements). Models other than Opus 5.6 and the Fable models listed above remain available under ZDR.
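
The availability rules above can be summarized as a small decision function. This is a sketch of the documented logic only, since the server makes the actual decision. The function name, its parameters, and the returned strings are hypothetical, and models are identified by display name rather than API ID.

```python
# Display names from this page, not API model IDs.
FABLE_MODELS = {"Fable 5.2", "Fable 5.1", "Fable 5"}


def availability_under_zdr(
    model: str,
    eligibility_confirmed: bool = False,
    required_terms_accepted: bool = False,
) -> str:
    """Hypothetical summary of model availability for a ZDR organization."""
    if model in FABLE_MODELS:
        # Decided outside Claude Code, so this sketch cannot answer yes or no.
        return "governed by Covered Models policies"
    if model == "Opus 5.6":
        # Both conditions must hold; pass True for terms if none are required.
        if eligibility_confirmed and required_terms_accepted:
            return "available"
        return "requires data retention"
    # Assumption: any other input is a valid model name; it is not validated here.
    return "available"


print(availability_under_zdr("Opus 5.6"))  # requires data retention
print(availability_under_zdr("Opus 5.6", True, True))  # available
print(availability_under_zdr("Opus 5.5"))  # available
```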

#### Switch to a model available under ZDR

If you see `In order to access this model, your organization or workspace must have data retention enabled.`, run `/model claude-opus-5-5` to switch to Opus 5.5. If the message appears again, change the model [where you set it](/docs/en/model-config#setting-your-model). To choose the Opus version for your organization, see [Control the model users run on](/docs/en/model-config#control-the-model-users-run-on).
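
If you set the model in a JSON settings file, the change is a one-key update. This minimal sketch assumes the file stores the choice under a top-level `model` key; confirm this on the model configuration page. The `pin_model` helper and the sample file contents are hypothetical, and the demo writes to a temporary directory so it leaves your real settings untouched.

```python
import json
import tempfile
from pathlib import Path


def pin_model(settings_path: Path, model: str) -> dict:
    """Hypothetical helper: set the model key and keep all other settings."""
    settings = {}
    if settings_path.exists():
        settings = json.loads(settings_path.read_text(encoding="utf-8"))
    # Assumption: the model is stored under a top-level "model" key.
    settings["model"] = model
    settings_path.write_text(json.dumps(settings, indent=2) + "\n", encoding="utf-8")
    return settings


# Demo against a throwaway file with placeholder contents.
with tempfile.TemporaryDirectory() as tmp:
    path = Path(tmp) / "settings.json"
    path.write_text('{"model": "previous-model", "otherKey": true}', encoding="utf-8")
    print(pin_model(path, "claude-opus-5-5"))
```

Reading the file before writing preserves unrelated keys. If the model is set somewhere else, such as a startup flag or an environment variable, change it there instead.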

## Data retention for policy violations

Even with ZDR enabled, Anthropic may retain data where required by law or to address Usage Policy violations. If a session is flagged for a policy violation, Anthropic may retain the associated inputs and outputs for up to 2 years, consistent with Anthropic's standard ZDR policy.

## Request ZDR

To request ZDR for Claude Code on Claude for Enterprise, [contact sales](https://www.anthropic.com/contact-sales?utm_source=claude_code&utm_medium=docs&utm_content=zero_data_retention_request) or your Anthropic account team. Your account team submits the request internally, and Anthropic reviews it and enables ZDR for your organization after confirming eligibility. All enablement actions are audit-logged.

If you currently use ZDR for Claude Code through pay-as-you-go API keys, you can move to Claude for Enterprise to gain administrative features while keeping ZDR for Claude Code. Contact your account team to coordinate the migration.