# Use Claude Code with a screen reader
Source: https://code.claude.com/docs/en/accessibility

Set up Claude Code for screen readers such as VoiceOver and NVDA, and configure settings for screen magnifiers, reduced motion, and colorblind-friendly themes.

Claude Code has a screen reader mode that replaces its visual terminal interface with plain, linear text. Instead of boxes, progress animations, and in-place redraws, Claude Code prints labeled lines that a screen reader such as VoiceOver or NVDA reads in order. You can hold a full conversation, approve tool permissions, and review output end to end.

Screen reader mode is opt-in. If you use a screen magnifier, reduced motion, or a colorblind-friendly theme instead of a screen reader, set `CLAUDE_CODE_ACCESSIBILITY`, `prefersReducedMotion`, or `theme` from the [Accessibility settings](#accessibility-settings) table. In VS Code, the extension's chat panel [works with your screen reader](/docs/en/vs-code-settings#use-a-screen-reader) without this mode, on Claude Code v2.1.236 or later.

## Turn on screen reader mode

Pick the method that matches how often you use a screen reader:

* For one session: run `claude --ax-screen-reader`.
* For sessions started from one shell: set the `CLAUDE_AX_SCREEN_READER` environment variable to `1`. In Bash or Zsh, run `export CLAUDE_AX_SCREEN_READER=1`. In PowerShell, run `$env:CLAUDE_AX_SCREEN_READER = "1"`. Add that line to your shell profile to keep it for future shells.
* For every session on the machine: add `"axScreenReader": true` to your user [settings file](/docs/en/settings). The setting applies in any terminal, including the VS Code integrated terminal.
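
To keep the environment variable for future Bash or Zsh shells, you can append the `export` line to your profile. This is a minimal sketch: the `persist_screen_reader_mode` helper is hypothetical, and the profile path you pass depends on your shell.

```shell
# Hypothetical helper: append the export line to a shell profile once.
persist_screen_reader_mode() {
  profile="$1"
  line='export CLAUDE_AX_SCREEN_READER=1'
  # -x matches the whole line, -F treats it as literal text,
  # -q prints nothing, and -s hides the error for a missing file.
  # The leading newline covers a profile that doesn't end with one.
  grep -qsxF "$line" "$profile" || printf '\n%s\n' "$line" >> "$profile"
}

# Example (the path is an assumption; use your own shell's profile):
# persist_screen_reader_mode "$HOME/.zshrc"
```

Running the helper a second time leaves the profile unchanged.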

If you combine methods, Claude Code applies the [`--ax-screen-reader`](/docs/en/cli-reference#cli-flags) flag over the [`CLAUDE_AX_SCREEN_READER`](/docs/en/env-vars#variables) environment variable, and the variable over the [`axScreenReader`](/docs/en/settings-reference#axscreenreader) setting.

If you use Claude Code over SSH, set the environment variable or setting on the remote machine where Claude Code runs.
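
One way to set the variable on the remote side for a single session is to put the assignment inside the remote command. This sketch assumes a POSIX-style remote shell with `claude` on its `PATH`; the `remote_claude` helper and the host name are hypothetical.

```shell
# Hypothetical helper: start Claude Code on a remote host in screen reader mode.
remote_claude() {
  host="$1"
  # -t allocates a terminal for the interactive session.
  # The quoted assignment runs in the remote shell, not the local one.
  ssh -t "$host" 'CLAUDE_AX_SCREEN_READER=1 claude'
}

# Example with a placeholder host:
# remote_claude me@example.com
```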

The first line Claude Code prints confirms the mode: `[Screen Reader Mode: on via flag]`, `[Screen Reader Mode: on via env]`, or `[Screen Reader Mode: on via settings]`.
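
The following sketch models how the flag, the variable, and the setting combine to produce that line. It illustrates the precedence order and isn't Claude Code's implementation. The `screen_reader_status` function, its arguments, and the `off` output are hypothetical.

```shell
# Hypothetical model of the precedence order: flag, then variable, then setting.
# Arguments: flag (yes or no), variable value (1, 0, or empty), setting (true or false).
screen_reader_status() {
  flag="$1"; env_value="$2"; setting="$3"
  if [ "$flag" = "yes" ]; then
    echo '[Screen Reader Mode: on via flag]'
  elif [ "$env_value" = "1" ]; then
    echo '[Screen Reader Mode: on via env]'
  elif [ "$env_value" = "0" ]; then
    echo 'off'   # placeholder: a value of 0 overrides the setting
  elif [ "$setting" = "true" ]; then
    echo '[Screen Reader Mode: on via settings]'
  else
    echo 'off'   # placeholder: nothing turned the mode on
  fi
}

screen_reader_status no "" true   # prints [Screen Reader Mode: on via settings]
screen_reader_status no 0 true    # prints off
```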

### Project settings can't turn on screen reader mode

The startup line `Screen reader mode is off: project settings can't turn it on` means the project asked for screen reader mode and nothing else turns it on. Claude Code ignores both the `axScreenReader` key and a `CLAUDE_AX_SCREEN_READER` value under `env` in the project's `.claude/settings.json` and `.claude/settings.local.json`, whatever their value.

* **To turn the mode on**: start Claude Code with `--ax-screen-reader`, set `CLAUDE_AX_SCREEN_READER` to `1` in your shell, or add `"axScreenReader": true` to your user [settings file](/docs/en/settings) and restart Claude Code. Once you turn the mode on, the [confirmation line](#turn-on-screen-reader-mode) appears at startup instead.
* **If you don't use a screen reader**: you don't need to do anything. To stop the line from appearing, add `"axScreenReader": false` to your user settings file, or remove the `axScreenReader` key and the `CLAUDE_AX_SCREEN_READER` variable from the project's settings files.
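
To find the entries to remove, you can search the two project settings files for both names. This is a minimal sketch that matches text rather than parsing JSON; the `find_project_ax_settings` helper is hypothetical.

```shell
# Hypothetical helper: list project settings lines that mention screen reader mode.
find_project_ax_settings() {
  root="${1:-.}"   # project directory, defaulting to the current one
  for file in "$root/.claude/settings.json" "$root/.claude/settings.local.json"; do
    [ -f "$file" ] || continue
    # -H prints the file name and -n prints the line number of each match.
    grep -nHE '"(axScreenReader|CLAUDE_AX_SCREEN_READER)"' "$file" || true
  done
}

# Example, from the project root:
# find_project_ax_settings
```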

## Turn off screen reader mode

Reverse whichever method turned the mode on: start without the flag, unset the environment variable, or set `axScreenReader` to `false` in your user settings file. If you set `CLAUDE_AX_SCREEN_READER` to `0`, Claude Code keeps the mode off even when the setting is `true`.
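
In Bash or Zsh, unsetting the variable and setting it to `0` have different effects. This sketch shows both; the `claude_visual` wrapper is a hypothetical name.

```shell
# Remove the variable from this shell, so the axScreenReader setting decides again.
unset CLAUDE_AX_SCREEN_READER

# Hypothetical wrapper: keep the mode off for one session,
# even when axScreenReader is true in your user settings file.
claude_visual() {
  CLAUDE_AX_SCREEN_READER=0 claude "$@"
}
```

If you added the `export` line to your shell profile, remove it there too, or new shells turn the mode back on.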

## Accessibility settings

The table lists each accessibility option, whether you set it as a flag, an environment variable, or a setting, and what it changes.

| Option | Type | What it changes |
| :- | :- | :- |
| [`--ax-screen-reader`](/docs/en/cli-reference#cli-flags) | Flag | Screen reader mode for one session. |
| [`CLAUDE_AX_SCREEN_READER`](/docs/en/env-vars#variables) | Environment variable | Screen reader mode for sessions started from the shell where you set it. |
| [`axScreenReader`](/docs/en/settings-reference#axscreenreader) | Setting | Screen reader mode for every session when `true`. |
| [`CLAUDE_AX_STARTUP_QUIET_MS`](/docs/en/env-vars#variables) | Environment variable | How many milliseconds Claude Code waits after the confirmation line before it draws the first prompt in screen reader mode. Requires Claude Code v2.1.217 or later. |
| [`CLAUDE_AX_PREPARK_MS`](/docs/en/env-vars#variables) | Environment variable | How many milliseconds Claude Code holds the terminal cursor at the start of the current line before writing a new or changed line in screen reader mode. Applies only when you set it. Requires Claude Code v2.1.233 or later. |
| [`CLAUDE_AX_ANNOUNCEMENT_HOLD_MS`](/docs/en/env-vars#variables) | Environment variable | How many milliseconds the screen stops updating after you approve a plan in screen reader mode, so your screen reader can announce the new permission mode. Requires Claude Code v2.1.288 or later. |
| [`CLAUDE_CODE_ACCESSIBILITY`](/docs/en/env-vars#variables) | Environment variable | When set to `1`, a terminal cursor that stays visible for screen magnifiers such as macOS Zoom. The cursor follows the input caret and the highlighted row in menus and panels such as `/config` and `/plugin`. |
| [`prefersReducedMotion`](/docs/en/settings-reference#prefersreducedmotion) | Setting | When `true`, spinners, shimmer, and other animations are reduced or removed. |
| [`theme`](/docs/en/settings-reference#theme) | Setting | The interface colors, including the colorblind-friendly `dark-daltonized` and `light-daltonized` themes. You can also pick one with [`/theme`](/docs/en/commands#all-commands). |
| [`preferredNotifChannel`](/docs/en/settings-reference#preferrednotifchannel) | Setting | When set to `"terminal_bell"`, a terminal bell that rings outside screen reader mode when Claude is waiting on you. |
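
As one possible setup for a screen magnifier, the following sketch combines the visible cursor with reduced motion, a colorblind-friendly theme, and the terminal bell. The `create_accessible_settings` helper is hypothetical, and the `~/.claude/settings.json` path in the example is an assumption; check the [settings file](/docs/en/settings) page for your location.

```shell
# Keep the terminal cursor visible for a screen magnifier in this shell.
export CLAUDE_CODE_ACCESSIBILITY=1

# Hypothetical helper: write a new settings file, refusing to overwrite an existing one.
create_accessible_settings() {
  file="$1"
  if [ -e "$file" ]; then
    echo "$file already exists; add the keys to it by hand" >&2
    return 1
  fi
  mkdir -p "$(dirname "$file")"
  cat > "$file" <<'EOF'
{
  "prefersReducedMotion": true,
  "theme": "dark-daltonized",
  "preferredNotifChannel": "terminal_bell"
}
EOF
}

# Example (assumed path for the user settings file):
# create_accessible_settings "$HOME/.claude/settings.json"
```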

## What your screen reader hears

In screen reader mode, Claude Code writes flat text:

* No box-drawing characters for the interface chrome
* No color-only cues
* No redraws of content that hasn't changed
* Progress spinners render as static text
* Tables in Claude's replies read as `Header: value` sentences instead of a box-character grid
* Diffs read as plain text, line by line, with `+` and `-` marking added and removed lines, so you can hear the proposed change in a file edit approval prompt before you answer it

Claude Code leaves everything it prints in your terminal's scrollback, so you can re-read earlier turns with your screen reader's review commands or your terminal's search. Claude Code ignores the [`tui` setting](/docs/en/settings-reference#tui) in screen reader mode. Apart from the attached background sessions listed under [Known limitations](#known-limitations), it prints scrolling text instead of [fullscreen rendering](/docs/en/fullscreen).

After Claude Code prints the [confirmation line](#turn-on-screen-reader-mode) at startup, it waits 3 seconds before it draws the prompt, so your screen reader can finish the line. Press any key to end the wait. To change the length of the wait, set [`CLAUDE_AX_STARTUP_QUIET_MS`](/docs/en/env-vars#variables).
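
For example, a slower speech rate might need a longer pause. This sketch assumes the value is in milliseconds, as the `_MS` suffix suggests, and the 5-second wait is only an illustration.

```shell
# Illustrative value: wait 5 seconds instead of the default 3.
# Assumption: the variable takes milliseconds.
wait_seconds=5
export CLAUDE_AX_STARTUP_QUIET_MS=$((wait_seconds * 1000))
```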

Each message in the transcript starts with a label your screen reader announces, naming what it is: your messages, Claude's replies and thinking, tool activity, errors and warnings, and prompts. The labels are also searchable, so you can jump between sections of the transcript by searching your terminal's scrollback:

| Label | Meaning |
| :- | :- |
| `you:` | Your messages |
| `claude:` | Claude's replies |
| `thinking:` | Claude's thinking |
| `tool:` | Tool activity, such as a file edit or a command run |
| `tool error:` | A tool that failed |
| `error:` | An error in the conversation, such as a failed API request |
| `warning:` | A warning from Claude Code, such as a switch to a fallback model |
| `Permission Required:` | A permission prompt waiting for your answer |
| `Cost:` | The session cost summary when Claude Code exits, if your account [shows costs](/docs/en/costs) |
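
If you save your terminal's scrollback to a text file, you can filter it by these labels. This sketch assumes each label appears at the start of a line in the saved file; the helper names and the file name are hypothetical.

```shell
# Hypothetical helper: list your own messages with their line numbers.
list_turns() {
  grep -n '^you:' "$1"
}

# Hypothetical helper: list failed tools, errors, and warnings.
# Assumption: each label starts at the beginning of a line.
list_problems() {
  grep -nE '^(tool error|error|warning):' "$1"
}

# Example with a placeholder file name:
# list_problems transcript.txt
```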

Claude Code keeps the terminal cursor on the input caret, so your screen reader's read-current-line command reads the prompt you're editing. As you type at the end of the input line, or press `Backspace` there, Claude Code writes only the characters that change. Your screen reader echoes only those characters.

When you delete a word or a line with one of the [text editing shortcuts](/docs/en/interactive-mode#text-editing), Claude Code announces the deleted text:

* Deleting words with `Ctrl+W` or `Alt+D`, or with `Option+Delete` on macOS or `Ctrl+Backspace` on Windows
* Deleting to the start of the line with `Ctrl+U` or `Cmd+Backspace`
* Deleting to the end of the line with `Ctrl+K`

When you cycle [permission modes](/docs/en/permission-modes) with `Shift+Tab`, Claude Code announces the permission mode you land on, such as `[plan mode on]` or `[accept edits on]`. Claude Code prints the announcement once and doesn't repeat it on later redraws.

### Read earlier output without losing your place

If your screen reader jumps back to the prompt while you're reading earlier output, it's following the terminal cursor. Claude Code moves the terminal cursor back to the prompt each time it writes new text.

To keep your place while you read, stop your screen reader from following the terminal cursor. In NVDA, press `NVDA+6` to turn off following for the review cursor, and press it again to turn following back on.

### Jump between turns

Claude Code emits OSC 133 shell-integration markers at turn boundaries, so your terminal's jump-to-previous-prompt key moves between turns without reading through the whole transcript:

* iTerm2: `Cmd+Shift+Up`
* VS Code terminal: `Ctrl+Up` on Windows, `Cmd+Up` on macOS
* Windows Terminal: no key by default; bind the `scrollToMark` action in its settings
* Kitty and Ghostty: check the terminal's documentation for its jump-to-prompt key

macOS Terminal doesn't act on the markers, and Claude Code doesn't emit them in WezTerm. In those terminals, search the scrollback for the `you:` label instead.
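
To try your terminal's jump key outside Claude Code, you can print a few sample turns with markers of your own. This sketch uses the OSC 133 `A` (prompt start) sequence as a stand-in; which sequences Claude Code emits isn't specified here, and some terminals may need more than this one marker. Both function names are hypothetical.

```shell
# Hypothetical helper: print ESC ] 133 ; A BEL, the prompt-start marker.
mark_prompt() {
  printf '\033]133;A\007'
}

# Hypothetical helper: print three marked turns separated by filler lines.
print_sample_turns() {
  for turn in 1 2 3; do
    mark_prompt
    printf 'you: sample turn %s\n' "$turn"
    i=1
    while [ "$i" -le 20 ]; do
      printf 'filler line %s\n' "$i"
      i=$((i + 1))
    done
  done
}
```

Run `print_sample_turns`, then press the jump key. A terminal that acts on the marker should stop at each `you:` line.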

## Answer menus and prompts

In screen reader mode, menus you'd normally navigate with the arrow keys, including permission prompts, become numbered lists. Claude Code announces each option as a numbered line, then a `Select with numbers` prompt that names the valid range. Type the number of the option you want and press `Enter`.

* Press `Escape` to cancel a menu whose prompt ends with `or Escape to cancel`.
* If you type a number that isn't on the list, Claude Code announces the valid range and lets you try again.

The [`/effort`](/docs/en/model-config#adjust-effort-level) selector, which is a slider outside screen reader mode, becomes the same kind of numbered list.

Yes-or-no prompts ask for a typed answer instead of a two-option menu. Answer `y` or `n` and press `Enter`. `yes` and `no` also work.
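
To rehearse both prompt styles with your screen reader, you can use a small imitation of them. This is a sketch, not Claude Code's implementation: the `choose` and `confirm` functions and their exact wording are hypothetical, and canceling with `Escape` isn't modeled.

```shell
# Hypothetical numbered menu: prompts go to stderr, the chosen number to stdout.
choose() {
  count=$#
  n=1
  for option in "$@"; do
    printf '%s. %s\n' "$n" "$option" >&2
    n=$((n + 1))
  done
  while printf 'Select with numbers 1-%s: ' "$count" >&2 && read -r answer; do
    case "$answer" in
      ''|*[!0-9]*) ;;   # empty or not a number: fall through to the retry message
      *) if [ "$answer" -ge 1 ] && [ "$answer" -le "$count" ]; then
           echo "$answer"
           return 0
         fi ;;
    esac
    echo "Valid range: 1 to $count" >&2
  done
  return 1   # input ended without a valid choice
}

# Hypothetical yes-or-no prompt: succeeds for y or yes, fails for n or no.
confirm() {
  while printf '%s (y/n): ' "$1" >&2 && read -r answer; do
    case "$answer" in
      y|yes) return 0 ;;
      n|no) return 1 ;;
    esac
  done
  return 1
}

# Example with placeholder options:
# choose "Allow" "Deny"
```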

## Hear when Claude Code needs you

In screen reader mode, Claude Code rings the terminal bell when it needs your attention, so you don't have to keep checking the transcript. The bell rings when:

* Claude finishes a reply
* A prompt or dialog needs your answer, such as a permission prompt
* A tool that ran longer than 5 seconds finishes

The bell is your terminal's standard alert. To silence it, change the bell setting in your terminal application. Outside screen reader mode, set [`preferredNotifChannel`](/docs/en/settings-reference#preferrednotifchannel) to `"terminal_bell"` to get a [similar bell](/docs/en/terminal-config#get-a-terminal-bell-or-notification) when Claude is waiting on you.
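
To check how your terminal handles the bell, you can send the bell character yourself. This is a minimal sketch; the `ring_bell` name and the delay in the example are illustrative.

```shell
# Hypothetical helper: write the ASCII BEL character, which triggers the terminal's alert.
ring_bell() {
  printf '\a'
}

# Example: switch to another window during the delay to test background alerts.
# sleep 5; ring_bell
```

If you hear nothing, check the bell setting in your terminal application.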

## Known limitations

Some behaviors aren't adapted for screen reader mode:

* Screen reader mode doesn't turn on automatically when a screen reader is running.
* Claude Code doesn't announce a permission mode change you make with a command, such as entering [plan mode](/docs/en/permission-modes#analyze-before-you-edit-with-plan-mode) with `/plan`.
* Attaching to a [background session](/docs/en/agent-view) with `claude attach` or from agent view enters the terminal's alternate screen, which has no native scrollback. This is the [same behavior as other attached sessions](/docs/en/fullscreen). To get back out, press `Left Arrow` on an empty prompt, or `Ctrl+Z` if a dialog has focus.
* Claude Code announces costs in the summary it prints at exit, not per turn.
* Screen reader mode doesn't change [non-interactive mode](/docs/en/headless) with the `-p` flag. Non-interactive mode already writes plain text and remains an alternative for scripting.
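
Because non-interactive mode writes plain text, one option is to save a reply to a file and read it in an editor your screen reader already handles well. This is a minimal sketch; the `ask_to_file` helper, the prompt, and the file name are hypothetical.

```shell
# Hypothetical helper: run one non-interactive prompt and save the reply.
ask_to_file() {
  prompt="$1"
  output="$2"
  claude -p "$prompt" > "$output"
}

# Example with placeholder values:
# ask_to_file "Summarize this project" reply.txt
```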

## Report an issue

If something doesn't work with your screen reader, magnifier, or terminal, open an issue on the [Claude Code issue tracker](https://github.com/anthropics/claude-code/issues) and mention your assistive technology in the title. Include your operating system, terminal application, and assistive technology name and version in the report.
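
The following sketch gathers those details on macOS or Linux so you can paste them into the report. The `print_report_details` helper is hypothetical. It assumes your terminal sets `TERM_PROGRAM`, which not every terminal does, and `uname` reports the kernel name and release rather than the product version.

```shell
# Hypothetical helper: print environment details for an accessibility report.
# Pass your assistive technology's name and version as the first argument.
print_report_details() {
  printf 'Operating system: %s\n' "$(uname -sr)"
  # Assumption: the terminal sets TERM_PROGRAM; fill this in by hand if it doesn't.
  printf 'Terminal: %s\n' "${TERM_PROGRAM:-unknown}"
  printf 'Assistive technology: %s\n' "$1"
}

# Example with a placeholder version:
# print_report_details "VoiceOver <version>"
```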