# Escalate hard decisions with the advisor tool
Source: https://code.claude.com/docs/en/advisor

Pair your main model with a stronger advisor model that Claude consults at key moments during a task.

> [!NOTE]
>
> The advisor tool is deprecated and requires the Anthropic API, [Claude Platform on AWS](/docs/en/claude-platform-on-aws), or [Claude Models on Google Cloud (Anthropic managed)](/docs/en/claude-models-on-google-cloud-anthropic-managed). On Claude Platform on AWS or Claude Models on Google Cloud (Anthropic managed), it requires Claude Code v2.1.300 or later. It isn't available on Amazon Bedrock, Google Cloud's Agent Platform, or Microsoft Foundry. Behavior, pricing, and availability may change.

The advisor tool lets Claude consult a second, typically stronger model at key moments during a task, such as before committing to an approach, when stuck on a recurring error, or before declaring a task complete. The advisor receives the full conversation, including every tool call and result, and returns guidance that Claude applies before continuing.

> [!WARNING]
>
> The advisor in Claude Code is deprecated and turns off on these dates:
>
> * **Claude subscriptions and Anthropic Console accounts**: January 5, 2027 UTC, or January 20, 2027 UTC for Enterprise organizations billed through AWS Marketplace
> * **Claude Platform on AWS and Claude Models on Google Cloud (Anthropic managed)**: January 20, 2027 UTC with Claude Code v2.1.353 or later. To stop using the advisor on an earlier version, [turn it off yourself](#turn-the-advisor-off).
>
> Claude Code is optimized to run without the advisor, so we recommend choosing a single strong model with [`/model`](/docs/en/model-config#setting-your-model) instead. To keep using the advisor after it turns off, see [Enable the advisor](#enable-the-advisor).

The advisor runs server-side on Anthropic's infrastructure as a [server tool](https://platform.claude.com/docs/en/agents-and-tools/tool-use/advisor-tool), available to both subscription and API-billed accounts. You choose which model acts as the advisor, and Claude decides when to call it.

This page covers how to enable the advisor, which model pairings are accepted, what Claude shows during a consultation, and how advisor usage is billed.

## When to use the advisor

The advisor fits long, multi-step tasks where most turns are routine but plan quality determines the outcome. Examples include large refactors, debugging sessions where an error keeps recurring, and tasks you want independently checked before Claude declares them done.

It adds less value on short tasks where there is little to plan, or on work where every turn needs the strongest model. For those, [switch the main model](/docs/en/model-config#setting-your-model) instead, or see [how the advisor compares with opusplan and subagents](#compare-with-related-features) for other ways to get a second opinion.

## Enable the advisor

To use the advisor after it turns off in January 2027, set the [`CLAUDE_CODE_ENABLE_DEPRECATED_ADVISOR`](/docs/en/env-vars#variables) environment variable to `1`, then restart Claude Code. The variable requires Claude Code v2.1.353 or later. For cloud sessions, add the variable to your [cloud environment's variables](/docs/en/cloud-environments#set-environment-variables) and start a new session. For a [shared environment](/docs/en/cloud-environments#organization-shared-environments), ask an Owner of your organization to add it.
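
For a local session, one option is to set the variable only for the launches where you want the advisor. This minimal sketch assumes the `claude` executable is on your `PATH`; the function name `claude_keep_advisor` is hypothetical.

```bash
# Hypothetical wrapper, not part of Claude Code.
# Assumption: `claude` is on your PATH.
claude_keep_advisor() {
  # The assignment prefix sets the variable for this one launch only.
  CLAUDE_CODE_ENABLE_DEPRECATED_ADVISOR=1 claude "$@"
}
```

For example, `claude_keep_advisor --advisor opus` starts a new session with the variable set and leaves the rest of your shell environment unchanged.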

You can set the advisor model in three ways:

* **`/advisor` command**: set or change the advisor mid-session and save it as your default
* **`advisorModel` setting**: configure a persistent default in your [settings file](/docs/en/settings)
* **`--advisor` flag**: set the advisor for a single session at launch

The advisor requires a main model that [supports it](#choose-an-advisor-model). To stop using the advisor, see [Turn the advisor off](#turn-the-advisor-off).

On some plans, Fable as the advisor also needs your [consent to bill Fable usage to usage credits](/docs/en/model-config#fable-and-usage-credits). For what happens before you have given that consent, see [Fable advisor and usage credits](#fable-advisor-and-usage-credits).

### Use the `/advisor` command

Run `/advisor` without arguments to open a picker listing the available advisor models, or pass the model directly:

```
/advisor opus
```

The command confirms with `Advisor set to` followed by the advisor model name. Your selection is saved to `advisorModel` in your user settings and persists across sessions, except in the cases the [`advisorModel` entry](/docs/en/settings-reference#advisormodel) lists as applying to the current session only.

The command also works where there is no terminal picker: in [non-interactive mode](/docs/en/headless) with `-p`, in the Agent SDK, in the desktop app, and over [Remote Control](/docs/en/remote-control). On those surfaces:

* Run `/advisor` with a model, such as `/advisor opus`, to set it.
* Run `/advisor off` to turn it off.
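
In non-interactive mode, both cases can be scripted by passing the command as the `-p` prompt. This is a minimal sketch that assumes `claude` is on your `PATH`; the helper name `set_advisor` is hypothetical.

```bash
# Hypothetical helper, not part of Claude Code.
# Assumption: `claude` is on your PATH.
set_advisor() {
  # There is no picker with -p, so require a model name or "off".
  choice=${1:?usage: set_advisor MODEL or set_advisor off}
  claude -p "/advisor $choice"
}
```

Call `set_advisor opus` to set the advisor or `set_advisor off` to turn it off.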

If an [`availableModels`](/docs/en/model-config#restrict-model-selection) allowlist in your settings excludes your saved advisor, Claude Code doesn't invoke it. To use the advisor, pick an allowed model with `/advisor`.
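
As an illustration, this sketch writes a settings fragment in which the allowlist includes the saved advisor. It assumes `availableModels` takes an array of model aliases, and it writes to a scratch file so your real settings stay untouched.

```bash
# Scratch file for illustration; merge the keys into your own settings file.
settings_file=$(mktemp)

# Assumption: availableModels is an array of model aliases.
# "opus" appears in the allowlist, so the saved advisor isn't excluded.
cat > "$settings_file" <<'EOF'
{
  "availableModels": ["sonnet", "opus"],
  "advisorModel": "opus"
}
EOF

cat "$settings_file"
```

Removing `"opus"` from the array while leaving `advisorModel` as is would produce the excluded case.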

To use an advisor that your current main model doesn't support, switch to a [compatible main model](#choose-an-advisor-model) with [`/model`](/docs/en/model-config#setting-your-model). If you switch mid-conversation, run `/compact` or `/clear` to make sure the advisor applies.

### Set `advisorModel` in settings

To configure the advisor as a default without opening a session, set it in your settings file:

```json
{
  "advisorModel": "opus"
}
```

### Use the `--advisor` flag

To set the advisor for a single session without changing your saved setting, launch with the flag:

```bash
claude --advisor opus
```

The flag overrides the `advisorModel` setting for that session. `--advisor` doesn't appear in the `claude --help` output. Claude Code exits with an error at launch if:

* The session's main model doesn't support the advisor
* The requested model, such as Haiku 4.5, can't act as an advisor
* An [`availableModels`](/docs/en/model-config#restrict-model-selection) allowlist excludes the requested model
* You requested Fable and your account still requires the [usage-credits consent](#fable-advisor-and-usage-credits)

If you start a [background session](/docs/en/agent-view) with `--advisor` and one of these conditions applies, Claude Code starts the session without the advisor instead of exiting.

If the model you pass can act as an advisor but [ranks below your main model](#choose-an-advisor-model), the session still starts, in the foreground or the background, and your main model runs without the advisor.
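
The launch rules above can be sketched as a small decision function. This models the documented behavior rather than Claude Code's own implementation; the function name and the state labels are hypothetical.

```bash
# Hypothetical model of the --advisor launch rules. Labels are illustrative.
# Usage: launch_outcome foreground|background STATE
launch_outcome() {
  session=$1
  state=$2
  case "$state" in
    ok) echo "starts with advisor" ;;
    # A lower-ranked advisor never blocks the launch.
    ranks-below) echo "starts without advisor" ;;
    # The four error conditions exit only outside background sessions.
    main-unsupported|cannot-advise|not-allowlisted|needs-consent)
      if [ "$session" = background ]; then
        echo "starts without advisor"
      else
        echo "exits with error"
      fi
      ;;
    *) echo "unknown state: $state" >&2; return 2 ;;
  esac
}

launch_outcome foreground cannot-advise   # exits with error
launch_outcome background cannot-advise   # starts without advisor
launch_outcome foreground ranks-below     # starts without advisor
```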

## Choose an advisor model

Claude Code ranks models by capability for the advisor role, and an advisor must rank at or above your session's main model. Rows run from the lowest-ranked main model to the highest:

| Main model | Accepted advisors |
| - | - |
| Haiku 4.5 | Fable, Opus, Sonnet, Haiku 5.5 |
| Sonnet 4.6 | Fable, Opus, Sonnet, Haiku 5.5 |
| Opus 4.6 | Fable, Opus, Sonnet 5 or later, Haiku 5.5 |
| Sonnet 5 or Haiku 5.5 | Fable, Opus 4.7 or later, Sonnet 5 or later, Haiku 5.5 |
| Opus 4.7 or Opus 4.8 | Fable, Opus 4.7 or later, Sonnet 5.5 or later |
| Sonnet 5.5 | Fable, Opus 5 or later, Sonnet 5.5 or later |
| Sonnet 5.6 | Fable, Opus 5 or later, Sonnet 5.6 |
| Opus 5 or later | Fable, Opus 5 or later |
| Fable 5 | Fable 5.2, Fable 5.1, or Fable 5 |
| Fable 5.1 | Fable 5.2 or Fable 5.1 |
| Fable 5.2 | Fable 5.2 |

Some models and pairings have additional requirements:

* Fable models require [Fable access](/docs/en/model-config#work-with-fable).
* Fable 5.2 requires Claude Code v2.1.321 or later, and Fable 5.1 requires v2.1.257 or later.
* Sonnet 5.5 as the advisor for an Opus 4.7 or Opus 4.8 main model requires Claude Code v2.1.287 or later.
* Haiku 5.5 as the main model or as the advisor requires Claude Code v2.1.293 or later.
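
To compare a version number against these minimums, you can use a version-aware sort. This sketch assumes your `sort` supports `-V` (GNU coreutils does); the helper name and the `installed` value are hypothetical.

```bash
# Hypothetical helper: succeeds when version $1 is at least version $2.
# Assumption: `sort -V` (version sort) is available.
version_at_least() {
  [ "$(printf '%s\n%s\n' "$2" "$1" | sort -V | head -n 1)" = "$2" ]
}

installed=2.1.300  # example value; replace with your Claude Code version

# Each entry is "minimum-version description".
for req in \
  "2.1.257 Fable 5.1" \
  "2.1.287 Sonnet 5.5 advising Opus 4.7 or 4.8" \
  "2.1.293 Haiku 5.5" \
  "2.1.321 Fable 5.2"
do
  min=${req%% *}   # text before the first space
  name=${req#* }   # text after the first space
  if version_at_least "$installed" "$min"; then
    echo "$name: version ok"
  else
    echo "$name: needs v$min"
  fi
done
```

With the example value, only Fable 5.2 reports a missing version. Run `claude --version` to find your own number.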

Set the advisor as `fable`, `opus`, or `sonnet`. These aliases resolve to Claude Code's [default version](/docs/en/model-config#model-aliases) for each model family. You can also pass a full model ID such as `claude-opus-5-5` or `claude-haiku-5-5`. Haiku 4.5 can call the advisor but can't act as one.

Subagents inherit the configured advisor and apply the same pairing check against their own model.

Claude Code validates the pairing before sending a request, and the API validates it again:

* For an advisor that ranks below the main model, Claude Code doesn't attach it to the main model's requests. The `/advisor` command output and a notification show this; see [Advisor is less capable than the current main model](/docs/en/errors#advisor-is-less-capable-than-the-current-main-model). Subagents whose own model satisfies the pairing may still use the advisor.
* If Claude Code attaches an advisor and the API rejects the pairing, Claude Code resends that request without the advisor. The conversation continues without one, so you see no error and get no advisor calls. If you then pick a different advisor with `/advisor`, it takes effect after `/clear` or `/compact` and in new sessions.
* If Claude Code doesn't recognize the main model or the advisor model, it doesn't attach the advisor.
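
The client-side check can be sketched by numbering the rows of the pairing table and comparing ranks. The rank numbers, short model labels, and function names are hypothetical, inferred from the table rather than taken from Claude Code, and the sketch covers only the versions the table names.

```bash
# Hypothetical ranks inferred from the row order of the pairing table.
rank() {
  case "$1" in
    haiku-4.5)          echo 1 ;;
    sonnet-4.6)         echo 2 ;;
    opus-4.6)           echo 3 ;;
    sonnet-5|haiku-5.5) echo 4 ;;
    opus-4.7|opus-4.8)  echo 5 ;;
    sonnet-5.5)         echo 6 ;;
    sonnet-5.6)         echo 7 ;;
    opus-5|opus-5.*)    echo 8 ;;
    fable-5)            echo 9 ;;
    fable-5.1)          echo 10 ;;
    fable-5.2)          echo 11 ;;
    *)                  return 1 ;;  # unrecognized model
  esac
}

# Succeeds when advisor $2 would be attached to requests from model $1.
advisor_attached() {
  [ "$2" != haiku-4.5 ] || return 1      # Haiku 4.5 can't act as an advisor
  main_rank=$(rank "$1") || return 1     # unrecognized main model
  advisor_rank=$(rank "$2") || return 1  # unrecognized advisor
  [ "$advisor_rank" -ge "$main_rank" ]
}

# One advisor, checked against an Opus main model and a Sonnet subagent.
advisor_attached opus-5 sonnet-5.6 || echo "main model: no advisor"
advisor_attached sonnet-5 sonnet-5.6 && echo "subagent: advisor attached"
```

The comparison is by version rather than by family name: in the table, Sonnet 5.5 can advise Opus 4.8, but Opus 4.8 can't advise Sonnet 5.5.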

### Fable advisor and usage credits

On some plans, Fable usage bills to usage credits, and Fable as the advisor bills the same way. If your account requires [consent to bill Fable usage to usage credits](/docs/en/model-config#fable-and-usage-credits), give it before you use Fable as the advisor.

Until you give consent, Claude Code doesn't save Fable as the advisor when you type `/advisor fable` or pick Fable in the `/advisor` picker. The picker points you to `/model fable` instead. If Fable is already saved as your `advisorModel`, Claude Code sends requests without the advisor.

To give consent, run `/model fable` and choose to continue on Fable. Claude Code records the consent and [saves Fable as your selected model](/docs/en/model-config#default-model-setting). Then select Fable as the advisor.

### Common model pairings

Any accepted pairing works. These combinations balance cost against capability in different ways:

| Pairing | When to use |
| - | - |
| Sonnet main + Opus advisor | Sonnet handles routine work and escalates planning, ambiguous failures, and completion checks to Opus |
| Sonnet main + Fable advisor | Fable guidance at decision points without running Fable throughout. Requires Fable access |
| Haiku main + Opus advisor | Lowest-cost main model with strong planning. Expect higher cost than Haiku alone but lower than switching the main model to Sonnet or Opus |
| Opus main + Opus advisor | A second Opus reviews the first. Useful for high-stakes tasks where an independent check matters more than cost |
| Fable main + Fable advisor | Highest-capability pairing when Fable is available. Claude Code doesn't apply an Opus or Sonnet advisor to a Fable main model |
| Sonnet main + Sonnet advisor | A lower-cost second opinion for catching routine oversights |
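
To try one of these pairings for a single session, you can set both models at launch. This sketch assumes `claude` is on your `PATH` and that the `--model` flag, which this page doesn't cover, selects the main model; the helper name `claude_pair` is hypothetical.

```bash
# Hypothetical helper. Usage: claude_pair MAIN ADVISOR [extra claude arguments]
# Assumption: --model sets the main model for the session.
claude_pair() {
  main=${1:?main model required}
  advisor=${2:?advisor model required}
  shift 2
  claude --model "$main" --advisor "$advisor" "$@"
}
```

For example, `claude_pair sonnet opus` corresponds to the first row. Because aliases resolve to a default version, check the resolved versions against the accepted pairings.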

## When Claude consults the advisor

Claude decides when to call the advisor. It tends to consult before committing to an approach, when an error keeps recurring, and before declaring a task done, but the timing is model-driven rather than rule-based.

You can ask for a consultation in your prompt the same way you would request any tool, for example `consult the advisor before you continue`. There is no setting to cap or force advisor calls; if you want Claude to consult more or less often during a task, say so in your instructions.
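
In a script, the request can be appended to the task prompt. This sketch assumes `claude` is on your `PATH` and that `--advisor` combines with `-p`; the helper name and the choice of Opus are illustrative.

```bash
# Hypothetical helper: appends a consultation request to a task prompt.
# Assumption: --advisor can be combined with -p.
run_with_consult() {
  task=${1:?usage: run_with_consult TASK}
  claude --advisor opus -p "$task Consult the advisor before you continue."
}
```

For example, `run_with_consult "Plan the refactor of the auth module."` sends both sentences as one prompt. The added sentence is a request, so Claude still decides when to make the call.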

## What you see during a session

When Claude calls the advisor, the transcript shows an `Advising` line with the advisor model name while the call is in progress. When the result returns, the line reports whether the advisor gave guidance:

* **Reviewed**: the line confirms that the advisor has reviewed the conversation. When the advisor returned readable guidance, press `Ctrl+O` to read it.
* **Declined**: the line reads `Advisor declined to advise on this request`. If the advisor gave a reason, press `Ctrl+O` to read it.
* **Unavailable**: the advisor call failed, and the line reads `Advisor unavailable (<error_code>)`, where `<error_code>` is the code the call returned.

Claude generally follows the advisor's guidance, but adapts when its own evidence contradicts a specific claim: if a recommended step fails when tried, or the file contents contradict the advice, Claude surfaces the conflict rather than following the guidance unconditionally.

The advisor always receives the full conversation, and Claude controls the timing. For more control or a different configuration, see [how the advisor compares with subagents and opusplan](#compare-with-related-features).

## Cost

When Claude calls the advisor, the advisor model reads the conversation, so each call consumes tokens at the advisor model's rates in addition to your main model's usage. How those advisor tokens are billed depends on your account type:

* **API billing**: advisor tokens are billed at the advisor model's input and output rates
* **Subscription plans**: advisor usage counts toward your plan's usage limits. The exception is a Fable advisor, which bills to [usage credits](/docs/en/model-config#fable-and-usage-credits) on plans that bill Fable usage that way

For how a Fable advisor works with usage credits, see [Fable advisor and usage credits](#fable-advisor-and-usage-credits).

Claude calls the advisor at decision points rather than on every turn, so pairing a faster main model with a stronger advisor typically costs less than running the stronger model throughout. Advisor usage counts toward the session totals shown by [`/usage`](/docs/en/costs#track-your-costs).
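
A rough calculation shows why. Every number in this sketch is a made-up assumption rather than a real price or measurement, and it ignores prompt caching and assumes both models would use the same number of tokens for the task.

```bash
# Hypothetical rates, in arbitrary cost units per 1K tokens. Not real prices.
fast_in=1;   fast_out=5
strong_in=5; strong_out=25

# Hypothetical usage, in thousands of tokens.
task_in=2000;   task_out=100  # all main-model turns
advisor_in=300; advisor_out=6 # all advisor calls combined

# Fast main model for the task, plus advisor tokens at the stronger model's rates.
paired=$((task_in * fast_in + task_out * fast_out + advisor_in * strong_in + advisor_out * strong_out))

# Stronger model for the whole task, with no advisor.
strong_only=$((task_in * strong_in + task_out * strong_out))

echo "paired: $paired"            # paired: 4150
echo "strong only: $strong_only"  # strong only: 12500
```

The gap narrows as `advisor_in` grows, which happens when Claude consults more often or later in a long conversation.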

For how advisor tokens are reported in API responses, see [Usage and billing](https://platform.claude.com/docs/en/agents-and-tools/tool-use/advisor-tool#usage-and-billing) in the Claude API documentation.

## Impact on prompt caching

Enabling or disabling the advisor mid-session does not invalidate your main model's [prompt cache](/docs/en/prompt-caching). Unlike [switching models](/docs/en/prompt-caching#switching-models), toggling `/advisor` keeps the cached prefix intact, and the advisor's returned guidance is cached as part of the transcript on later turns.

The advisor model's own read of the conversation is not cached. Each advisor call processes the full transcript anew, with no reuse between calls.
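
As a result, the advisor's total input is roughly the sum of the transcript sizes at each call, not the size of the final transcript. The sizes in this sketch are hypothetical.

```bash
# Hypothetical transcript sizes at three advisor calls, in thousands of tokens.
total=0
last=0
for size in 40 90 150; do
  total=$((total + size))  # each call reads the whole transcript again
  last=$size
done

echo "advisor input: ${total}K tokens"          # advisor input: 280K tokens
echo "transcript at last call: ${last}K tokens" # transcript at last call: 150K tokens
```

In this example the advisor reads the first 40K tokens three times, once per call.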

## Requirements

* **Provider**: the Anthropic API, [Claude Platform on AWS](/docs/en/claude-platform-on-aws), or [Claude Models on Google Cloud (Anthropic managed)](/docs/en/claude-models-on-google-cloud-anthropic-managed), not Amazon Bedrock, Google Cloud's Agent Platform, or Microsoft Foundry. On Claude Platform on AWS or Claude Models on Google Cloud (Anthropic managed), the advisor requires Claude Code v2.1.300 or later.
* **LLM gateway**: through an [LLM gateway](/docs/en/llm-gateway) configured with `ANTHROPIC_BASE_URL`, availability depends on whether the gateway forwards the request intact to the Anthropic API. If the gateway or its upstream doesn't recognize the advisor tool, see [Automatic retry and error forwarding](/docs/en/llm-gateway-protocol#automatic-retry-and-error-forwarding) for how Claude Code responds.
* **Supported main model**: Fable, Opus 4.6 or later, Sonnet 4.6 or later, Haiku 4.5, or Haiku 5.5. See [Choose an advisor model](#choose-an-advisor-model) for which advisors each accepts.
* **Feature-flag fetching**: unless you're on Claude Platform on AWS or Claude Models on Google Cloud (Anthropic managed), the advisor needs a feature flag fetched from Anthropic. If you set a variable that turns fetching off, such as `DISABLE_TELEMETRY`, the session doesn't receive that flag. To check your session, see [which sessions skip the fetch or start without the flag](/docs/en/env-vars#features-that-need-feature-flag-fetching). To use the advisor on the Anthropic API without the flag, set [`CLAUDE_CODE_ENABLE_DEPRECATED_ADVISOR=1`](/docs/en/env-vars#variables).
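
For sessions on the Anthropic API, a quick environment check can cover the two variables named in the feature-flag requirement. This is a partial sketch: the function name is hypothetical, it checks for `DISABLE_TELEMETRY=1`, and other variables can have the same effect.

```bash
# Hypothetical, partial check for Anthropic API sessions.
advisor_flag_hint() {
  if [ "${CLAUDE_CODE_ENABLE_DEPRECATED_ADVISOR:-}" = 1 ]; then
    echo "flag not required"
  # DISABLE_TELEMETRY=1 turns feature-flag fetching off.
  elif [ "${DISABLE_TELEMETRY:-}" = 1 ]; then
    echo "flag not fetched"
  else
    echo "inconclusive: check other variables"
  fi
}

advisor_flag_hint
```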

## Turn the advisor off

To stop using the advisor, run `/advisor off` or choose **No advisor** in the `/advisor` picker:

```
/advisor off
```

To disable the advisor tool entirely, set `CLAUDE_CODE_DISABLE_ADVISOR_TOOL=1`. The `/advisor` command becomes unavailable and any configured `advisorModel` is ignored. The `--advisor` flag is accepted but has no effect. See [Environment variables](/docs/en/env-vars).
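
One way to apply this is to export the variable before you launch Claude Code. This sketch assumes you start `claude` from a POSIX-style shell such as Bash or Zsh.

```bash
# Assumption: Claude Code is launched from this shell.
# Exporting makes the variable visible to every process started afterward.
export CLAUDE_CODE_DISABLE_ADVISOR_TOOL=1
```

Add the line to your shell profile to keep it across terminals, or run `unset CLAUDE_CODE_DISABLE_ADVISOR_TOOL` and start a new session to undo it.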

## Compare with related features

The advisor is one of several ways to combine model strengths. Pick based on when you want a second model involved.

| Approach | When the stronger model runs | How it starts |
| - | - | - |
| Advisor tool | At decision points mid-task | Claude calls it when it needs guidance |
| [`opusplan`](/docs/en/model-config#opusplan-model-setting) | During plan mode, within [`opusplan` limits](/docs/en/model-config#opusplan-model-setting), then switches to Sonnet for execution | You enter plan mode |
| [Subagents](/docs/en/sub-agents#choose-a-model) with `model` set | For the entire delegated subtask | Claude delegates, or you invoke the subagent |
| [`/model`](/docs/en/model-config#setting-your-model) | From the next request onward | You switch models |

## See also

* [Model configuration](/docs/en/model-config): switch models, set effort levels, and use `opusplan`
* [Manage costs effectively](/docs/en/costs): track token usage across models
* [Advisor tool in the Claude API](https://platform.claude.com/docs/en/agents-and-tools/tool-use/advisor-tool): understand the underlying server tool, or use it directly from the Messages API
* [The advisor strategy](https://claude.com/blog/the-advisor-strategy): why pairing a fast main model with a stronger advisor works