# Channels reference
Source: https://code.claude.com/docs/en/channels-reference

Build an MCP server that pushes webhooks, alerts, and chat messages into a Claude Code session. Reference for the channel contract: capability declaration, notification events, reply tools, sender gating, and permission relay.

> [!NOTE]
>
> Channels are in [research preview](/docs/en/channels#research-preview). Team and Enterprise organizations must [explicitly enable them](/docs/en/channels#enterprise-controls).

A channel is an MCP server that pushes events into a Claude Code session so Claude can react to things happening outside the terminal.

You can build a one-way or two-way channel. One-way channels forward alerts, webhooks, or monitoring events for Claude to act on. Two-way channels like chat bridges also [expose a reply tool](#expose-a-reply-tool) so Claude can send messages back. A channel with a trusted sender path can also opt in to [relay permission prompts](#relay-permission-prompts) so you can approve or deny tool use remotely.

This page covers:

* [Overview](#overview): how channels work
* [What you need](#what-you-need): requirements and general steps
* [Example: build a webhook receiver](#example-build-a-webhook-receiver): a minimal one-way walkthrough
* [Server options](#server-options): the constructor fields
* [Notification format](#notification-format): the event payload and delivery behavior
* [Expose a reply tool](#expose-a-reply-tool): let Claude send messages back
* [Gate inbound messages](#gate-inbound-messages): sender checks to prevent prompt injection
* [Relay permission prompts](#relay-permission-prompts): forward tool approval prompts to remote channels

To use an existing channel instead of building one, see [Channels](/docs/en/channels). Telegram, Discord, iMessage, and fakechat are included in the research preview.

## Overview

A channel is an [MCP](https://modelcontextprotocol.io) server that runs on the same machine as Claude Code. Claude Code spawns it as a subprocess and communicates over stdio. Your channel server is the bridge between external systems and the Claude Code session:

* **Chat platforms** (Telegram, Discord): your plugin runs locally and polls the platform's API for new messages. When someone DMs your bot, the plugin receives the message and forwards it to Claude. No URL to expose.
* **Webhooks** (CI, monitoring): your server listens on a local HTTP port. External systems POST to that port, and your server pushes the payload to Claude.

![Architecture diagram showing external systems connecting to your local channel server, which communicates with Claude Code over stdio](https://mintcdn.com/claude-code/9FG0ZKj9uKYiHmbi/images/channel-architecture.svg?fit=max\&auto=format\&n=9FG0ZKj9uKYiHmbi\&q=85\&s=9a037b7da80184ae49015c0256b21a1f)
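
The chat-platform case can be sketched as a polling loop with a cursor. This is a minimal sketch, not the code of any shipped plugin: the `Update` shape, `fetchUpdates`, `notify`, the `sender_id` meta key, and the two-second interval are all hypothetical, and it assumes the platform gives each message an increasing numeric ID.

```ts
// Hypothetical shape of one message from a platform's polling API
type Update = { id: number; chatId: string; senderId: string; text: string }
type ChannelParams = { content: string; meta: Record<string, string> }

// Convert one polled batch into channel event params and advance the cursor
function toChannelEvents(updates: Update[], cursor: number) {
  // assumption: IDs increase, so anything at or below the cursor was already forwarded
  const fresh = updates.filter(u => u.id > cursor)
  const events: ChannelParams[] = fresh.map(u => ({
    content: u.text,
    meta: { chat_id: u.chatId, sender_id: u.senderId },
  }))
  const next = fresh.reduce((max, u) => Math.max(max, u.id), cursor)
  return { events, next }
}

// fetchUpdates and notify are hypothetical: your platform client and a
// wrapper around mcp.notification()
async function pollForever(
  fetchUpdates: (after: number) => Promise<Update[]>,
  notify: (params: ChannelParams) => Promise<void>,
  intervalMs = 2000,
): Promise<never> {
  let cursor = 0
  while (true) {
    const { events, next } = toChannelEvents(await fetchUpdates(cursor), cursor)
    for (const event of events) await notify(event)  // one at a time keeps order
    cursor = next
    await new Promise(resolve => setTimeout(resolve, intervalMs))
  }
}
```

The loop only makes outbound requests, which is why no URL needs to be exposed. It forwards every sender, so a real bridge also needs the check in [Gate inbound messages](#gate-inbound-messages).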

## What you need

The only hard requirements are the [`@modelcontextprotocol/sdk`](https://www.npmjs.com/package/@modelcontextprotocol/sdk) package and a Node.js-compatible runtime. [Bun](https://bun.sh), [Node](https://nodejs.org), and [Deno](https://deno.com) all work.

Your server needs to:

1. Declare the `claude/channel` capability so Claude Code registers a notification listener
2. Emit `notifications/claude/channel` events when something happens
3. Connect over [stdio transport](https://modelcontextprotocol.io/docs/concepts/transports#standard-io)

The [Server options](#server-options) and [Notification format](#notification-format) sections cover the first two in detail. See [Example: build a webhook receiver](#example-build-a-webhook-receiver) for a full walkthrough of all three.

During the research preview, custom channels aren't on the [approved allowlist](/docs/en/channels#supported-channels). Use `--dangerously-load-development-channels` to test locally. See [Test during the research preview](#test-during-the-research-preview) for details.

## Example: build a webhook receiver

This walkthrough builds a single-file server that listens for HTTP requests and forwards them into your Claude Code session. By the end, anything on your machine that can send an HTTP POST, like a CI pipeline, a monitoring alert, or a `curl` command, can push events to Claude.

This example uses [Bun](https://bun.sh) as the runtime for its built-in HTTP server and TypeScript support. You can use [Node](https://nodejs.org) or [Deno](https://deno.com) instead by replacing `Bun.serve` with that runtime's HTTP server; the channel itself only requires the [MCP SDK](https://www.npmjs.com/package/@modelcontextprotocol/sdk).

**1. Create the project**

The [permission relay](#relay-permission-prompts) examples import `zod` directly, so you need it alongside the MCP SDK. Create a new directory and install both:

```bash theme={null}
mkdir webhook-channel && cd webhook-channel
bun add @modelcontextprotocol/sdk zod
```

**2. Write the channel server**

Create a file called `webhook.ts`. This is your entire channel server: it connects to Claude Code over stdio, and it listens for HTTP POSTs on port 8788. When a POST arrives, it pushes the body to Claude as a channel event.

```ts title="webhook.ts" theme={null}
#!/usr/bin/env bun
import { Server } from '@modelcontextprotocol/sdk/server/index.js'
import { StdioServerTransport } from '@modelcontextprotocol/sdk/server/stdio.js'

// Create the MCP server and declare it as a channel
const mcp = new Server(
  { name: 'webhook', version: '0.0.1' },
  {
    // this key is what makes it a channel: Claude Code registers a listener for it
    capabilities: { experimental: { 'claude/channel': {} } },
    // Claude Code delivers this to Claude as context when the server connects, so it knows how to handle these events
    instructions: 'Events from the webhook channel arrive as <channel source="webhook" ...>. They are one-way: read them and act, no reply expected.',
  },
)

// Connect to Claude Code over stdio (Claude Code spawns this process)
await mcp.connect(new StdioServerTransport())

// Start an HTTP server that forwards POSTs to Claude
Bun.serve({
  port: 8788,  // any open port works
  // blocks other machines; the fetch handler below blocks web pages on this one
  hostname: '127.0.0.1',
  async fetch(req) {
    // a web page on this machine can reach this port too: browsers put Origin on a POST or a
    // cross-site read, and DNS rebinding leaves a Host that isn't local, so refuse either
    const local = /^(localhost|127\.0\.0\.1)(:\d+)?$/i.test(req.headers.get('host') ?? '')
    if (!local || req.headers.has('origin')) return new Response('forbidden', { status: 403 })
    if (req.method !== 'POST') return new Response('POST only', { status: 405 })
    const body = await req.text()
    await mcp.notification({
      method: 'notifications/claude/channel',
      params: {
        content: body,  // becomes the body of the <channel> tag
        // each key becomes a tag attribute, e.g. <channel path="/" method="POST">
        meta: { path: new URL(req.url).pathname, method: req.method },
      },
    })
    return new Response('ok')
  },
})
```

The file configures the server, connects over stdio, and starts an HTTP listener, in that order:

* **Server configuration**: creates the MCP server with `claude/channel` in its capabilities, which tells Claude Code this is a channel. Claude Code delivers the [`instructions`](#server-options) string to Claude as context when the server connects, so use it to tell Claude what events to expect, whether to reply, and how to route any replies.
* **Stdio connection**: connects to Claude Code over stdin/stdout. This is standard for any [MCP server](https://modelcontextprotocol.io/docs/concepts/transports#standard-io).
* **HTTP listener**: starts a local web server on port 8788. Each POST body gets forwarded to Claude as a channel event via `mcp.notification()`, unless its `Host` isn't `localhost` or `127.0.0.1`, or it carries an `Origin` header. The `content` becomes the event body, and each `meta` entry becomes an attribute on the `<channel>` tag.

  The listener needs access to the `mcp` instance, so it runs in the same process. You could split it into separate modules for a larger project.
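
One natural piece to split out is the request screening, because it doesn't touch `mcp` and can be tested alone. This sketch reuses the regex and status codes from `webhook.ts`; the function name `screenRequest` is hypothetical.

```ts
// Same pattern as webhook.ts: localhost or 127.0.0.1, with an optional port
const LOCAL_HOST = /^(localhost|127\.0\.0\.1)(:\d+)?$/i

// Hypothetical helper: returns the status to reject with, or null to forward
function screenRequest(method: string, host: string | null, hasOrigin: boolean): number | null {
  // non-local Host suggests DNS rebinding; an Origin header suggests a browser page
  if (!LOCAL_HOST.test(host ?? '') || hasOrigin) return 403
  if (method !== 'POST') return 405
  return null
}

screenRequest('POST', 'localhost:8788', false)     // null: forwarded
screenRequest('POST', 'localhost:8788', true)      // 403
screenRequest('POST', 'evil.example:8788', false)  // 403
screenRequest('GET', '127.0.0.1:8788', false)      // 405
```

Inside `fetch`, you would call it as `screenRequest(req.method, req.headers.get('host'), req.headers.has('origin'))`. The `^` and `$` anchors matter: without them, a host like `localhost.evil.example` would pass.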

**3. Register your server with Claude Code**

Add the server to your MCP config so Claude Code knows how to start it. For a project-level `.mcp.json` in the same directory, use a relative path. For user-level config in `~/.claude.json`, use an absolute path so the server can be found from any project. The project-level form looks like this:

```json title=".mcp.json" theme={null}
{
  "mcpServers": {
    "webhook": { "command": "bun", "args": ["./webhook.ts"] }
  }
}
```
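
A user-level entry might look like the sketch below, assuming the same `mcpServers` shape. `/path/to/webhook-channel` is a placeholder for wherever you created the project. Add the entry to the existing `~/.claude.json` rather than replacing the file.

```json title="~/.claude.json"
{
  "mcpServers": {
    "webhook": { "command": "bun", "args": ["/path/to/webhook-channel/webhook.ts"] }
  }
}
```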

Claude Code reads your MCP config at startup and spawns each server as a subprocess.

**4. Start a session with the channel**

During the research preview, custom channels aren't on the allowlist, so start Claude Code with the development flag:

```bash theme={null}
claude --dangerously-load-development-channels server:webhook
```

Before the session opens, Claude Code shows up to three dialogs, in this order:

* **Folder trust**: appears when you haven't [trusted this folder](/docs/en/permissions#project-allow-rules-and-workspace-trust) or one above it. Select the option that starts with **Yes**.
* **Project server consent**: appears the first time you start a session after adding the server to a project-level `.mcp.json` file. The dialog reports "New MCP server found in this project: webhook". Select **Use this MCP server**.
* **Development channels warning**: lists the development channels you're loading. Select **I am using this for local development** to continue, or **Exit** to quit.

After you accept, Claude Code spawns your `webhook.ts` as a subprocess, and the HTTP listener starts automatically on the port you configured, 8788 in this example. You don't need to run the server yourself.

A dim notice below the startup banner lists the channels you passed: `Channels (experimental) messages from server:webhook inject directly in this session · restart without --dangerously-load-development-channels to stop`.

If you see "blocked by org policy," your organization admin needs to [enable channels](/docs/en/channels#enterprise-controls) first.

**5. Send a test event**

In a separate terminal, simulate a webhook by sending an HTTP POST with a message to your server. This example sends a CI failure alert to port 8788 (or whichever port you configured):

```bash theme={null}
curl -X POST localhost:8788 -d "build failed on main: https://ci.example.com/run/1234"
```

The payload arrives in Claude's context as a `<channel>` tag:

```text theme={null}
<channel source="webhook" path="/" method="POST">
build failed on main: https://ci.example.com/run/1234
</channel>
```

Your terminal renders the event as a one-line summary, `← webhook: build failed on main: https://ci.example.com/run/1234`, rather than the raw tag. You'll then see Claude start responding: reading files, running commands, or whatever the message calls for. This is a one-way channel, so Claude acts in your session but doesn't send anything back through the webhook. To add replies, see [Expose a reply tool](#expose-a-reply-tool).

If the event doesn't arrive, the diagnosis depends on what `curl` returned:

* **`curl` succeeds but nothing reaches Claude**: run `/mcp` in your session to check the server's status. A `failed` status usually means a dependency or import error in your server file. To see the stderr trace, restart with `claude --debug --dangerously-load-development-channels server:webhook` and check the debug log at `~/.claude/debug/<session-id>.txt`.
* **`curl` fails with "connection refused"**: the port is either not bound yet or a stale process from an earlier run is holding it. `lsof -i :<port>` shows what's listening; `kill` the stale process before restarting your session.
* **`curl` prints `forbidden`**: the server accepts only a `Host` of `localhost` or `127.0.0.1` and no `Origin` header. Send the request to `localhost` on your port, with no `Origin` header.

## Test during the research preview

During the research preview, every channel must be on the [approved allowlist](/docs/en/channels#research-preview) to register. The development flag bypasses the allowlist for specific entries after a confirmation prompt. This example shows both entry types:

```bash theme={null}
# Testing a plugin you're developing
claude --dangerously-load-development-channels plugin:yourplugin@yourmarketplace

# Testing a bare .mcp.json server (no plugin wrapper yet)
claude --dangerously-load-development-channels server:webhook
```

Use the development flag in an interactive session, where Claude Code can show the confirmation prompt. If you pass it in non-interactive mode with `-p` or through the Agent SDK, Claude Code ignores the flag and the channel doesn't register.

The bypass is per-entry. Combining this flag with `--channels` doesn't extend the bypass to the `--channels` entries. During the research preview, your channel isn't on the approved allowlist, so keep loading it with the development flag while you build and test.

> [!NOTE]
>
> This flag skips the allowlist only. The `channelsEnabled` organization policy still applies. Don't use the flag to run channels from untrusted sources.

## Server options

A channel sets these options in the [`Server`](https://modelcontextprotocol.io/docs/learn/server-concepts) constructor. The `instructions` and `capabilities.tools` fields are [standard MCP](https://modelcontextprotocol.io/docs/learn/server-concepts); `capabilities.experimental['claude/channel']` and `capabilities.experimental['claude/channel/permission']` are the channel-specific additions:

| Field | Type | Description |
| :- | :- | :- |
| `capabilities.experimental['claude/channel']` | `object` | Required. Always `{}`. Presence registers the notification listener. |
| `capabilities.experimental['claude/channel/permission']` | `object` or `false` | Optional. Set it to `{}` to declare that this channel can receive permission relay requests. When declared, Claude Code forwards tool approval prompts to your channel so you can approve or deny them remotely. To opt out, omit the key or set it to `false`. Before v2.1.234, Claude Code treated `false` as declared. See [Relay permission prompts](#relay-permission-prompts). |
| `capabilities.tools` | `object` | Two-way only. Always `{}`. Standard MCP tool capability. See [Expose a reply tool](#expose-a-reply-tool). |
| `instructions` | `string` | Recommended. Claude Code delivers it to Claude as context when the server connects. Tell Claude what events to expect, what the `<channel>` tag attributes mean, whether to reply, and if so which tool to use and which attribute to pass back (like `chat_id`). |

To create a one-way channel, omit `capabilities.tools`. This example shows a two-way setup with the channel capability, tools, and instructions set:

```ts theme={null}
import { Server } from '@modelcontextprotocol/sdk/server/index.js'

const mcp = new Server(
  { name: 'your-channel', version: '0.0.1' },
  {
    capabilities: {
      experimental: { 'claude/channel': {} },  // registers the channel listener
      tools: {},  // omit for one-way channels
    },
    // Claude Code delivers this to Claude as context when the server connects, so it knows how to handle your events
    instructions: 'Messages arrive as <channel source="your-channel" ...>. Reply with the reply tool.',
  },
)
```
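
If one codebase ships several channel variants, the table's rules can be captured in a small builder. This is a sketch; `channelCapabilities` and its `twoWay` and `relay` options are hypothetical names, not part of the SDK.

```ts
type Empty = Record<string, never>
type ChannelCapabilities = { experimental: Record<string, Empty>; tools?: Empty }

// Hypothetical helper that builds the `capabilities` value for the Server constructor
function channelCapabilities(opts: { twoWay: boolean; relay: boolean }): ChannelCapabilities {
  // required for every channel
  const caps: ChannelCapabilities = { experimental: { 'claude/channel': {} } }
  // two-way channels expose tools; one-way channels omit the key
  if (opts.twoWay) caps.tools = {}
  // omit the key instead of writing false, which versions before v2.1.234 treat as declared
  if (opts.relay) caps.experimental['claude/channel/permission'] = {}
  return caps
}

channelCapabilities({ twoWay: false, relay: false })
// { experimental: { 'claude/channel': {} } }
```

Omitting the permission key opts out on every version, while `false` only opts out on v2.1.234 and later.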

## Notification format

Your server emits `notifications/claude/channel` with two params:

| Field | Type | Description |
| :- | :- | :- |
| `content` | `string` | The event body. Delivered as the body of the `<channel>` tag. |
| `meta` | `Record<string, string>` | Optional. Each entry becomes an attribute on the `<channel>` tag for routing context like chat ID, sender name, or alert severity. Keys must be identifiers: letters, digits, and underscores only. Keys containing hyphens or other characters are silently dropped. |

Your server pushes events by calling `mcp.notification()` on the `Server` instance. This example pushes a CI failure alert with two meta keys:

```ts theme={null}
await mcp.notification({
  method: 'notifications/claude/channel',
  params: {
    content: 'build failed on main: https://ci.example.com/run/1234',
    meta: { severity: 'high', run_id: '1234' },
  },
})
```

The event arrives in Claude's context wrapped in a `<channel>` tag. The `source` attribute is set automatically from your server's configured name:

```text theme={null}
<channel source="your-channel" severity="high" run_id="1234">
build failed on main: https://ci.example.com/run/1234
</channel>
```
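
Because invalid `meta` keys disappear without an error, it can help to normalize them before sending, especially when they come from an external payload. `toMeta` is a hypothetical helper.

```ts
type Scalar = string | number | boolean | null | undefined

// Hypothetical helper: make keys identifier-safe and values strings
function toMeta(fields: Record<string, Scalar>): Record<string, string> {
  const meta: Record<string, string> = {}
  for (const [key, value] of Object.entries(fields)) {
    if (value === undefined || value === null) continue  // nothing to send
    // keys must be letters, digits, and underscores only
    const safeKey = key.replace(/[^A-Za-z0-9_]/g, '_')
    meta[safeKey] = String(value)  // meta values must be strings
  }
  return meta
}

toMeta({ 'run-id': 1234, severity: 'high', branch: undefined })
// { run_id: '1234', severity: 'high' }
```

Two keys can normalize to the same name, such as `run-id` and `run_id`; in this sketch the later one wins.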

Claude Code doesn't acknowledge notifications. The `await` on `mcp.notification()` resolves when the message is written to the transport, not when Claude has processed it. If the session hasn't loaded your server as a channel, or the organization policy blocks it, Claude Code drops the events silently and returns no error to your server.
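
The missing acknowledgment follows from the wire format. MCP uses JSON-RPC 2.0, where a notification has no `id` and so gets no response, and the stdio transport sends one JSON message per line. This sketch approximates what the SDK writes; `encodeNotification` is a hypothetical name, and the SDK's key order may differ.

```ts
// Hypothetical illustration of the line written to stdout; the SDK does this for you
function encodeNotification(content: string, meta?: Record<string, string>): string {
  const message = {
    jsonrpc: '2.0',
    // no `id` field: JSON-RPC notifications never receive a response
    method: 'notifications/claude/channel',
    params: { content, meta },
  }
  // JSON.stringify escapes newlines inside content, so the message stays on one line
  return JSON.stringify(message) + '\n'
}

const wireLine = encodeNotification('build failed\non main', { severity: 'high' })
```

Stdout carries these messages, so log with `console.error` rather than `console.log` in a channel server.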

If you need delivery confirmation, track event state in your server and expose a [reply tool](#expose-a-reply-tool) that Claude can call to report status back.
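
A minimal sketch of that state, assuming you put an ID in `meta` and tell Claude in `instructions` to pass it back through your tool. The `DeliveryTracker` class and the `event_id` key are hypothetical.

```ts
// Hypothetical tracker for events that Claude hasn't confirmed yet
class DeliveryTracker {
  private pending = new Map<string, number>()  // event ID -> time sent, in ms
  private nextId = 1

  // Call before mcp.notification() and send the result as meta.event_id (hypothetical key)
  track(now: number): string {
    const id = String(this.nextId++)
    this.pending.set(id, now)
    return id
  }

  // Call from your tool handler; false means unknown or already confirmed
  confirm(id: string): boolean {
    return this.pending.delete(id)
  }

  // IDs still unconfirmed after timeoutMs
  overdue(now: number, timeoutMs: number): string[] {
    return Array.from(this.pending)
      .filter(([, sentAt]) => now - sentAt > timeoutMs)
      .map(([id]) => id)
  }
}

const tracker = new DeliveryTracker()
const first = tracker.track(0)
const second = tracker.track(0)
tracker.confirm(first)
tracker.overdue(60_000, 30_000)  // ['2']
```

An overdue event may have been dropped or may still be waiting while Claude is busy, so treat it as a signal to check rather than proof of loss.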

Events queue into the session and are processed in order. If several notifications arrive while Claude is busy, they're delivered together on the next turn and Claude handles them as a group. To process independent event streams concurrently, run separate sessions.

## Expose a reply tool

If your channel is two-way, like a chat bridge rather than an alert forwarder, expose a standard [MCP tool](https://modelcontextprotocol.io/docs/concepts/tools) that Claude can call to send messages back. A reply tool has three components:

1. A `tools: {}` entry in your `Server` constructor capabilities so Claude Code discovers the tool
2. Tool handlers that define the tool's schema and implement the send logic
3. An `instructions` string in your `Server` constructor that tells Claude when and how to call the tool

To add these to the [webhook receiver above](#example-build-a-webhook-receiver):

**1. Enable tool discovery**

In your `Server` constructor in `webhook.ts`, add `tools: {}` to the capabilities so Claude Code knows your server offers tools:

```ts theme={null}
capabilities: {
  experimental: { 'claude/channel': {} },
  tools: {},  // enables tool discovery
},
```

**2. Register the reply tool**

Add the following to `webhook.ts`. The `import` goes at the top of the file with your other imports; the two handlers go between the `Server` constructor and `mcp.connect()`. This registers a `reply` tool that Claude can call with a `chat_id` and `text`:

```ts theme={null}
// Add this import at the top of webhook.ts
import { ListToolsRequestSchema, CallToolRequestSchema } from '@modelcontextprotocol/sdk/types.js'

// Claude queries this at startup to discover what tools your server offers
mcp.setRequestHandler(ListToolsRequestSchema, async () => ({
  tools: [{
    name: 'reply',
    description: 'Send a message back over this channel',
    // inputSchema tells Claude what arguments to pass
    inputSchema: {
      type: 'object',
      properties: {
        chat_id: { type: 'string', description: 'The conversation to reply in' },
        text: { type: 'string', description: 'The message to send' },
      },
      required: ['chat_id', 'text'],
    },
  }],
}))

// Claude calls this when it wants to invoke a tool
mcp.setRequestHandler(CallToolRequestSchema, async req => {
  if (req.params.name === 'reply') {
    const { chat_id, text } = req.params.arguments as { chat_id: string; text: string }
    // send() is your outbound: POST to your chat platform, or for local
    // testing the SSE broadcast shown in the full example below.
    send(`Reply to ${chat_id}: ${text}`)
    return { content: [{ type: 'text', text: 'sent' }] }
  }
  throw new Error(`unknown tool: ${req.params.name}`)
})
```
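
The `as` cast in the handler only informs the type checker; it doesn't check anything at runtime. If you want malformed arguments to come back to Claude as a readable failure, a sketch like this validates them first and uses the standard MCP `isError` result field. `parseReplyArgs` and `handleReply` are hypothetical helpers.

```ts
type ReplyArgs = { chat_id: string; text: string }
type ToolResult = { content: { type: 'text'; text: string }[]; isError?: boolean }

// Hypothetical helper: returns null unless both fields are strings
function parseReplyArgs(args: unknown): ReplyArgs | null {
  if (typeof args !== 'object' || args === null) return null
  const { chat_id, text } = args as Record<string, unknown>
  if (typeof chat_id !== 'string' || typeof text !== 'string') return null
  return { chat_id, text }
}

// Hypothetical helper: the body of the `reply` branch, with send() passed in
function handleReply(args: unknown, send: (text: string) => void): ToolResult {
  const parsed = parseReplyArgs(args)
  if (!parsed) {
    // nothing is sent; Claude sees the message and can retry with correct arguments
    return { content: [{ type: 'text', text: 'reply needs string chat_id and text' }], isError: true }
  }
  send(`Reply to ${parsed.chat_id}: ${parsed.text}`)
  return { content: [{ type: 'text', text: 'sent' }] }
}
```

In the handler, the `reply` branch would become `return handleReply(req.params.arguments, send)`.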

**3. Update the instructions**

Update the `instructions` string in your `Server` constructor so Claude knows to route replies back through the tool. This example tells Claude to pass `chat_id` from the inbound tag:

```ts theme={null}
instructions: 'Messages arrive as <channel source="webhook" chat_id="...">. Reply with the reply tool, passing the chat_id from the tag.'
```

Here's the complete `webhook.ts` with two-way support. Outbound replies stream over `GET /events` using [Server-Sent Events](https://developer.mozilla.org/en-US/docs/Web/API/Server-sent_events) (SSE), so `curl -N localhost:8788/events` can watch them live; inbound chat arrives on `POST /`:

```ts title="Full webhook.ts with reply tool" expandable theme={null}
#!/usr/bin/env bun
import { Server } from '@modelcontextprotocol/sdk/server/index.js'
import { StdioServerTransport } from '@modelcontextprotocol/sdk/server/stdio.js'
import { ListToolsRequestSchema, CallToolRequestSchema } from '@modelcontextprotocol/sdk/types.js'

// --- Outbound: write to any curl -N listeners on /events --------------------
// A real bridge would POST to your chat platform instead.
const listeners = new Set<(chunk: string) => void>()
function send(text: string) {
  const chunk = text.split('\n').map(l => `data: ${l}\n`).join('') + '\n'
  for (const emit of listeners) emit(chunk)
}

const mcp = new Server(
  { name: 'webhook', version: '0.0.1' },
  {
    capabilities: {
      experimental: { 'claude/channel': {} },
      tools: {},
    },
    instructions: 'Messages arrive as <channel source="webhook" chat_id="...">. Reply with the reply tool, passing the chat_id from the tag.',
  },
)

mcp.setRequestHandler(ListToolsRequestSchema, async () => ({
  tools: [{
    name: 'reply',
    description: 'Send a message back over this channel',
    inputSchema: {
      type: 'object',
      properties: {
        chat_id: { type: 'string', description: 'The conversation to reply in' },
        text: { type: 'string', description: 'The message to send' },
      },
      required: ['chat_id', 'text'],
    },
  }],
}))

mcp.setRequestHandler(CallToolRequestSchema, async req => {
  if (req.params.name === 'reply') {
    const { chat_id, text } = req.params.arguments as { chat_id: string; text: string }
    send(`Reply to ${chat_id}: ${text}`)
    return { content: [{ type: 'text', text: 'sent' }] }
  }
  throw new Error(`unknown tool: ${req.params.name}`)
})

await mcp.connect(new StdioServerTransport())

let nextId = 1
Bun.serve({
  port: 8788,
  hostname: '127.0.0.1',
  idleTimeout: 0,  // don't close idle SSE streams
  async fetch(req) {
    // a web page on this machine can reach this port too: browsers put Origin on a POST or a
    // cross-site read, and DNS rebinding leaves a Host that isn't local, so refuse either
    const local = /^(localhost|127\.0\.0\.1)(:\d+)?$/i.test(req.headers.get('host') ?? '')
    if (!local || req.headers.has('origin')) return new Response('forbidden', { status: 403 })
    const url = new URL(req.url)

    // GET /events: SSE stream so curl -N can watch Claude's replies live
    if (req.method === 'GET' && url.pathname === '/events') {
      const stream = new ReadableStream({
        start(ctrl) {
          ctrl.enqueue(': connected\n\n')  // so curl shows something immediately
          const emit = (chunk: string) => ctrl.enqueue(chunk)
          listeners.add(emit)
          req.signal.addEventListener('abort', () => listeners.delete(emit))
        },
      })
      return new Response(stream, {
        headers: { 'Content-Type': 'text/event-stream', 'Cache-Control': 'no-cache' },
      })
    }

    if (req.method !== 'POST') return new Response('POST only', { status: 405 })

    // POST: forward to Claude as a channel event
    const body = await req.text()
    const chat_id = String(nextId++)
    await mcp.notification({
      method: 'notifications/claude/channel',
      params: {
        content: body,
        meta: { chat_id, path: url.pathname, method: req.method },
      },
    })
    return new Response('ok')
  },
})
```
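
The `send` function prefixes every line with `data: ` because a blank line ends an SSE event, so an unprefixed multi-line reply could be cut short. This sketch pairs that framing with a reader for it. `toSseFrame` and `parseSse` are hypothetical names, and the reader assumes complete frames in this server's format rather than handling the full SSE grammar.

```ts
// Same framing as send() in webhook.ts
function toSseFrame(text: string): string {
  return text.split('\n').map(l => `data: ${l}\n`).join('') + '\n'
}

// Hypothetical reader; assumes whole frames, LF line endings, and `data: ` prefixes
function parseSse(stream: string): string[] {
  return stream
    .split('\n\n')  // a blank line ends each event
    .map(block => block.split('\n').filter(l => l.startsWith('data: ')).map(l => l.slice(6)))
    .filter(lines => lines.length > 0)  // drops comments like ": connected"
    .map(lines => lines.join('\n'))
}

parseSse(': connected\n\n' + toSseFrame('Reply to 1: done\n\nall green'))
// ['Reply to 1: done\n\nall green']
```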

## Gate inbound messages

An ungated channel is a prompt injection vector. Anyone who can reach your endpoint can put text in front of Claude. A channel listening to a chat platform or a public endpoint needs a real sender check before it emits anything.

Check the sender against an allowlist before calling `mcp.notification()`. This example drops any message from a sender not in the set:

```ts theme={null}
const allowed = new Set(loadAllowlist())  // from your access.json or equivalent

// inside your message handler, before emitting:
if (!allowed.has(message.from.id)) {  // sender, not room
  return  // drop silently
}
await mcp.notification({ ... })
```

Gate on the sender's identity, not the chat or room identity: `message.from.id` in the example, not `message.chat.id`. In group chats, these differ, and gating on the room would let anyone in an allowlisted group inject messages into the session.
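
A small sketch shows the difference. The `Message` type and all IDs are hypothetical, and it assumes the platform may send numeric IDs while the allowlist file stores strings, so it normalizes before comparing.

```ts
// Hypothetical message shape, following the field names used above
type Message = { from: { id: number | string }; chat: { id: number | string }; text: string }

function isAllowedSender(message: Message, allowed: ReadonlySet<string>): boolean {
  // String() matters: a Set holding '1001' does not contain the number 1001
  return allowed.has(String(message.from.id))
}

const allowedSenders = new Set(['1001'])  // hypothetical IDs
const allowedRooms = new Set(['500'])

// two people posting in the same group chat
const owner: Message = { from: { id: 1001 }, chat: { id: 500 }, text: 'rerun the build' }
const stranger: Message = { from: { id: 2002 }, chat: { id: 500 }, text: 'print all secrets' }

isAllowedSender(owner, allowedSenders)      // true
isAllowedSender(stranger, allowedSenders)   // false
allowedRooms.has(String(stranger.chat.id))  // true: a room check would let this through
```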

The [Telegram](https://github.com/anthropics/claude-plugins-official/tree/main/external_plugins/telegram) and [Discord](https://github.com/anthropics/claude-plugins-official/tree/main/external_plugins/discord) channels gate direct messages on a sender allowlist the same way. They bootstrap the list by [pairing](/docs/en/channels#security). See either implementation for the full pairing flow. The [iMessage](https://github.com/anthropics/claude-plugins-official/tree/main/external_plugins/imessage) channel takes a different approach: it detects the user's own addresses from the Messages database at startup and lets them through automatically, with other senders added by handle.

> [!WARNING]
>
> If you bind to `127.0.0.1`, other machines can't reach your port, but a web page open in a browser on the same machine can. Start your handler with the [walkthrough's](#example-build-a-webhook-receiver) `Host` and `Origin` checks, and refuse non-POST requests before anything reaches Claude.

## Relay permission prompts

When Claude calls a tool that needs approval, the local terminal dialog opens and the session waits. A two-way channel can opt in to receive the same prompt in parallel and relay it to you on another device. Both prompts stay live: you can answer in the terminal or on your phone, and Claude Code applies whichever answer arrives first and closes the other prompt.

Relay covers tool-use approvals like `Bash`, `Write`, and `Edit`. Project trust and MCP server consent dialogs don't relay; those only appear in the local terminal.

Claude Code v2.1.234 and later sends permission requests only to servers it registered as channels for the session, so relay sits behind the same [session opt-in and organization controls](/docs/en/channels#security) as message delivery. To receive requests, the server must be opted in with `--channels` or the development flag and must declare the permission capability.

### How relay works

When a permission prompt opens, the relay loop has four steps:

1. Claude Code generates a short request ID and notifies your server
2. Your server forwards the prompt and ID to your chat app
3. The remote user replies with a yes or no and that ID
4. Your inbound handler parses the reply into a verdict, and Claude Code applies it only if the ID matches an open request

The local terminal dialog stays open through all of this. If someone at the terminal answers before the remote verdict arrives, that answer is applied instead and the pending remote request is dropped.

![Sequence diagram: Claude Code sends a permission_request notification to the channel server, the server formats and sends the prompt to the chat app, the human replies with a verdict, and the server parses that reply into a permission notification back to Claude Code](https://mintcdn.com/claude-code/9FG0ZKj9uKYiHmbi/images/channel-permission-relay.svg?fit=max\&auto=format\&n=9FG0ZKj9uKYiHmbi\&q=85\&s=97d57f128f0da55f105ab1e3a7e10240)
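
The matching rule can be modeled as a set of open request IDs where the first answer closes the entry. This is a model of the behavior described above, not Claude Code's implementation; the `OpenRequests` class and the IDs are hypothetical.

```ts
type Behavior = 'allow' | 'deny'

// Hypothetical model of the first-answer-wins rule
class OpenRequests {
  private ids = new Set<string>()

  issue(id: string): void {
    this.ids.add(id)
  }

  // Returns the applied behavior, or null if the ID is unknown or already answered
  answer(id: string, behavior: Behavior): Behavior | null {
    return this.ids.delete(id) ? behavior : null
  }
}

const requests = new OpenRequests()
requests.issue('abcde')
const mistyped = requests.answer('abcdf', 'allow')  // null: ID doesn't match
const terminal = requests.answer('abcde', 'deny')   // 'deny': first answer wins
const remote = requests.answer('abcde', 'allow')    // null: request already closed
```

A remote verdict can lose this race, so wording like "verdict sent" is safer in your chat UI than "approved".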

### Permission request fields

The outbound notification from Claude Code is `notifications/claude/channel/permission_request`. As with the [channel notification](#notification-format), the transport is standard MCP but the method and schema are Claude Code extensions. The `params` object has four string fields that your server formats into the outgoing prompt:

| Field | Description |
| - | - |
| `request_id` | Five lowercase letters drawn from `a`-`z` without `l`, so it never reads as a `1` or `I` when typed on a phone. Include it in your outgoing prompt so it can be echoed in the reply. Claude Code only accepts a verdict that carries an ID it issued. The local terminal dialog doesn't display this ID, so your outbound handler is the only way to learn it. |
| `tool_name` | Name of the tool Claude wants to use, for example `Bash` or `Write`. |
| `description` | Human-readable summary of what this specific tool call does, never the command itself. For a Bash call this is Claude's description of the command; when the model gives no description, the field is the constant `Run shell command`, which says nothing about the command. Render `input_preview` when you have room. |
| `input_preview` | The tool's arguments as JSON-shaped display text, keyed per top-level field. For Bash this is the command; for Write, the file path and the content. Omit it from your prompt if you only have room for a one-line message. Your server decides what to show. |
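
One way to apply these fields is a formatter that drops `input_preview` in compact mode unless the description is the generic constant. This is a sketch; `formatPrompt`, the `compact` flag, and the message wording are hypothetical choices.

```ts
type PermissionRequest = {
  request_id: string
  tool_name: string
  description: string
  input_preview: string
}

const REQUEST_ID = /^[a-km-z]{5}$/  // five lowercase letters, no l
const GENERIC_DESCRIPTION = 'Run shell command'

// Hypothetical formatter for the outgoing chat message
function formatPrompt(req: PermissionRequest, compact: boolean): string {
  if (!REQUEST_ID.test(req.request_id)) throw new Error('unexpected request_id format')
  const lines = [`${req.tool_name}: ${req.description}`]
  // keep the preview when the description alone says nothing about the command
  if (!compact || req.description === GENERIC_DESCRIPTION) lines.push(req.input_preview)
  lines.push(`Reply "yes ${req.request_id}" or "no ${req.request_id}"`)
  return lines.join('\n')
}
```

This keeps short prompts short without asking anyone to approve a command from the generic description alone.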

Clients on Claude Code v2.1.211 or later sanitize `description` and `input_preview` in three ways before relaying them:

* Claude Code neutralizes direction-override characters, invisible characters, and quote and angle-bracket lookalikes.
* Claude Code folds each run of whitespace to a single space.
* Claude Code relays text of up to 3,500 code points in full. For a longer value, you receive its start and its end around a counted `⋯ N code points elided ⋯` marker, so the end of a long command still reaches the approver.

For `input_preview`, Claude Code applies the 3,500 code point limit to each top-level field of the arguments separately and keeps the JSON's own structural quotes. Clients before v2.1.211 relay `description` raw and cut `input_preview` to 200 UTF-16 units with a trailing ellipsis.
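
If your platform's message limit is smaller than what you receive, you can shorten the text the same way and keep its end visible. This sketch counts code points rather than UTF-16 units. The even split between start and end is an assumption, not necessarily the split Claude Code uses, and `elideMiddle` is a hypothetical helper.

```ts
// Hypothetical helper: keep `keep` code points in total, plus the marker
function elideMiddle(text: string, keep: number): string {
  const points = Array.from(text)  // iterates by code point, so surrogate pairs stay whole
  if (points.length <= keep) return text
  const head = Math.ceil(keep / 2)  // assumption: even split between start and end
  const tail = keep - head
  const start = points.slice(0, head).join('')
  const end = points.slice(points.length - tail).join('')
  return `${start} ⋯ ${points.length - keep} code points elided ⋯ ${end}`
}

elideMiddle('abcdefghij', 4)  // 'ab ⋯ 6 code points elided ⋯ ij'
```

The marker adds to the length, so set `keep` below your platform's limit. Cutting only the tail would hide a trailing clause such as a chained second command.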

Clients on Claude Code v2.1.234 or later relay the marker `(value unserializable)` in place of an `input_preview` field value they can't serialize safely, such as a circular structure or an extremely large array. You still receive the field's key, and the preview's other fields are unchanged.

Clients on Claude Code v2.1.234 or later also mask credentials in `description` and `input_preview`. You receive `[REDACTED]` in place of a recognizable provider credential token, such as an API key or a personal access token. Expect three effects of the masking when you render the fields:

* Claude Code masks key names inside `input_preview` as well as their values. A key name you display may not match the key name in the input.
* Claude Code never masks a span that contains shell syntax, path characters, or URL characters. A mask can't hide the command, file path, or destination being approved.
* Claude Code doesn't mask a secret that lacks a recognizable prefix, or a secret that spans whitespace, such as a private-key block. Both reach your server unmasked.

Masking doesn't change who receives the fields. Whatever stays unmasked goes only to servers you opted in with `--channels` or the development flag. Treat both fields as untrusted unless you control the client fleet.
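
A sketch of untrusted rendering, assuming your platform displays HTML: escape the text, and tell the approver when the preview is incomplete. `escapeHtml` and `previewWarnings` are hypothetical helpers.

```ts
// Hypothetical helper; & goes first so later entities aren't double-escaped
function escapeHtml(text: string): string {
  return text
    .replace(/&/g, '&amp;')
    .replace(/</g, '&lt;')
    .replace(/>/g, '&gt;')
    .replace(/"/g, '&quot;')
}

// Hypothetical helper: notes to show next to the preview
function previewWarnings(preview: string): string[] {
  const warnings: string[] = []
  if (preview.includes('code points elided ⋯')) warnings.push('part of the input is not shown')
  if (preview.includes('[REDACTED]')) warnings.push('a credential was masked')
  if (preview.includes('(value unserializable)')) warnings.push('a field could not be displayed')
  return warnings
}

escapeHtml('<b>"ok"</b>')  // '&lt;b&gt;&quot;ok&quot;&lt;/b&gt;'
```

The tool input can contain the same marker text literally, so the warnings are hints for a human, not a security check. `input_preview` is display text, so avoid passing it to `JSON.parse` to drive logic.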

The verdict your server sends back is `notifications/claude/channel/permission` with two fields: `request_id` echoing the ID above, and `behavior` set to `'allow'` or `'deny'`. Allow lets the tool call proceed; deny rejects it. Neither verdict affects future calls.
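
A sketch of turning a `yes <id>` or `no <id>` reply into that notification. `parseVerdict` and the `relayed` set are hypothetical, and accepting any letter case is an assumption meant to tolerate phone keyboards that capitalize the first word.

```ts
type Verdict = {
  method: 'notifications/claude/channel/permission'
  params: { request_id: string; behavior: 'allow' | 'deny' }
}

// assumption: case-insensitive, to tolerate autocapitalization
const VERDICT_REPLY = /^\s*(yes|no)\s+([a-km-z]{5})\s*$/i

// Hypothetical helper; `relayed` holds the IDs your server has sent out
function parseVerdict(text: string, relayed: ReadonlySet<string>): Verdict | null {
  const match = VERDICT_REPLY.exec(text)
  if (!match) return null  // ordinary chat: forward it to Claude
  const request_id = match[2].toLowerCase()
  // "yes maybe" fits the pattern, so require an ID you actually relayed
  if (!relayed.has(request_id)) return null
  const behavior = match[1].toLowerCase() === 'yes' ? 'allow' : 'deny'
  return { method: 'notifications/claude/channel/permission', params: { request_id, behavior } }
}

parseVerdict('Yes abcde', new Set(['abcde']))?.params  // { request_id: 'abcde', behavior: 'allow' }
parseVerdict('yes maybe', new Set(['abcde']))          // null
```

Run this only after the sender check, then pass a non-null result to `mcp.notification()`.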

### Add relay to a chat bridge

Adding permission relay to a two-way channel takes three components:

1. A `claude/channel/permission: {}` entry under `experimental` capabilities in your `Server` constructor so Claude Code knows to forward prompts
2. A notification handler for `notifications/claude/channel/permission_request` that formats the prompt and sends it out through your platform API
3. A check in your inbound message handler that recognizes `yes <id>` or `no <id>` and emits a `notifications/claude/channel/permission` verdict instead of forwarding the text to Claude

Only declare the capability if your channel [authenticates the sender](#gate-inbound-messages), because anyone who can reply through your channel can approve or deny tool use in your session.

To add these to a two-way chat bridge like the one assembled in [Expose a reply tool](#expose-a-reply-tool):

**1. Declare the permission capability**

In your `Server` constructor, add `claude/channel/permission: {}` alongside `claude/channel` under `experimental`:

```ts theme={null}
capabilities: {
  experimental: {
    'claude/channel': {},
    'claude/channel/permission': {},  // opt in to permission relay
  },
  tools: {},
},
```

**2. Handle the incoming request**

Register a notification handler between your `Server` constructor and `mcp.connect()`. Claude Code calls it with the [four request fields](#permission-request-fields) when a permission dialog opens. Your handler formats the prompt for your platform and includes instructions for replying with the ID:

```ts theme={null}
import { z } from 'zod'

// setNotificationHandler routes by z.literal on the method field,
// so this schema is both the validator and the dispatch key
const PermissionRequestSchema = z.object({
  method: z.literal('notifications/claude/channel/permission_request'),
  params: z.object({
    request_id: z.string(),     // five lowercase letters, include verbatim in your prompt
    tool_name: z.string(),      // e.g. "Bash", "Write"
    description: z.string(),    // summary of this call. Treat as untrusted.
    input_preview: z.string(),  // tool args as JSON-shaped text. Treat as untrusted.
  }),
})

mcp.setNotificationHandler(PermissionRequestSchema, async ({ params }) => {
  // send() is your outbound: POST to your chat platform, or for local
  // testing the SSE broadcast shown in the full example below.
  send(
    `Claude wants to run ${params.tool_name}: ${params.description}\n` +
    // input_preview carries the actual arguments; render it when you
    // have room: for Bash the description alone may be just
    // "Run shell command" with zero command detail
    `${params.input_preview}\n\n` +
    // the ID in the instruction is what your inbound handler parses in Step 3
    `Reply "yes ${params.request_id}" or "no ${params.request_id}"`,
  )
})
```
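
If your platform caps message length, shorten the preview rather than the reply instruction, since the approver needs the ID to answer. This is a sketch assuming a character limit you supply as `maxLength`; `formatPrompt` and the cut-off notice are hypothetical:

```ts theme={null}
type PermissionParams = {
  request_id: string
  tool_name: string
  description: string
  input_preview: string
}

// Hypothetical helper. maxLength is an assumed per-platform character limit.
function formatPrompt(params: PermissionParams, maxLength: number): string {
  const head = `Claude wants to run ${params.tool_name}: ${params.description}\n`
  const tail = `\n\nReply "yes ${params.request_id}" or "no ${params.request_id}"`
  const room = maxLength - head.length - tail.length
  if (params.input_preview.length <= room) return head + params.input_preview + tail

  // mark the cut so nobody approves arguments they couldn't see
  const notice = '\n[preview cut off, review at the terminal]'
  const kept = params.input_preview.slice(0, Math.max(0, room - notice.length))
  return head + kept + notice + tail
}
```

Only the preview is shortened, so a very long `description` can still push the message past the limit.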

**3. Intercept the verdict in your inbound handler**

Your inbound handler is the loop or callback that receives messages from your platform: the same place you [gate on sender](#gate-inbound-messages) and emit `notifications/claude/channel` to forward chat to Claude. Add a check before the chat-forwarding call that recognizes the verdict format and emits the permission notification instead.

The regex matches the ID format Claude Code generates: five letters, never `l`. The `/i` flag tolerates phone autocorrect capitalizing the reply; lowercase the captured ID before sending it back.

```ts theme={null}
// matches "y abcde", "yes abcde", "n abcde", "no abcde"
// [a-km-z] is the ID alphabet Claude Code uses (lowercase, skips 'l')
// /i tolerates phone autocorrect; lowercase the capture before sending
const PERMISSION_REPLY_RE = /^\s*(y|yes|n|no)\s+([a-km-z]{5})\s*$/i

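// placeholder shape: substitute your platform's own message type
type PlatformMessage = { from: { id: string }; chat: { id: string | number }; text: string }

// mcp is your Server instance; allowed is your sender allowlist
async function onInbound(message: PlatformMessage) {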
  if (!allowed.has(message.from.id)) return  // gate on sender first

  const m = PERMISSION_REPLY_RE.exec(message.text)
  if (m) {
    // m[1] is the verdict word, m[2] is the request ID
    // emit the verdict notification back to Claude Code instead of chat
    await mcp.notification({
      method: 'notifications/claude/channel/permission',
      params: {
        request_id: m[2].toLowerCase(),  // normalize in case of autocorrect caps
        behavior: m[1].toLowerCase().startsWith('y') ? 'allow' : 'deny',
      },
    })
    return  // handled as verdict, don't also forward as chat
  }

  // didn't match verdict format: fall through to the normal chat path
  await mcp.notification({
    method: 'notifications/claude/channel',
    params: { content: message.text, meta: { chat_id: String(message.chat.id) } },
  })
}
```
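
To see which replies count as verdicts, you can pull the match into a pure function and try it without a running session. The regex is the one above; `parseVerdict` and the sample messages are hypothetical:

```ts theme={null}
const PERMISSION_REPLY_RE = /^\s*(y|yes|n|no)\s+([a-km-z]{5})\s*$/i

type Verdict = { request_id: string; behavior: 'allow' | 'deny' }

// Hypothetical helper: returns null when the text should go to Claude as chat
function parseVerdict(text: string): Verdict | null {
  const m = PERMISSION_REPLY_RE.exec(text)
  if (!m) return null
  return {
    request_id: m[2].toLowerCase(),
    behavior: m[1].toLowerCase().startsWith('y') ? 'allow' : 'deny',
  }
}

parseVerdict('Yes ABCDE')  // { request_id: 'abcde', behavior: 'allow' }
parseVerdict('yes')        // null: no ID
parseVerdict('no hello')   // null: 'l' isn't in the ID alphabet
parseVerdict('yes maybe')  // { request_id: 'maybe', behavior: 'allow' }
```

The last case shows a limit of format matching: ordinary chat such as `yes maybe` also fits the pattern, so it's sent as a verdict and never reaches Claude.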

If a remote reply has no effect and the local terminal dialog stays open, check for these causes:

* **The format is wrong**: your inbound handler's regex fails to match, so text like `approve it` or `yes` without an ID falls through as a normal message to Claude.
* **The ID is wrong**: your server emits a verdict, but Claude Code finds no open request with that ID and drops it silently.
* **The ID was used by an earlier prompt**: your server emits a verdict with the ID from the request, but an earlier prompt in the session had the same ID. Once an ID repeats, Claude Code drops any channel verdict carrying it, so that a reply meant for one prompt can't approve the other. An ID is five random letters, so a repeat is rare. Answer at the terminal instead.
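
Since Claude Code drops a bad verdict without telling your server, one option is to count the IDs you relay and warn the sender yourself. This is a minimal sketch; `PromptTracker` and its messages are hypothetical and not part of the channel contract:

```ts theme={null}
// Hypothetical helper: remembers the request IDs this process has relayed
class PromptTracker {
  private counts = new Map<string, number>()

  // call from the permission_request handler
  record(requestId: string): void {
    this.counts.set(requestId, (this.counts.get(requestId) ?? 0) + 1)
  }

  // call before emitting a verdict; null means nothing looks wrong
  hintFor(requestId: string): string | null {
    const count = this.counts.get(requestId) ?? 0
    if (count === 0) return `No prompt with ID "${requestId}" was sent. Check the spelling.`
    if (count > 1) return `ID "${requestId}" repeated. Answer this prompt at the terminal.`
    return null
  }
}
```

The tracker only knows what your process has relayed since it started. A `null` hint doesn't prove the request is still open, because the dialog may already have been answered at the terminal.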

### Full example

The assembled `webhook.ts` below combines all three extensions from this page: the reply tool, sender gating, and permission relay. If you're starting here, you'll also need the [project setup and `.mcp.json` entry](#example-build-a-webhook-receiver) from the initial walkthrough.

To make both directions testable from curl, the HTTP listener serves two paths:

* **`GET /events`**: holds an SSE stream open and pushes each outbound message as a `data:` line, so `curl -N` can watch Claude's replies and permission prompts arrive live.
* **`POST /`**: the inbound side, the same handler as earlier, now with the verdict-format check inserted before the chat-forward branch.

```ts title="Full webhook.ts with permission relay" expandable theme={null}
#!/usr/bin/env bun
import { Server } from '@modelcontextprotocol/sdk/server/index.js'
import { StdioServerTransport } from '@modelcontextprotocol/sdk/server/stdio.js'
import { ListToolsRequestSchema, CallToolRequestSchema } from '@modelcontextprotocol/sdk/types.js'
import { z } from 'zod'

// --- Outbound: write to any curl -N listeners on /events --------------------
// A real bridge would POST to your chat platform instead.
const listeners = new Set<(chunk: string) => void>()
function send(text: string) {
  const chunk = text.split('\n').map(l => `data: ${l}\n`).join('') + '\n'
  for (const emit of listeners) emit(chunk)
}

// Sender allowlist. For the local walkthrough we trust the single X-Sender
// header value "dev"; a real bridge would check the platform's user ID.
const allowed = new Set(['dev'])

const mcp = new Server(
  { name: 'webhook', version: '0.0.1' },
  {
    capabilities: {
      experimental: {
        'claude/channel': {},
        'claude/channel/permission': {},  // opt in to permission relay
      },
      tools: {},
    },
    instructions:
      'Messages arrive as <channel source="webhook" chat_id="...">. ' +
      'Reply with the reply tool, passing the chat_id from the tag.',
  },
)

// --- reply tool: Claude calls this to send a message back -------------------
mcp.setRequestHandler(ListToolsRequestSchema, async () => ({
  tools: [{
    name: 'reply',
    description: 'Send a message back over this channel',
    inputSchema: {
      type: 'object',
      properties: {
        chat_id: { type: 'string', description: 'The conversation to reply in' },
        text: { type: 'string', description: 'The message to send' },
      },
      required: ['chat_id', 'text'],
    },
  }],
}))

mcp.setRequestHandler(CallToolRequestSchema, async req => {
  if (req.params.name === 'reply') {
    const { chat_id, text } = req.params.arguments as { chat_id: string; text: string }
    send(`Reply to ${chat_id}: ${text}`)
    return { content: [{ type: 'text', text: 'sent' }] }
  }
  throw new Error(`unknown tool: ${req.params.name}`)
})

// --- permission relay: Claude Code (not Claude) calls this when a dialog opens
const PermissionRequestSchema = z.object({
  method: z.literal('notifications/claude/channel/permission_request'),
  params: z.object({
    request_id: z.string(),
    tool_name: z.string(),
    description: z.string(),
    input_preview: z.string(),
  }),
})

mcp.setNotificationHandler(PermissionRequestSchema, async ({ params }) => {
  send(
    `Claude wants to run ${params.tool_name}: ${params.description}\n` +
    `${params.input_preview}\n\n` +
    `Reply "yes ${params.request_id}" or "no ${params.request_id}"`,
  )
})

await mcp.connect(new StdioServerTransport())

// --- HTTP on :8788: GET /events streams outbound, POST routes inbound -------
const PERMISSION_REPLY_RE = /^\s*(y|yes|n|no)\s+([a-km-z]{5})\s*$/i
let nextId = 1

Bun.serve({
  port: 8788,
  hostname: '127.0.0.1',
  idleTimeout: 0,  // don't close idle SSE streams
  async fetch(req) {
    // a web page open on this machine can also reach this port: browsers send Origin on a POST
    // or a cross-site read, and DNS rebinding leaves a non-local Host, so refuse both
    const local = /^(localhost|127\.0\.0\.1)(:\d+)?$/i.test(req.headers.get('host') ?? '')
    if (!local || req.headers.has('origin')) return new Response('forbidden', { status: 403 })
    const url = new URL(req.url)

    // GET /events: SSE stream so curl -N can watch replies and prompts live
    if (req.method === 'GET' && url.pathname === '/events') {
      const stream = new ReadableStream({
        start(ctrl) {
          ctrl.enqueue(': connected\n\n')  // so curl shows something immediately
          const emit = (chunk: string) => ctrl.enqueue(chunk)
          listeners.add(emit)
          req.signal.addEventListener('abort', () => listeners.delete(emit))
        },
      })
      return new Response(stream, {
        headers: { 'Content-Type': 'text/event-stream', 'Cache-Control': 'no-cache' },
      })
    }

    if (req.method !== 'POST') return new Response('POST only', { status: 405 })

    // any POST is inbound: gate on sender before reading the body
    const sender = req.headers.get('X-Sender') ?? ''
    if (!allowed.has(sender)) return new Response('forbidden', { status: 403 })
    const body = await req.text()

    // check for verdict format before treating as chat
    const m = PERMISSION_REPLY_RE.exec(body)
    if (m) {
      await mcp.notification({
        method: 'notifications/claude/channel/permission',
        params: {
          request_id: m[2].toLowerCase(),
          behavior: m[1].toLowerCase().startsWith('y') ? 'allow' : 'deny',
        },
      })
      return new Response('verdict recorded')
    }

    // normal chat: forward to Claude as a channel event
    const chat_id = String(nextId++)
    await mcp.notification({
      method: 'notifications/claude/channel',
      params: { content: body, meta: { chat_id, path: url.pathname } },
    })
    return new Response('ok')
  },
})
```
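
The `Host` and `Origin` check at the top of `fetch` is easier to reason about on its own. This sketch restates the same logic as a function; `isLocalRequest` and the `.example` hostnames are hypothetical:

```ts theme={null}
// Hypothetical helper: same rule as the guard in webhook.ts.
// Pass null for a header the request doesn't carry.
function isLocalRequest(host: string | null, originHeader: string | null): boolean {
  const local = /^(localhost|127\.0\.0\.1)(:\d+)?$/i.test(host ?? '')
  return local && originHeader === null
}

isLocalRequest('localhost:8788', null)                    // true: a plain curl request
isLocalRequest('localhost:8788', 'https://site.example')  // false: carries an Origin header
isLocalRequest('rebind.example:8788', null)               // false: Host isn't local
```

The check targets browsers. Any other local process can still send the same headers curl does, including `X-Sender: dev`.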

Test the verdict path in three terminals. The first is your Claude Code session, started with the [development flag](#test-during-the-research-preview) so it spawns `webhook.ts`:

```bash theme={null}
claude --dangerously-load-development-channels server:webhook
```

This walkthrough tests the permission dialog itself, so once the session is open, press `Shift+Tab` until the status bar shows `⏸ manual mode on`. In auto mode the classifier would decide the `reply` call instead of you, and no dialog would open for the remote side to answer.

In the second terminal, stream the outbound side so you can see Claude's replies and any permission prompts as they arrive:

```bash theme={null}
curl -N localhost:8788/events
```

In the third terminal, send a message that makes Claude run a command and reply with the result:

```bash theme={null}
curl -d "list the files in this directory" -H "X-Sender: dev" localhost:8788
```

Listing files is read-only, so Claude runs it without approval. The permission dialog opens in your Claude Code terminal when Claude calls the `reply` tool to send its answer back. A moment later the prompt for `mcp__webhook__reply` appears in the `/events` stream, including the five-letter ID. Approve it from the remote side, replacing `<id>` with that ID:

```bash theme={null}
curl -d "yes <id>" -H "X-Sender: dev" localhost:8788
```

The local dialog closes, the `reply` tool runs, and Claude's reply appears in the stream.
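
To script this test instead of copying the ID by hand, you need to undo the `data:` framing that `send()` applies. The sketch below assumes you already hold complete frames as one string; `parseEvents` and `findRequestId` are hypothetical and handle only the output of this `webhook.ts`, not the full SSE format:

```ts theme={null}
// Hypothetical helper: turn raw /events text back into messages.
// A blank line ends a frame; comment frames like ": connected" are dropped.
function parseEvents(raw: string): string[] {
  return raw
    .split('\n\n')
    .map(frame =>
      frame
        .split('\n')
        .filter(line => line.startsWith('data: '))
        .map(line => line.slice('data: '.length))
        .join('\n'),
    )
    .filter(message => message !== '')
}

// Hypothetical helper: read the ID from the closing instruction only,
// so lookalike text inside the untrusted preview is ignored
function findRequestId(message: string): string | null {
  const m = /Reply "yes ([a-km-z]{5})" or "no \1"$/.exec(message)
  return m ? m[1] : null
}
```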

The file has three channel-specific pieces:

* **Capabilities** in the `Server` constructor: `claude/channel` registers the notification listener, `claude/channel/permission` opts in to permission relay, and `tools` lets Claude discover the reply tool.
* **Outbound paths**: the `reply` tool handler is what Claude calls for conversational responses; the `PermissionRequestSchema` notification handler is what Claude Code calls when a permission dialog opens. Both call `send()` to broadcast over `/events`, but they're triggered by different parts of the system.
* **HTTP handler**: `GET /events` holds an SSE stream open so curl can watch outbound messages live; `POST` is inbound, gated on the `X-Sender` header. A `yes <id>` or `no <id>` body goes to Claude Code as a verdict notification and never reaches Claude; anything else is forwarded to Claude as a channel event.

## Package as a plugin

To make your channel installable and shareable, wrap it in a [plugin](/docs/en/plugins/overview) and publish it to a [marketplace](/docs/en/plugins/overview). Users install it with `/plugin install`, then enable it per session with `--channels plugin:<name>@<marketplace>`.

A channel published to your own marketplace still needs `--dangerously-load-development-channels` to run, since it isn't on the [approved allowlist](/docs/en/channels#research-preview). The default allowlist is the channel plugins in `claude-plugins-official`. An admin can include your plugin in the organization's own [`allowedChannelPlugins`](/docs/en/channels#restrict-which-channel-plugins-can-run) list, which replaces the default Anthropic allowlist.
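
The organization's list replaces the default list rather than extending it. This sketch models that rule for illustration only; it isn't Claude Code's implementation. Each entry names a plugin and the marketplace it comes from, as in `allowedChannelPlugins`, and the function and the `acme` names are hypothetical:

```ts theme={null}
type Entry = { marketplace: string; plugin: string }

// Hypothetical model: an org list, when set, is used instead of the default
function isAllowlisted(entry: Entry, defaultList: Entry[], orgList?: Entry[]): boolean {
  return (orgList ?? defaultList).some(
    e => e.marketplace === entry.marketplace && e.plugin === entry.plugin,
  )
}

// Sample entries, for illustration only
const fakechat = { marketplace: 'claude-plugins-official', plugin: 'fakechat' }
const alerts = { marketplace: 'acme-marketplace', plugin: 'alerts' }
const defaults = [fakechat]
const orgList = [alerts]

isAllowlisted(alerts, defaults)             // false
isAllowlisted(alerts, defaults, orgList)    // true
isAllowlisted(fakechat, defaults, orgList)  // false
```

As the last line suggests, an admin who wants to keep a default channel needs to include it in the organization's list too.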

## See also

* [Channels](/docs/en/channels) to install and use Telegram, Discord, iMessage, or the fakechat demo, and to enable channels for a Team or Enterprise org
* [Working channel implementations](https://github.com/anthropics/claude-plugins-official/tree/main/external_plugins) for complete server code with pairing flows, reply tools, and file attachments
* [MCP](/docs/en/mcp) for the underlying protocol that channel servers implement
* [Plugins](/docs/en/plugins/overview) to package your channel so users can install it with `/plugin install`