# Checkpointing
Source: https://code.claude.com/docs/en/checkpointing

Track, rewind, and summarize Claude's edits and conversation to manage session state.

Claude Code automatically tracks Claude's file edits as you work. To undo edits, run `/rewind` or its alias `/undo` in your session to open the [rewind menu](#rewind-and-summarize).

## How checkpoints work

A checkpoint is a restore point for the files Claude edits.

### Automatic tracking

Claude Code tracks changes made by its file editing tools:

* Every prompt you send that starts a turn creates a new checkpoint
* Claude Code keeps file snapshots for the 100 most recent checkpoints in a session
* Claude Code saves checkpoints with the conversation, so you can still run `/rewind` after you resume a session
* Claude Code deletes a session's file snapshots in the [retention sweep](/docs/en/claude-directory#cleaned-up-automatically), by default about 30 days after the session last saved one. Rewinding to a checkpoint whose snapshots are gone can fail with [`No files were restored`](/docs/en/errors#no-files-were-restored). To keep snapshots longer, set [`cleanupPeriodDays`](/docs/en/settings-reference#cleanupperioddays).
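
As a minimal sketch of extending retention, the snippet below merges `cleanupPeriodDays` into a JSON settings file without dropping other keys. It assumes the setting is a top-level number of days. The `set_cleanup_period` helper, the `exampleKey` entry, and the value `90` are hypothetical, and the demo writes to a temporary file instead of your real settings.

```python
import json
import tempfile
from pathlib import Path


def set_cleanup_period(settings_path: Path, days: int) -> dict:
    """Hypothetical helper: set cleanupPeriodDays and keep every other key."""
    settings = json.loads(settings_path.read_text()) if settings_path.exists() else {}
    # Assumption: the setting is a top-level key holding a number of days.
    settings["cleanupPeriodDays"] = days
    settings_path.parent.mkdir(parents=True, exist_ok=True)
    settings_path.write_text(json.dumps(settings, indent=2) + "\n")
    return settings


# Demo against a throwaway file; "exampleKey" and 90 are placeholder values.
with tempfile.TemporaryDirectory() as tmp:
    demo_path = Path(tmp) / "settings.json"
    demo_path.write_text('{"exampleKey": true}')
    updated = set_cleanup_period(demo_path, 90)
    on_disk = json.loads(demo_path.read_text())

print(on_disk)  # {'exampleKey': True, 'cleanupPeriodDays': 90}
```

Check the settings reference for the file and scope that apply to you before you point a script like this at a real path.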

### Rewind and summarize

Run `/rewind`, or press `Esc` twice when the prompt input is empty, to open the rewind menu.

> [!NOTE]
>
> In [vim mode](/docs/en/interactive-mode#vim-editor-mode), press `Esc` twice from NORMAL mode. Outside vim mode, if the prompt input contains text, double `Esc` clears it instead of opening the menu. The cleared text is saved to your input history, so press `Up` to recall it after you finish in the rewind menu.

The rewind menu lists the prompts you sent during the session. Select the point you want to act on, then choose an action:

* **Restore code and conversation**: revert both code and conversation to that point
* **Restore conversation**: rewind to that message while keeping current code
* **Restore code**: revert file changes while keeping the conversation
* **Summarize from here**: compress the conversation from this point forward into a summary, freeing context window space
* **Summarize up to here**: compress the conversation before this point into a summary, keeping later messages intact
* **Never mind**: return to the message list without making changes

**Restore code and conversation** and **Restore code** appear only when the selected checkpoint has tracked file changes to revert.
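
One way to picture the restore actions is as two independent switches, one for the conversation and one for the files. The following sketch is a simplified model, not Claude Code's implementation. It assumes a checkpoint is a map from tracked paths to their saved contents, and the function names and sample data are hypothetical.

```python
ACTIONS = [
    "Restore code and conversation",
    "Restore conversation",
    "Restore code",
    "Summarize from here",
    "Summarize up to here",
    "Never mind",
]
CODE_RESTORES = {"Restore code and conversation", "Restore code"}
CHAT_RESTORES = {"Restore code and conversation", "Restore conversation"}


def menu_actions(snapshot: dict, files: dict) -> list:
    """Hypothetical helper: hide the code restores when nothing tracked changed."""
    changed = any(files.get(path) != saved for path, saved in snapshot.items())
    return [a for a in ACTIONS if changed or a not in CODE_RESTORES]


def restore(action: str, messages: list, index: int, files: dict, snapshot: dict):
    """Hypothetical helper: return the (messages, files) left after a restore."""
    if action in CHAT_RESTORES:
        # Assumption: the selected prompt and everything after it are dropped.
        messages = messages[:index]
    if action in CODE_RESTORES:
        # Saved contents overwrite current ones; other files are left alone.
        files = {**files, **snapshot}
    return messages, files


# Sample data (hypothetical): rewind to the prompt at index 2.
history = ["add a parser", "done", "refactor it", "done"]
current = {"parser.py": "refactored"}
checkpoint = {"parser.py": "original"}

code_only = restore("Restore code", history, 2, current, checkpoint)
chat_only = restore("Restore conversation", history, 2, current, checkpoint)
print(code_only[1])  # {'parser.py': 'original'}
print(chat_only[0])  # ['add a parser', 'done']
```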

After you restore the conversation or choose **Summarize from here**, Claude Code puts the selected message's original prompt back in the input field so you can edit or re-send it.

Choosing **Summarize up to here** leaves you at the end of the conversation with the input empty. With either summarize option, a **Summarized conversation** marker appears in place of the compressed messages.
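
The two summarize options compress opposite sides of the selected message. A rough sketch of that split follows, assuming the selected message is compressed when you summarize from it and kept when you summarize up to it. The `summarize` helper and the sample messages are hypothetical, and a plain marker string stands in for the generated summary.

```python
MARKER = "Summarized conversation"


def summarize(messages: list, index: int, action: str):
    """Hypothetical helper: return (visible messages, text left in the input)."""
    if action == "Summarize from here":
        # Assumption: the selected message is part of the compressed range.
        return messages[:index] + [MARKER], messages[index]
    if action == "Summarize up to here":
        # Assumption: the selected message is kept, and the input stays empty.
        return [MARKER] + messages[index:], ""
    raise ValueError(f"unknown action: {action}")


# Sample conversation (hypothetical), with the third message selected.
chat = ["set up project", "ok", "debug the test", "long trace"]
from_here = summarize(chat, 2, "Summarize from here")
up_to_here = summarize(chat, 2, "Summarize up to here")

print(from_here)   # (['set up project', 'ok', 'Summarized conversation'], 'debug the test')
print(up_to_here)  # (['Summarized conversation', 'debug the test', 'long trace'], '')
```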

#### Delete rewound messages

The messages you rewound past stay in the session's [transcript](/docs/en/sessions#where-transcripts-are-stored) until the [retention sweep](/docs/en/claude-directory#cleaned-up-automatically) deletes it, and your prompts stay in your [prompt history](/docs/en/claude-directory#kept-until-you-delete-them).

To delete a project's transcripts, prompt history, and related state, run [`claude purge`](/docs/en/claude-directory#clear-local-data) in your shell. Images and [large text](/docs/en/terminal-config#paste-large-content) you pasted survive a purge and remain until the retention sweep deletes them by age. To remove them sooner, delete `~/.claude/paste-cache/` and each session's `images/` folder under [Claude Code's temp directory](/docs/en/claude-directory#session-scratchpad-directory).
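
Before deleting anything, it can help to list what a purge leaves behind. This sketch only reports matching folders. It assumes each session's `images/` folder sits somewhere below the temp directory, which you pass in yourself. The `leftover_paste_dirs` helper and the demo layout are hypothetical.

```python
import tempfile
from pathlib import Path


def leftover_paste_dirs(claude_home: Path, temp_root: Path) -> list:
    """Hypothetical helper: list pasted-content folders without deleting them."""
    # Assumption: session image folders are named "images" at any depth.
    candidates = [claude_home / "paste-cache", *sorted(temp_root.rglob("images"))]
    return [path for path in candidates if path.is_dir()]


# Demo on a made-up directory layout inside a throwaway folder.
with tempfile.TemporaryDirectory() as tmp:
    root = Path(tmp)
    (root / "home" / ".claude" / "paste-cache").mkdir(parents=True)
    (root / "temp" / "session-a" / "images").mkdir(parents=True)
    matches = leftover_paste_dirs(root / "home" / ".claude", root / "temp")
    found = [path.relative_to(root).as_posix() for path in matches]

print(found)  # ['home/.claude/paste-cache', 'temp/session-a/images']
```

The search matches any folder named `images`, so review the list before you delete from it.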

#### Rewound messages can return if you exit before your next prompt

If you rewind the conversation and exit without sending another prompt, the messages you rewound past can reappear in the session. To remove them, run `/rewind` in the session, select the prompt you rewound to, choose **Restore conversation**, then send Claude a prompt before you exit. Files you restored stay as the rewind left them.

#### Rewind past a cleared conversation

If you ran `/clear` earlier in the same Claude Code process, the rewind menu shows an additional entry at the top of the list labeled `/resume <session-id> (previous session)`. Select it to resume the conversation that was active before `/clear` ran. The entry is available until you exit Claude Code or resume a different session.

#### Guide a summary

Summarizing doesn't change files on disk, and the original messages stay in the session transcript, so Claude can still reference the details. To guide what the summary focuses on, highlight a **Summarize** option with the arrow keys and type instructions where the row reads **add context (optional)**, then press `Enter`. Selecting the option with its number key summarizes immediately without instructions.

> [!NOTE]
>
> Summarizing keeps you in the same session and compresses context, like a targeted `/compact`. To branch off and try a different approach while keeping the original session intact, use [`/branch`](/docs/en/sessions#branch-a-session) or `claude --continue --fork-session` instead.

### Rewind in VS Code

In the [VS Code extension](/docs/en/vs-code), you can rewind from the chat panel. Hover over a message, click its rewind button, then choose an option:

* **Rewind code to here**: revert file changes to before this message, within the [limitations](#limitations), and keep the whole conversation.
* **Fork session from here**: start a new branch of the conversation at this message and keep the file changes.
* **Fork session and rewind code**: start a new branch of the conversation and revert file changes to before this message.
* **Rewind session to here**: replace this session with a copy that ends before this message while keeping code changes intact. To read the later messages, open the original under [**Archived sessions**](/docs/en/vs-code-guide#archive-or-restore-a-session). Requires Claude Code v2.1.339 or later with the [**New Look** setting](/docs/en/vs-code-settings#turn-the-new-look-on-or-off) on.

## Common use cases

Checkpoints are particularly useful for:

* **Exploring alternatives**: try different implementation approaches without losing your starting point
* **Recovering from mistakes**: quickly undo changes that introduced bugs or broke functionality
* **Iterating on features**: experiment with variations knowing you can revert to working states
* **Freeing context space**: summarize a verbose debugging session from the midpoint forward, keeping your initial instructions intact

## Limitations

### Bash command changes not tracked

Once Claude has edited a file with its file editing tools in your conversation, `/rewind` undoes changes that Bash commands make to that file afterward. A file that only Bash commands changed isn't tracked and stays as it is. To revert it, use version control, such as Git.

Under each prompt, the rewind menu counts changes to files Claude had already edited, regardless of what made those changes. As a result, a prompt whose only change to such a file came from a shell command still lists file changes.
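
The rule comes down to how a file becomes tracked. The in-memory model below is a sketch of that rule, not Claude Code's implementation. The `Workspace` class and file names are hypothetical, and it assumes every file already exists and that a file first edited after a checkpoint reverts to its contents before that edit.

```python
class Workspace:
    """Hypothetical model of tracked and untracked files."""

    def __init__(self, files: dict):
        self.files = dict(files)
        self.originals = {}  # tracked path -> contents before its first tool edit

    def edit_tool(self, path: str, content: str) -> None:
        # A file editing tool starts tracking the path (assumes the file exists).
        self.originals.setdefault(path, self.files[path])
        self.files[path] = content

    def bash(self, path: str, content: str) -> None:
        # A shell command changes the file but never starts tracking it.
        self.files[path] = content

    def checkpoint(self) -> dict:
        return {path: self.files[path] for path in self.originals}

    def rewind(self, snapshot: dict) -> None:
        # Assumption: paths tracked after the snapshot fall back to their originals.
        for path, original in self.originals.items():
            self.files[path] = snapshot.get(path, original)


ws = Workspace({"app.py": "v1", "data.csv": "v1"})
ws.edit_tool("app.py", "v2")      # app.py is now tracked
saved = ws.checkpoint()           # the next prompt starts a turn
ws.bash("app.py", "from shell")   # tracked, so a rewind undoes this
ws.bash("data.csv", "from shell") # untracked, so a rewind leaves this
ws.rewind(saved)

print(ws.files)  # {'app.py': 'v2', 'data.csv': 'from shell'}
```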

### Subagent edits not restored

A [subagent](/docs/en/sub-agents) makes edits with Claude's file editing tools, but Claude Code usually doesn't capture those edits in your session's checkpoints. Whether rewinding restores them depends on how the subagent runs:

* **Foreground forked skill**: a [skill with `context: fork`](/docs/en/skills#run-skills-in-a-subagent) that runs in the foreground edits your working tree during your own turn, so rewinding restores its edits as usual. Set `background: false` to run a fork in the foreground; a few situations, [listed on the skills page](/docs/en/skills#run-skills-in-a-subagent), run it there regardless of the setting.
* **Any other subagent**: rewinding restores only the files Claude had already edited in your conversation. The subagent's edits to other files stay, so use version control, such as Git, to revert them. This case includes a forked skill that runs in the background (the default) and a background [`/code-review --fix`](/docs/en/code-review-local) run.
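
The two cases above can be restated as a per-file check. This is an illustrative sketch with a hypothetical function and parameter names, not something Claude Code exposes.

```python
def rewind_restores(forked_skill: bool, foreground: bool, already_edited: bool) -> bool:
    """Hypothetical check: does a rewind restore a file a subagent edited?"""
    if forked_skill and foreground:
        # The edit happened during your own turn, so it is restored as usual.
        return True
    # Any other subagent: only files Claude had already edited are restored.
    return already_edited


print(rewind_restores(forked_skill=True, foreground=True, already_edited=False))    # True
print(rewind_restores(forked_skill=True, foreground=False, already_edited=False))   # False
print(rewind_restores(forked_skill=False, foreground=False, already_edited=True))   # True
```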

### External changes can be lost

If Claude used its file editing tools on a file in your conversation, restoring code can discard changes you or another session made to that file after the selected checkpoint. Commit or copy the file yourself before you restore. Files that Claude's file editing tools didn't touch stay as they are.
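
If you would rather copy than commit, a minimal sketch might look like this. The `back_up` helper, the file name, and the backup location are hypothetical, and the demo simulates a restore by overwriting the file.

```python
import shutil
import tempfile
from pathlib import Path


def back_up(root: Path, relative_paths: list, dest: Path) -> None:
    """Hypothetical helper: copy files to dest, keeping their relative layout."""
    for relative in relative_paths:
        target = dest / relative
        target.parent.mkdir(parents=True, exist_ok=True)
        shutil.copy2(root / relative, target)  # copy2 also tries to keep metadata


with tempfile.TemporaryDirectory() as tmp:
    project, backup = Path(tmp) / "project", Path(tmp) / "backup"
    (project / "src").mkdir(parents=True)
    edited = project / "src" / "app.py"  # placeholder file name
    edited.write_text("my manual change")

    back_up(project, ["src/app.py"], backup)
    edited.write_text("checkpoint contents")  # stand-in for a code restore

    recovered = (backup / "src" / "app.py").read_text()

print(recovered)  # my manual change
```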

### Messages sent mid-turn not checkpointed

In the rewind menu, a message you [typed while Claude was still working](/docs/en/interactive-mode#queue-messages-while-claude-works) can be marked **No code restore**. The marked message has no [checkpoint](#how-checkpoints-work) of its own.

To undo the file edits Claude made after that message, select the prompt that started the turn and choose **Restore code** or **Restore code and conversation**. That reverts Claude's file edits from the whole turn, including the ones from before your message arrived.
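
In other words, the nearest usable restore point is the last prompt that started a turn. A small sketch of that lookup follows. The `restore_point` helper, the `starts_turn` flag, and the sample prompts are hypothetical.

```python
def restore_point(prompts: list, index: int) -> int:
    """Hypothetical helper: find the prompt to select for a code restore."""
    # Walk backward until a prompt that started a turn, since only those
    # prompts have a checkpoint in this model.
    for i in range(index, -1, -1):
        if prompts[i]["starts_turn"]:
            return i
    raise LookupError("no checkpoint at or before this message")


# Sample prompts (hypothetical); the last one was typed while Claude was working.
prompts = [
    {"text": "write the parser", "starts_turn": True},
    {"text": "add tests", "starts_turn": True},
    {"text": "also cover empty input", "starts_turn": False},
]

target = restore_point(prompts, 2)
print(prompts[target]["text"])  # add tests
```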

### Symlinked and hard-linked paths not restored

When you pick **Restore code** or **Restore code and conversation** from the `/rewind` menu, Claude Code skips any tracked path that is a symlink or hard link and shows a `Restored the code, but skipped N files` warning. The skipped files keep their current contents. To undo the session's changes to one of them, ask Claude to reverse the edit or edit the file yourself.

For other skip reasons and how to list the skipped files, see [the skipped-files entry in the error reference](/docs/en/errors#restored-the-code-but-skipped-files).
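
To anticipate which paths a restore might skip, you can inspect them yourself. This sketch assumes a POSIX-style file system and treats a regular file with a link count above one as hard-linked, which may differ from the check Claude Code uses. The `link_kind` helper and file names are hypothetical.

```python
import os
import stat
import tempfile
from pathlib import Path
from typing import Optional


def link_kind(path: Path) -> Optional[str]:
    """Hypothetical helper: report whether a path is a symlink or hard link."""
    info = os.lstat(path)  # lstat inspects a symlink itself instead of following it
    if stat.S_ISLNK(info.st_mode):
        return "symlink"
    # Assumption: more than one directory entry means the file is hard-linked.
    if stat.S_ISREG(info.st_mode) and info.st_nlink > 1:
        return "hard link"
    return None


# Demo on placeholder files in a throwaway folder.
with tempfile.TemporaryDirectory() as tmp:
    root = Path(tmp)
    (root / "plain.txt").write_text("a")
    (root / "shared.txt").write_text("b")
    os.symlink(root / "plain.txt", root / "alias.txt")
    os.link(root / "shared.txt", root / "twin.txt")
    kinds = {path.name: link_kind(path) for path in sorted(root.iterdir())}

print(kinds)
```

Both names of a hard-linked file are reported, because neither one is more "original" than the other at the file system level.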

### Not a replacement for version control

Checkpoints are designed for quick, session-level recovery. Keep using version control, such as Git, for commits, branches, collaboration, and permanent history.

## See also

* [Interactive mode](/docs/en/interactive-mode) - Keyboard shortcuts and session controls
* [Commands](/docs/en/commands) - Accessing checkpoints using `/rewind`
* [CLI reference](/docs/en/cli-reference) - Command-line options