# CLI reference
Source: https://code.claude.com/docs/en/cli-reference

Reference for the Claude Code command-line interface, including commands and flags.

## CLI commands

You can start sessions, pipe content, resume conversations, and manage updates with these commands:

| Command | Description | Example |
| :- | :- | :- |
| `claude` | Start interactive session | `claude` |
| `claude "query"` | Start interactive session with initial prompt | `claude "explain this project"` |
| `claude -p "query"` | Query via SDK, then exit | `claude -p "explain this function"` |
| `cat file \| claude -p "query"` | Process piped content | `cat logs.txt \| claude -p "explain"` |
| `claude -c` | Continue most recent conversation in current directory | `claude -c` |
| `claude -c -p "query"` | Continue most recent conversation via SDK, then exit | `claude -c -p "Check for type errors"` |
| `claude -r "<session>" "query"` | Resume session by ID or name | `claude -r "auth-refactor" "Finish this PR"` |
| `claude update` | Update to latest version | `claude update` |
| `claude gateway` | Start the self-hosted [Claude apps gateway](/docs/en/claude-apps-gateway) server, for administrators deploying SSO and policy in front of Claude Code. Requires `--config` pointing at a [`gateway.yaml`](/docs/en/claude-apps-gateway-config) | `claude gateway --config gateway.yaml` |
| `claude install [version]` | Install or reinstall the native binary. Accepts a version like `2.1.118`, or `stable` or `latest`. See [Install a specific version](/docs/en/setup#install-a-specific-version) | `claude install stable` |
| `claude auth login` | Sign in to your Anthropic account. Use `--email` to pre-fill your email address, `--sso` to force SSO authentication, and `--console` to sign in with Anthropic Console for API usage billing instead of a Claude subscription. If managed settings require a [Claude apps gateway](/docs/en/claude-apps-gateway) sign-in, run the command with no flags in a terminal, on v2.1.316 or later. If the command points you to `/login`, run that inside `claude` | `claude auth login --console` |
| `claude auth logout` | Log out of your Anthropic account | `claude auth logout` |
| `claude auth status` | Show authentication status as JSON. Use `--text` for human-readable output. Exits with code 0 if logged in, 1 if not. The JSON includes a `configDirectory` field naming the [configuration directory](/docs/en/claude-directory) the CLI uses. The field requires Claude Code v2.1.268 or later. The JSON's `authMethod` field is one of `none`, `claude.ai`, `oauth_token`, `api_key`, `api_key_helper`, or `third_party`. From v2.1.318, its `loginExpiresAt` field gives [a stored login's latest expected end date](/docs/en/authentication#check-when-a-stored-login-ends), or `null` | `claude auth status` |
| `claude agents` | Open [agent view](/docs/en/agent-view) to monitor and dispatch parallel background sessions. Use `--cwd <path>` to show only sessions started under that directory, or `--json` to print active sessions as a JSON array for scripting (`--json --all` also includes completed background sessions). Pass `--permission-mode`, `--model`, `--effort`, or `--agent` to set [defaults for dispatched sessions](/docs/en/agent-view#permission-mode-model-and-effort). Accepts `--settings`, `--add-dir`, `--plugin-dir`, and `--mcp-config` like the top-level `claude` command. Opening agent view requires an interactive terminal | `claude agents --json` |
| `claude attach <id\|name>` | Attach to a [background session](/docs/en/agent-view#manage-sessions-from-the-shell) in this terminal. Passing part of a running session's name in place of the ID requires Claude Code v2.1.290 or later | `claude attach 7c5dcf5d` |
| `claude auto-mode defaults` | Print the [auto mode](/docs/en/permission-modes#eliminate-prompts-with-auto-mode) classifier rules built into Claude Code as JSON. Use `claude auto-mode config` to see those rules with your settings applied. `--label <prefix>` prints only the rules whose label starts with that prefix, matched case-insensitively. Requires Claude Code v2.1.208 or later | `claude auto-mode defaults --label 'Git Destructive'` |
| `claude auto-mode reset` | Restore the default [auto mode](/docs/en/permission-modes#eliminate-prompts-with-auto-mode) configuration by removing the `autoMode` section from your user settings file. Prompts for confirmation before writing; pass `-y`/`--yes` to skip the prompt. Rules from [managed settings](/docs/en/server-managed-settings) or the `--settings` flag still apply. Requires Claude Code v2.1.212 or later. See [Inspect the defaults and your effective config](/docs/en/auto-mode-config#inspect-the-defaults-and-your-effective-config) | `claude auto-mode reset --yes` |
| `claude daemon logs` | Follow the background-session [supervisor's](/docs/en/agent-view#the-supervisor-process) log file, `~/.claude/daemon.log`, printing new lines as they arrive until you press `Ctrl+C` | `claude daemon logs` |
| `claude daemon run` | Run the background-session [supervisor](/docs/en/agent-view#the-supervisor-process) in the foreground of this terminal, printing its log | `claude daemon run` |
| `claude daemon status` | Print the background-session [supervisor's](/docs/en/agent-view#the-supervisor-process) state, version, socket directory, and worker count for diagnostics. Exits 1 if the supervisor isn't running | `claude daemon status` |
| `claude daemon stop --any` | Stop the background-session [supervisor](/docs/en/agent-view#the-supervisor-process) and the sessions it hosts. Pass `--keep-workers` to leave background sessions running for the next supervisor to reconnect to. `--any` confirms that you want to stop an on-demand supervisor, which is the default kind. Use this command to recover from an [unresponsive supervisor](/docs/en/agent-view#agent-view-says-the-background-service-did-not-respond) | `claude daemon stop --any --keep-workers` |
| `claude doctor` | Print read-only installation and settings diagnostics from the terminal without starting a session, including install health, settings-file validation errors, and Remote Control eligibility. For the in-session setup checkup that can also apply fixes, run [`/doctor`](/docs/en/commands#all-commands) | `claude doctor` |
| `claude import [source]` | Start an interactive session that runs [`/import`](/docs/en/commands#all-commands) to bring configuration from other coding agents into Claude Code. Accepts the same `--dry-run` and `--yes` options as the command. Not available on Amazon Bedrock, Google Cloud's Agent Platform, Microsoft Foundry, or Claude Platform on AWS. Also unavailable when you turn off [feature-flag fetching](/docs/en/env-vars#features-that-need-feature-flag-fetching). Requires Claude Code v2.1.213 or later | `claude import codex --dry-run` |
| `claude logs <id\|name>` | Print recent output from a [background session](/docs/en/agent-view#manage-sessions-from-the-shell). Passing part of a session's name in place of the ID requires Claude Code v2.1.290 or later | `claude logs 7c5dcf5d` |
| `claude mcp` | Configure Model Context Protocol (MCP) servers | See the [Claude Code MCP documentation](/docs/en/mcp). |
| `claude mcp add --web <name> <url>` | Add a remote MCP server to your claude.ai account as a connector. Sends you to claude.ai to finish adding it. Requires Claude Code v2.1.330 or later, and v2.1.332 or later on Team and Enterprise plans. For the plans and steps, see [Add a connector from your terminal](/docs/en/mcp#add-a-connector-from-your-terminal) | `claude mcp add --web notion https://mcp.notion.com/mcp` |
| `claude mcp login <name>` | Run a configured MCP server's OAuth flow without opening the interactive `/mcp` panel. Works for HTTP, SSE, and claude.ai connector servers. Add `--no-browser` over SSH to print the authorization URL instead of opening a browser. For an HTTP or SSE server, paste the redirect URL back at the prompt. For a claude.ai connector, see [Authorize a connector again from your shell](/docs/en/remote-control#authorize-a-connector-again-from-your-shell). See [Authenticate from the command line](/docs/en/mcp#authenticate-from-the-command-line) | `claude mcp login sentry` |
| `claude mcp logout <name>` | Clear stored OAuth credentials for an MCP server | `claude mcp logout sentry` |
| `claude plugin` | Manage Claude Code [plugins](/docs/en/plugins/overview). Alias: `claude plugins`. See [plugin reference](/docs/en/plugins/cli-reference#claude-plugin-commands) for subcommands | `claude plugin install code-review@claude-plugins-official` |
| `claude purge [path]` | Delete local Claude Code state for a project, such as transcripts, task lists, debug logs, file-edit history, prompt history lines, and the project's entry in `~/.claude.json`. Omit `[path]` to pick from an interactive list. Flags: `--dry-run` to preview, `-y`/`--yes` to skip confirmation, `-i`/`--interactive` to confirm each item, `--all` for every project. See [Clear local data](/docs/en/claude-directory#clear-local-data) | `claude purge ~/work/repo --dry-run` |
| `claude remote-control` | Start a [Remote Control](/docs/en/remote-control) server to control Claude Code from claude.ai or the Claude app. Alias: `claude rc`. Runs in server mode (no local interactive session). See [Server mode flags](/docs/en/remote-control#start-a-remote-control-session). After you stop the server, you can bring back the sessions it was serving. See [Resume sessions after stopping the server](/docs/en/remote-control#resume-sessions-after-stopping-the-server) | `claude remote-control --name "My Project"` |
| `claude respawn <id>` | Restart a [background session](/docs/en/agent-view#manage-sessions-from-the-shell), running or stopped. Use `--all` to restart running sessions, for example to pick up an updated Claude Code binary | `claude respawn 7c5dcf5d` |
| `claude rm <id>` | Remove a [background session](/docs/en/agent-view#manage-sessions-from-the-shell) from the list. If Claude Code refuses to delete the session because of its worktree, see [Delete a session after Claude Code refuses](/docs/en/agent-view#delete-a-session-after-claude-code-refuses). The conversation transcript stays on your local machine, available through `claude --resume` | `claude rm 7c5dcf5d` |
| `claude self-hosted-agent-proxy` | Run a [self-hosted Agent Proxy](/docs/en/self-hosted-agent-proxy), which adds saved credentials to requests from sessions in your [self-hosted environment](/docs/en/self-hosted-environments). Use `run` to start it, `download` to fetch the pinned proxy version, `status` to show whether it's ready, and `doctor` to [check its health](/docs/en/self-hosted-agent-proxy-troubleshooting#health-checks-for-the-agent-proxy). Linux only, in public beta. Use Claude Code v2.1.352 or later. See [Set up the self-hosted Agent Proxy](/docs/en/self-hosted-agent-proxy-setup) | `claude self-hosted-agent-proxy status` |
| `claude self-hosted-runner` | Start a runner process that registers this machine or container with a [self-hosted environment](/docs/en/self-hosted-environments) and hosts Claude Code cloud sessions on your infrastructure. Run `claude self-hosted-runner setup` for a guided operator walkthrough, `claude self-hosted-runner doctor` to [diagnose a deployed runner](/docs/en/self-hosted-environments-deploy#troubleshooting), and `claude self-hosted-runner orchestrator` to spawn [on-demand runners](/docs/en/self-hosted-environments-configuration#on-demand-runners). Requires Claude Code v2.1.224 or later | `claude self-hosted-runner setup` |
| `claude setup-token` | Generate a long-lived OAuth token for CI and scripts. Prints the token to the terminal without saving it. See [Generate a long-lived token](/docs/en/authentication#generate-a-long-lived-token) | `claude setup-token` |
| `claude stop <id>` | Stop a [background session](/docs/en/agent-view#manage-sessions-from-the-shell). Alias: `claude kill` | `claude stop 7c5dcf5d` |
| `claude ultrareview [target]` | Run [ultrareview](/docs/en/ultrareview#run-ultrareview-non-interactively) non-interactively. Prints findings to stdout and exits 0 on success or 1 on failure. Use `--json` for the raw payload and `--timeout <minutes>` to override the 45-minute default. Use `--post` on a `github.com` pull request target to post the finished findings to the PR as one plain comment from your GitHub account. `--no-post` is the default. `--post` and `--no-post` require Claude Code v2.1.227 or later. See [Post findings to the pull request](/docs/en/ultrareview#post-findings-to-the-pull-request) | `claude ultrareview 1234 --json` |
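
Several of these commands report their result through the exit code, so scripts can branch on them. The following is a minimal sketch using the exit codes listed for `claude auth status` and `claude daemon status`. The function names `explain_log` and `stop_supervisor` and the printed messages are hypothetical, not part of the CLI.

```shell
# Hypothetical helper: pipe a file to Claude, but only when signed in.
explain_log() {
  # `claude auth status` exits 0 if logged in and 1 if not; discard its JSON.
  if ! claude auth status >/dev/null; then
    echo "Not logged in. Run: claude auth login" >&2
    return 1
  fi
  cat "$1" | claude -p "explain"
}

# Hypothetical helper: stop the supervisor but leave its sessions running.
stop_supervisor() {
  # `claude daemon status` exits 1 if the supervisor isn't running.
  if claude daemon status >/dev/null; then
    claude daemon stop --any --keep-workers
  else
    echo "Supervisor is not running"
  fi
}
```

For example, `explain_log logs.txt` runs the equivalent of `cat logs.txt | claude -p "explain"` once the sign-in check passes.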

If you mistype a subcommand, Claude Code suggests the closest match and exits without starting a session. For example, `claude udpate` prints `Did you mean claude update?`.

`claude --dangerously-skip-permissions daemon <subcommand>` runs the `daemon` subcommand, so the subcommand works when `claude` is aliased to include the flag. Only a leading `--dangerously-skip-permissions` or `--allow-dangerously-skip-permissions` routes to `daemon` this way; with any other flag ahead of `daemon`, the subcommand doesn't run.
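
The routing rule above can be modeled as a small check, which helps when deciding whether an alias is compatible with `daemon`. This is a sketch of the described behavior, not Claude Code's argument parser. The name `reaches_daemon` is hypothetical, and the sketch assumes at most one of the two flags comes first.

```shell
# Hypothetical model of the rule: succeeds if the arguments reach `daemon`.
reaches_daemon() {
  # Assumption: skip at most one of the two permitted leading flags.
  case "${1-}" in
    --dangerously-skip-permissions|--allow-dangerously-skip-permissions) shift ;;
  esac
  # The next argument must be the subcommand itself.
  [ "${1-}" = "daemon" ]
}

reaches_daemon --dangerously-skip-permissions daemon status && echo "runs"  # runs
reaches_daemon --model opus daemon status || echo "does not run"            # does not run
```

Under this rule, an alias such as `alias claude='claude --dangerously-skip-permissions'` keeps `claude daemon status` working, while an alias that adds `--model opus` doesn't.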

## CLI flags

Customize Claude Code's behavior with these command-line flags. `claude --help` doesn't list every flag.
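
Because the help output is incomplete, searching it is an unreliable way for a script to detect flag support. One alternative is to compare the installed version against a flag's stated minimum. This is a minimal sketch: `version_at_least` and `claude_version` are hypothetical helpers, the sample version numbers `2.1.300` and `2.1.99` are illustrative, and it assumes `claude --version` prints a three-part version number as its first word.

```shell
# Hypothetical helper: succeeds if version $1 is greater than or equal to $2.
version_at_least() {
  # Sort both versions numerically by major, minor, and patch, then keep the lower.
  lowest=$(printf '%s\n%s\n' "$1" "$2" | sort -t. -k1,1n -k2,2n -k3,3n | head -n 1)
  [ "$lowest" = "$2" ]
}

# Hypothetical helper. Assumption: the first word of the output is the version.
claude_version() {
  claude --version | awk '{ print $1 }'
}

version_at_least 2.1.300 2.1.221 && echo "supported"  # supported
version_at_least 2.1.99 2.1.221 || echo "too old"     # too old
```

For example, `version_at_least "$(claude_version)" 2.1.221 && claude --autocompact 500k` passes `--autocompact` only on a version that meets its minimum.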

| Flag | Description | Example |
| :- | :- | :- |
| `--add-dir` | Add working directories where Claude can read and edit files. Grants file access; Claude Code [doesn't discover](/docs/en/permissions#additional-directories-grant-file-access-not-configuration) most `.claude/` configuration from these directories. Validates that each path exists as a directory. You can't add most [network paths](/docs/en/errors#working-directory-is-a-network-path), such as `\\server\share`. To persist these directories across sessions, set [`permissions.additionalDirectories`](/docs/en/settings-reference#permissions-additionaldirectories) in settings | `claude --add-dir ../apps ../lib` |
| `--advisor <model>` | Enable the server-side [advisor tool](/docs/en/advisor) for this session with a model alias (`fable`, `opus`, or `sonnet`) or a full model ID. The advisor is deprecated and turns off starting in January 2027. Takes precedence over the `advisorModel` setting for the session. `fable` requires [Fable access](/docs/en/advisor#choose-an-advisor-model) | `claude --advisor opus` |
| `--agent` | Specify an agent for the current session (overrides the `agent` setting) | `claude --agent my-custom-agent` |
| `--agents` | Define custom subagents dynamically via JSON. Accepts the [fields listed for CLI-defined subagents](/docs/en/sub-agents#choose-the-subagent-scope). With `--print`, the value can instead be the path to a JSON file holding the object; the file form requires Claude Code v2.1.281 or later. If Claude Code exits at startup on an invalid value, see [`Invalid --agents configuration`](/docs/en/errors#invalid-agents-configuration) | `claude --agents '{"reviewer":{"description":"Reviews code","prompt":"You are a code reviewer"}}'` |
| `--allow-account-switch` | If `claude -p` with `--resume` or `--continue` stops with a `This session was started with` message, add this flag to continue on your current sign-in. Requires Claude Code v2.1.341 or later | `claude -p --continue --allow-account-switch "query"` |
| `--allow-dangerously-skip-permissions` | Add `bypassPermissions` to the `Shift+Tab` mode cycle without starting in it. While `bypassPermissions` is in the cycle of an interactive terminal session, most edits and commands Claude attempts in plan mode can run with no prompt, before you approve a plan. See [permission modes](/docs/en/permission-modes#skip-all-checks-with-bypasspermissions-mode) | `claude --permission-mode default --allow-dangerously-skip-permissions` |
| `--allowedTools`, `--allowed-tools` | Tools that execute without prompting for permission, with exceptions such as reads from [network paths](/docs/en/permissions#network-paths). See [permission rule syntax](/docs/en/settings-reference#permission-rule-syntax) for pattern matching. To restrict which tools are available, use `--tools` instead. If you name one of the [task-tracking tools](/docs/en/tools-reference#task-tool-availability) here, Claude Code also opts the session in | `claude --allowedTools "Bash(npm test)" "Read"` |
| `--append-subagent-system-prompt` | Append custom text to the end of every [subagent](/docs/en/sub-agents)'s system prompt, including nested subagents. The exception is a [forked subagent](/docs/en/sub-agents#fork-the-current-conversation), which reuses the conversation's own prompt. Only applies in non-interactive mode with `-p`. Requires Claude Code v2.1.205 or later | `claude -p --append-subagent-system-prompt "Cite file paths in every answer" "query"` |
| `--append-subagent-system-prompt-file` | Load text from a file and append it to [subagent](/docs/en/sub-agents) system prompts. An alternative to `--append-subagent-system-prompt` for text too long to pass on the command line. The two flags can't be combined. Only applies in non-interactive mode with `-p` | `claude -p --append-subagent-system-prompt-file ./subagent-rules.txt "query"` |
| `--append-system-prompt` | Append custom text to the end of the default system prompt | `claude --append-system-prompt "Always use TypeScript"` |
| `--append-system-prompt-file` | Load additional system prompt text from a file and append it to the default prompt | `claude --append-system-prompt-file ./extra-rules.txt` |
| `--autocompact <auto\|tokens>` | Set the [auto-compact window](/docs/en/model-config#set-the-auto-compact-window) for this session without changing your saved settings. Accepts the same values as `/autocompact`; the linked section covers the value forms and what overrides the flag. Requires Claude Code v2.1.221 or later | `claude --autocompact 500k` |
| `--ax-screen-reader` | Render screen-reader-friendly output: flat text without decorative borders or animations. Forces the classic renderer, so the [`tui`](/docs/en/settings-reference#tui) setting has no effect; attached [background sessions](/docs/en/agent-view) still render fullscreen. Takes precedence over [`CLAUDE_AX_SCREEN_READER`](/docs/en/env-vars) and the [`axScreenReader`](/docs/en/settings-reference#axscreenreader) setting. Requires Claude Code v2.1.181 or later | `claude --ax-screen-reader` |
| `--bare` | Minimal mode: skip auto-discovery of your hooks and of skills, custom commands, subagents, MCP servers, auto memory, and CLAUDE.md so scripted calls start faster. Skills in a directory you pass with `--add-dir` still load. Claude has access to Bash, file read, and file edit tools. Sets [`CLAUDE_CODE_SIMPLE`](/docs/en/env-vars). See [bare mode](/docs/en/headless#start-faster-with-bare-mode) | `claude --bare -p "query"` |
| `--betas` | Include beta headers in API requests made with the `-p` flag. For API key users only | `claude -p "query" --betas context-1m-2025-08-07` |
| `--bg`, `--background` | Start the session as a [background agent](/docs/en/agent-view) and return immediately. Prints the session ID and management commands. Combine with `--exec` to run a shell command as a background job instead of a Claude session, or with `--agent` to run a specific subagent. Checks [workspace trust](/docs/en/permissions#project-allow-rules-and-workspace-trust) for the directory before it starts. Can't be combined with `-p`/`--print`; see the [error reference](/docs/en/errors#command-line-errors) | `claude --bg "investigate the flaky test"` |
| `--channels` | (Research preview) MCP servers whose [channel](/docs/en/channels) notifications Claude should listen for in this session. Space-separated list of `plugin:<name>@<marketplace>` entries. Requires Anthropic authentication through claude.ai or a Console API key | `claude --channels plugin:my-notifier@my-marketplace` |
| `--chrome` | Enable [Chrome browser integration](/docs/en/chrome) for web automation and testing | `claude --chrome` |
| `--cloud` | With a task description, create a new [cloud session](/docs/en/claude-code-on-the-web). With `-p` and a session ID (`session_...` or `cse_...`) or a claude.ai/code URL, queue a message into that existing session instead. See [send a follow-up message](/docs/en/claude-code-on-the-web#send-follow-ups-from-the-cli) | `claude --cloud "Fix the login bug"` |
| `--continue`, `-c` | Load the most recent conversation in the current directory, including [finished background sessions](/docs/en/sessions#where-the-session-picker-looks) and sessions that added this directory with `/add-dir`. Skips sessions created with `claude -p` or the Agent SDK, and sessions whose first prompt was `/loop`. To include them, run `claude -p --continue "query"` | `claude --continue` |
| `--correlation-id <id>` | With `--environment`, pass an ID to the [`spawn-runner` hook](/docs/en/self-hosted-environments-configuration#the-spawn-runner-hook) as `CLAUDE_RUNNER_CORRELATION_ID`. Requires Claude Code v2.1.328 or later | `claude -p "Run the build" --environment ccpool_abc123 --correlation-id build-4821` |
| `--dangerously-load-development-channels` | Enable [channels](/docs/en/channels-reference#test-during-the-research-preview) that are not on the approved allowlist, for local development. Accepts `plugin:<name>@<marketplace>` and `server:<name>` entries. Prompts for confirmation, so it takes effect only in interactive sessions. With `-p`, Claude Code ignores the flag | `claude --dangerously-load-development-channels server:webhook` |
| `--dangerously-skip-permissions` | Skip permission prompts. Equivalent to `--permission-mode bypassPermissions`. See [permission modes](/docs/en/permission-modes#skip-all-checks-with-bypasspermissions-mode) for what this skips and what still applies. For sessions started with `--bg`, the mode [persists when the supervisor restarts the session](/docs/en/agent-view#permission-mode-model-and-effort) | `claude --dangerously-skip-permissions` |
| `--debug` | Enable debug mode with optional category filtering, such as `--debug='mcp,startup'` or `--debug='!mcp'`. The filter binds only in the `=` form; a space-separated filter enables debug mode without filtering | `claude --debug='mcp,startup'` |
| `--debug-file <path>` | Write debug logs to a specific file path. Implicitly enables debug mode. Takes precedence over `CLAUDE_CODE_DEBUG_LOGS_DIR` | `claude --debug-file /tmp/claude-debug.log` |
| `--desktop` | Open the [Claude Desktop app](/docs/en/desktop) on the current directory and exit without starting a session in the terminal. With a Claude subscription, add `--continue`, or `--resume` with a session ID, to [open that session in Desktop](/docs/en/desktop#coming-from-the-cli). Takes no prompt and no other flags except `--verbose` and the `--debug` flags. Requires Claude Code v2.1.285 or later. See the [`/desktop` requirements](/docs/en/desktop#coming-from-the-cli) for supported platforms, sign-ins, and their minimum versions | `claude --desktop` |
| `--disable-slash-commands` | Disable all skills and commands for this session | `claude --disable-slash-commands` |
| `--disallowedTools`, `--disallowed-tools` | Deny rules for a session that runs on the machine where you start it. A bare tool name removes the matching tools from Claude's context: `"Edit"` removes Edit, `"*"` removes every tool, and `"mcp__*"` removes every MCP tool. A scoped rule such as `Bash(rm *)` leaves the tool available and denies only calls that match [as written](/docs/en/permissions#bash-rule-limits). [`EndConversation`](/docs/en/tools-reference#endconversation-tool-behavior) stays available as long as any other tool remains | `claude --disallowedTools "Bash(git log *)" "Bash(git diff *)" "Edit"` |
| `--effort` | Set the [effort level](/docs/en/model-config#adjust-effort-level) for the current session. Options: `low`, `medium`, `high`, `xhigh`, `max`, or `ultracode`. Available levels depend on the model. `ultracode` requests `xhigh` effort with [ultracode](/docs/en/workflows#let-claude-decide-with-ultracode) turned on, and requires Claude Code v2.1.203 or later. On the main conversation's model, overrides the [`modelSettings`](/docs/en/settings-reference#modelsettings) and [`effortLevel`](/docs/en/settings-reference#effortlevel) settings for this session and doesn't persist | `claude --effort high` |
| `--enable-auto-mode` | Removed in v2.1.111. Auto mode is now in the `Shift+Tab` cycle by default; use `--permission-mode auto` to start in it | `claude --permission-mode auto` |
| `--environment <environment-id>` | Create a new cloud session that runs on the [self-hosted environment](/docs/en/self-hosted-environments) with the given ID. Environment IDs start with `ccpool_`. See [`--environment` dispatch behavior](/docs/en/self-hosted-environments-testing#environment-dispatch-behavior), which also covers the flag combinations it rejects. Requires Claude Code v2.1.224 or later | `claude -p "Fix the login bug" --environment ccpool_abc123` |
| `--exclude-dynamic-system-prompt-sections` | Move per-user context, such as the auto memory location, out of the system prompt and into the first user message. Improves prompt-cache reuse across different users and machines running the same task. Only applies with the default system prompt; ignored when `--system-prompt` or `--system-prompt-file` is set. Use with `-p` for scripted, multi-user workloads | `claude -p --exclude-dynamic-system-prompt-sections "query"` |
| `--exec` | Run a shell command as a PTY-backed background job instead of starting a Claude session. Use with `--bg` to launch from the shell | `claude --bg --exec 'pytest -x'` |
| `--fallback-model` | Fall back automatically to the specified models when the primary model is overloaded or unavailable, for example because it has been retired. Accepts a comma-separated list tried in order. See [Fallback model chains](/docs/en/model-config#fallback-model-chains). To persist a chain across sessions, use the [`fallbackModel` setting](/docs/en/settings-reference#fallbackmodel), which this flag overrides | `claude --fallback-model sonnet,haiku` |
| `--fork-session` | When resuming, create a new session ID instead of reusing the original (use with `--resume` or `--continue`) | `claude --resume abc123 --fork-session` |
| `--forward-subagent-text` | Emit [subagent](/docs/en/sub-agents) text and thinking blocks in the output stream as `assistant` and `user` messages with `parent_tool_use_id` set, so you can reconstruct each subagent's transcript. Without this flag, Claude Code omits the text and thinking blocks of a subagent that runs in the [foreground](/docs/en/sub-agents#run-subagents-in-foreground-or-background). Requires `--print` and `--output-format stream-json`. For nested subagents, forked skills, and the version each needs, see [Follow subagent messages](/docs/en/headless#follow-subagent-messages). The [`CLAUDE_CODE_FORWARD_SUBAGENT_TEXT`](/docs/en/env-vars) environment variable enables the same behavior. Requires Claude Code v2.1.211 or later | `claude -p --output-format stream-json --verbose --forward-subagent-text "query"` |
| `--from-pr` | Open the session picker filtered to sessions linked to a specific pull request. Accepts a PR number, a GitHub or GitHub Enterprise PR URL, a GitLab merge request URL, or a Bitbucket pull request URL. Sessions are linked automatically when Claude creates the pull request | `claude --from-pr 123` |
| `--ide` | Automatically connect to the IDE on startup if exactly one valid IDE is available | `claude --ide` |
| `--init` | Run [Setup hooks](/docs/en/hooks#setup) with the `init` matcher before the session (print mode only) | `claude -p --init "query"` |
| `--init-only` | Run [Setup](/docs/en/hooks#setup) and `SessionStart` hooks, then exit without starting a conversation | `claude --init-only` |
| `--include-hook-events` | Include hook lifecycle events in the output stream. `SessionStart` and `Setup` hook events are always included and don't need this flag. Some hook events, such as `Notification`, `SessionEnd`, `PreCompact`, and `PostCompact`, never produce a `hook_started` event, even with this flag. For those events, Claude Code still emits `hook_progress` while a command hook that runs for more than a second produces output, and emits `hook_response` only when a [hook that runs in the background](/docs/en/hooks#run-hooks-in-the-background) finishes. Requires `--output-format stream-json` | `claude -p --output-format stream-json --verbose --include-hook-events "query"` |
| `--include-partial-messages` | Include partial streaming events in output. Requires `--print` and `--output-format stream-json` | `claude -p --output-format stream-json --verbose --include-partial-messages "query"` |
| `--input-format` | Specify input format for print mode (options: `text`, `stream-json`) | `claude -p --input-format stream-json --output-format stream-json --verbose` |
| `--json-schema` | Get validated JSON output matching a JSON Schema after the agent completes its workflow (print mode only). See [structured outputs](/docs/en/agent-sdk/structured-outputs). Claude Code exits with an error on an invalid schema and accepts the `format` keyword as an annotation without client-side validation | `claude -p --json-schema '{"type":"object","properties":{...}}' "query"` |
| `--maintenance` | Run [Setup hooks](/docs/en/hooks#setup) with the `maintenance` matcher before the session (print mode only) | `claude -p --maintenance "query"` |
| `--max-budget-usd` | Stop the run once estimated spend on API calls reaches this amount (print mode only). Claude Code checks the cap against its [client-side cost estimate](/docs/en/agent-sdk/cost-tracking#estimates-not-billing), which can differ from your bill. Spend from [subagents](/docs/en/sub-agents) counts toward the cap. Spend can pass the cap, so [leave headroom](/docs/en/agent-sdk/agent-loop#budget-headroom). When you return to a conversation with `--continue` or `--resume`, totals [restored from earlier runs](/docs/en/agent-sdk/cost-tracking#accumulate-costs-across-multiple-calls) don't count toward it. Once spend reaches the cap, spawning another subagent fails with `Budget limit reached`, and Claude Code stops background subagents that are still running; the cap-enforcement behaviors require Claude Code v2.1.217 or later | `claude -p --max-budget-usd 5.00 "query"` |
| `--max-turns` | Limit the number of agentic turns (print mode only). No limit by default. With `--input-format stream-json`, a message still queued when the limit ends a turn stays queued and starts a new turn with its own limit | `claude -p --max-turns 3 "query"` |
| `--mcp-config` | Load MCP servers from JSON files or strings (space-separated). When you pass this flag with `-p`, Claude Code waits for still-pending servers to connect before running the first turn, up to the [`MCP_TIMEOUT`](/docs/en/env-vars) startup timeout, 30 seconds by default. A server with a [cached tool list](/docs/en/mcp#managing-your-servers) skips the wait. In a [self-hosted environment](/docs/en/self-hosted-environments-configuration#connection-timing), a shorter wait applies instead. The wait requires Claude Code v2.1.221 or later | `claude --mcp-config ./mcp.json` |
| `--metadata <key=value>` | With `--environment`, label the new session for the orchestrator's [`--hook-label`](/docs/en/self-hosted-environments-reference#orchestrator-cli-flags). Repeatable. Don't put secrets in labels. Requires Claude Code v2.1.328 or later | `claude -p "Run the build" --environment ccpool_abc123 --metadata size=large` |
| `--model` | Set the model for the current session with a [model alias](/docs/en/model-config#model-aliases) such as `sonnet`, `opus`, `haiku`, or `fable`, or a model's full name. Overrides the [`model`](/docs/en/settings-reference#model) setting and [`ANTHROPIC_MODEL`](/docs/en/model-config#setting-your-model) | `claude --model claude-sonnet-5` |
| `--name`, `-n` | Set a display name for the session, shown in `/resume` and the terminal title. You can resume a named session with `claude --resume <name>`. [`/rename`](/docs/en/sessions#name-your-sessions) changes the name mid-session and also shows it on the prompt bar | `claude -n "my-feature-work"` |
| `--no-chrome` | Disable [Chrome browser integration](/docs/en/chrome) for this session | `claude --no-chrome` |
| `--no-session-persistence` | In print mode only, skip writing the session's transcript to disk, so you can't resume the session. Some session files are [still saved to disk](/docs/en/claude-directory#plaintext-storage) | `claude -p --no-session-persistence "query"` |
| `--output-format` | Specify the output format for print mode (options: `text`, `json`, `stream-json`) | `claude -p "query" --output-format json` |
| `--permission-mode` | Begin in a specified [permission mode](/docs/en/permission-modes). Accepts `default`, `acceptEdits`, `plan`, `auto`, `dontAsk`, `bypassPermissions`, or `manual` as an alias for `default`. Overrides `defaultMode` from settings files. If you pass neither this flag nor `--dangerously-skip-permissions`, see [which permission mode a session starts in](/docs/en/permission-modes#which-mode-a-session-starts-in) | `claude --permission-mode plan` |
| `--permission-prompt-tool` | Specify an MCP tool to handle permission prompts in non-interactive mode. Pass the full name, such as `mcp__<server>__<tool>`, of a tool on an MCP server that the run loads. Claude Code waits for that tool's MCP server to connect before running the first turn, up to the [`MCP_TIMEOUT`](/docs/en/env-vars) startup timeout, 30 seconds by default. See [what the tool must return](/docs/en/errors#permission-prompt-tool-returned-an-invalid-result). The prompt tool can't approve an MCP tool marked as [requiring user interaction](/docs/en/mcp#require-approval-for-a-specific-tool): Claude Code converts an `allow` result for one to a deny. This restriction requires Claude Code v2.1.199 or later | `claude -p --mcp-config ./mcp.json --permission-prompt-tool mcp__permissions__approve "query"` |
| `--permission-prompts` | Set who answers permission prompts in print mode. With the default `host`, Claude Code sends them to the Agent SDK host or the `--permission-prompt-tool` tool. Pass `none` when nobody can answer, and Claude Code denies them instead. See [Turn off permission prompts in unattended runs](/docs/en/headless#turn-off-permission-prompts-in-unattended-runs) | `claude -p --permission-prompts none "query"` |
| `--plugin-dir` | Load a plugin from a directory or `.zip` archive, or several from a [folder of plugins](/docs/en/plugins/create#load-a-directory-or-archive-for-one-session), for this session only. Repeat the flag for each path: `--plugin-dir A --plugin-dir B.zip` | `claude --plugin-dir ./my-plugin` |
| `--plugin-url` | Fetch a plugin `.zip` archive from a URL for this session only. Repeat the flag for multiple plugins, or pass space-separated URLs in a single quoted value | `claude --plugin-url https://example.com/plugin.zip` |
| `--print`, `-p` | Print the response without starting interactive mode (see the [Agent SDK documentation](/docs/en/agent-sdk/overview) for programmatic usage details). For `--resume` on a background session that is still running, see [Resume a running background session](/docs/en/sessions#resume-a-running-background-session) | `claude -p "query"` |
| `--prompt-suggestions` | Emit a `prompt_suggestion` message with a predicted next user prompt after each turn that generates one; very short conversations can produce none. Requires `--print`, `--output-format stream-json`, and `--verbose`. See [Prompt suggestions](/docs/en/interactive-mode#prompt-suggestions) | `claude -p --prompt-suggestions --output-format stream-json --verbose "query"` |
| `--ref <branch>` | With `--environment`, base the new session's checkout on a named ref. Requires Claude Code v2.1.224 or later | `claude -p "Run the smoke test" --environment ccpool_abc123 --ref main` |
| `--remote` | Deprecated alias for `--cloud`, including the existing-session form | `claude --remote "Fix the login bug"` |
| `--remote-control`, `--rc` | Start an interactive session with [Remote Control](/docs/en/remote-control#start-a-remote-control-session) enabled so you can also control it from claude.ai or the Claude app. Optionally pass a name for the session | `claude --remote-control "My Project"` |
| `--remote-control-session-name-prefix <prefix>` | Prefix for auto-generated [Remote Control](/docs/en/remote-control) session names when no explicit name is set. Defaults to your machine's hostname, producing names like `myhost-graceful-unicorn`. Set `CLAUDE_REMOTE_CONTROL_SESSION_NAME_PREFIX` for the same effect | `claude remote-control --remote-control-session-name-prefix dev-box` |
| `--replay-user-messages` | Re-emit [most user messages](/docs/en/agent-sdk/typescript#sdkusermessagereplay) from stdin back on stdout for acknowledgment. Requires `--input-format stream-json` and `--output-format stream-json` | `claude -p --input-format stream-json --output-format stream-json --verbose --replay-user-messages` |
| `--restricted` | Start in restricted mode for evaluation harnesses, which removes WebFetch and the built-in tools that run commands or code. To keep a removed tool, name it individually in `--tools`. Hooks, plugins, and MCP servers you pass with flags can still run commands. Restricted mode also confines built-in file tools to the [working directories](/docs/en/permissions#working-directories) and some of Claude Code's own files, loads only [managed settings](/docs/en/managed-settings) and `--settings`, and refuses [`bypassPermissions`](/docs/en/permission-modes#skip-all-checks-with-bypasspermissions-mode) and [new cloud sessions](/docs/en/errors#cloud-sessions-cannot-be-created-from-a-restricted-session). Requires Claude Code v2.1.248 or later | `claude --restricted -p "query"` |
| `--resume`, `-r` | Resume a specific session by ID or name, or show an interactive picker to choose a session. In place of an ID, you can pass the absolute path to a session's `.jsonl` [transcript file](/docs/en/sessions#where-transcripts-are-stored). See [Where the session picker looks](/docs/en/sessions#where-the-session-picker-looks) and [Resume a running background session](/docs/en/sessions#resume-a-running-background-session) | `claude --resume auth-refactor` |
| `--safe-mode` | Start with your customizations disabled to troubleshoot a broken configuration. Unlike with [`--bare`](/docs/en/headless#start-faster-with-bare-mode), authentication, model selection, built-in tools, and permissions work normally. [Some managed configuration stays on](/docs/en/debug-your-config#test-against-a-clean-configuration). Useful for checking whether a customization is what triggers [automatic model fallback](/docs/en/model-config#automatic-model-fallback). Sets [`CLAUDE_CODE_SAFE_MODE`](/docs/en/env-vars) | `claude --safe-mode` |
| `--session-id` | Use a specific session ID for the conversation (must be a valid UUID) | `claude --session-id "550e8400-e29b-41d4-a716-446655440000"` |
| `--setting-sources` | Comma-separated list of setting sources to load (`user`, `project`, `local`). To learn which sessions started from this one inherit the list, see [agent view](/docs/en/agent-view#what-carries-over-when-you-background) and [agent teams](/docs/en/agent-teams#context-and-communication) | `claude --setting-sources user,project` |
| `--settings` | Path to a settings JSON file or an inline JSON string. Values you set here override the same keys in your `settings.json` files for this session, but [most lists merge](/docs/en/settings#lists-merge-instead-of-overriding) with theirs. Keys you omit keep their file-based values. The file must be a regular file no larger than 2 MiB. See [settings precedence](/docs/en/settings#settings-precedence) | `claude --settings ./settings.json` |
| `--strict-mcp-config` | Skip the MCP servers configured in places such as `.mcp.json`, `~/.claude.json`, or a plugin, and load the ones you pass with `--mcp-config`. Claude Code can still load the built-in `claude-artifacts` server that Claude uses to publish [artifacts](/docs/en/artifacts), unless [artifacts are turned off](/docs/en/artifacts#disable-artifacts) for the session. See [Exclusive control with managed-mcp.json](/docs/en/managed-mcp#exclusive-control-with-managed-mcp-json) for what the flag does under a managed MCP file | `claude --strict-mcp-config --mcp-config ./mcp.json` |
| `--system-prompt` | Replace the entire system prompt with custom text | `claude --system-prompt "You are a Python expert"` |
| `--system-prompt-file` | Load the system prompt from a file, replacing the default prompt | `claude --system-prompt-file ./custom-prompt.txt` |
| `--system-prompt-snapshot` | Pass `off` to rebuild the system prompt on every request instead of reusing the prompt [recorded on the conversation's first request](#system-prompt-flags-in-resumed-conversations), for example while you iterate on `--append-system-prompt` text across `--continue` runs. Requires Claude Code v2.1.257 or later | `claude --system-prompt-snapshot off` |
| `--teleport` | Resume a [cloud session](/docs/en/claude-code-on-the-web) in your local terminal | `claude --teleport` |
| `--teammate-mode` | Set how [agent team](/docs/en/agent-teams) teammates display: `in-process` (default), `auto`, `tmux`, or `iterm2`. Overrides the [`teammateMode`](/docs/en/settings-reference#teammatemode) setting for this session. See [Choose a display mode](/docs/en/agent-teams#choose-a-display-mode) | `claude --teammate-mode auto` |
| `--tmux` | Create a tmux session for the worktree. Requires `--worktree`. Uses iTerm2 native panes when available; pass `--tmux=classic` for traditional tmux | `claude -w feature-auth --tmux` |
| `--tools` | Restrict Claude's built-in tools in a session that runs on the machine where you start it. Use `""` to disable all, `"default"` for the default set, or tool names like `"Bash,Edit,Read"`. On macOS, Linux, and WSL, the default set [omits `Glob` and `Grep`](/docs/en/tools-reference#glob-tool-behavior). To opt in to [task-tracking tools](/docs/en/tools-reference#task-tool-availability), name them. The flag doesn't affect MCP tools. To deny them, use `--disallowedTools "mcp__*"`. [`EndConversation`](/docs/en/tools-reference#endconversation-tool-behavior) stays while any other tool remains | `claude --tools "Bash,Edit,Read"` |
| `--verbose` | Enable verbose logging, which shows full turn-by-turn output. Overrides the [`viewMode`](/docs/en/settings-reference#viewmode) setting for this session | `claude --verbose` |
| `--version`, `-v` | Output the version number | `claude -v` |
| `--worktree`, `-w` | Start Claude in an isolated [git worktree](/docs/en/worktrees) at `<repo>/.claude/worktrees/<name>`. If you don't give a name, Claude Code generates one. Pass `#<number>`, a GitHub pull request URL, or a GitLab merge request URL to [fetch that PR or MR from `origin` and branch the worktree from it](/docs/en/worktrees#branch-from-a-pull-request) | `claude -w feature-auth` |
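
Several of these flags are useful together in scripts. The following is a minimal sketch of an unattended print-mode run that caps turns and spend, denies permission prompts, limits the available tools, and skips the transcript. The function name `run_unattended`, the limits, and the tool list are illustrative assumptions, so adjust them to your task.

```bash theme={null}
# Hypothetical wrapper. The limits and the tool list are example values.
run_unattended() {
  # The prompt comes right after -p so a later flag can't read it as a value.
  # Grep and Glob are named because the default set omits them on macOS, Linux, and WSL.
  # --tools doesn't affect MCP tools, so --disallowedTools denies those separately.
  claude -p "$1" \
    --max-turns 5 \
    --max-budget-usd 2.00 \
    --permission-prompts none \
    --tools "Read,Grep,Glob" \
    --disallowedTools "mcp__*" \
    --no-session-persistence \
    --output-format json
}
```

Call it as `run_unattended "explain this function"`. Because spend can exceed the cap, set `--max-budget-usd` below your real limit.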

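A `--settings` file must be a regular file no larger than 2 MiB, which a script can check before launching. This sketch runs that check and then starts a session that loads the `project` setting source and skips your configured MCP servers in favor of the ones in a given file. The function name `launch_isolated` and its arguments are assumptions for illustration.

```bash theme={null}
# Hypothetical helper: launch_isolated <settings.json> <mcp.json>
launch_isolated() {
  settings=$1
  mcp=$2
  max_bytes=2097152 # 2 MiB

  if [ ! -f "$settings" ]; then
    echo "not a regular file: $settings" >&2
    return 1
  fi

  # The arithmetic expansion strips the padding that some wc versions print.
  size=$(($(wc -c < "$settings")))
  if [ "$size" -gt "$max_bytes" ]; then
    echo "settings file is larger than 2 MiB: $settings" >&2
    return 1
  fi

  claude --settings "$settings" \
    --setting-sources project \
    --strict-mcp-config \
    --mcp-config "$mcp"
}
```

Call it as `launch_isolated ./settings.json ./mcp.json`.
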
### System prompt flags

Claude Code provides five flags for customizing the system prompt. Four set its text, and the fifth, `--system-prompt-snapshot`, controls whether a conversation keeps the text it started with. All five work in both interactive and non-interactive modes.

| Flag | Behavior | Example |
| :- | :- | :- |
| `--system-prompt` | Replaces the entire default prompt | `claude --system-prompt "You are a Python expert"` |
| `--system-prompt-file` | Replaces the entire default prompt with file contents | `claude --system-prompt-file ./prompts/review.txt` |
| `--append-system-prompt` | Appends to the default prompt | `claude --append-system-prompt "Always use TypeScript"` |
| `--append-system-prompt-file` | Appends file contents to the default prompt | `claude --append-system-prompt-file ./style-rules.txt` |
| `--system-prompt-snapshot` | With `off`, rebuilds the prompt on every request. With `on`, the default, reuses a recorded prompt where [recording applies](#system-prompt-flags-in-resumed-conversations) | `claude --append-system-prompt "Draft rules" --system-prompt-snapshot off` |

You can combine these flags. To replace the default prompt and still append your own text, pass `--append-system-prompt` or `--append-system-prompt-file` together with `--system-prompt` or `--system-prompt-file`. With Claude Code v2.1.283 or later, you can also pass a flag together with its own file form, such as `--append-system-prompt` with `--append-system-prompt-file`, and Claude Code uses both.

For example, run the following in your shell to append both a style guide from a file and one extra instruction:

```bash theme={null}
claude -p --append-system-prompt-file ./style.md --append-system-prompt "Always reply in French" "Summarize README.md"
```

Claude receives the default system prompt followed by the contents of `style.md`, a blank line, and then `Always reply in French`. The file's contents come first even if you pass `--append-system-prompt` before `--append-system-prompt-file`.
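
Replacing the default prompt while still appending your own text could look like the following sketch. It assumes `./prompts/review.txt` holds your replacement prompt, and the function name `review_with_rule` is hypothetical.

```bash theme={null}
# Hypothetical helper: review_with_rule <extra instruction> <query>
review_with_rule() {
  # The file replaces the default prompt, and the extra instruction is appended.
  # Assumes ./prompts/review.txt exists.
  claude -p "$2" \
    --system-prompt-file ./prompts/review.txt \
    --append-system-prompt "$1"
}
```

Calling `review_with_rule "Always reply in French" "Summarize README.md"` keeps the shared prompt in a file and varies only the per-run instruction.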

When the replacement text combines instructions that are the same on every run with context that changes per run, add a line containing only `__SYSTEM_PROMPT_DYNAMIC_BOUNDARY__` between the instructions and the context. The text above that line gets its own [cache breakpoint](https://platform.claude.com/docs/en/build-with-claude/prompt-caching#explicit-cache-breakpoints). This requires Claude Code v2.1.275 or later, and some setups need v2.1.334 or later. See [Cache the static part of a custom prompt](/docs/en/agent-sdk/modifying-system-prompts#cache-the-static-part-of-a-custom-prompt) for which ones.
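
One way to assemble such a prompt is to print the static instructions, the boundary line, and the per-run context in that order. This is a minimal sketch, assuming the static instructions live in a file. The function names `build_prompt` and `run_with_context` are hypothetical.

```bash theme={null}
# Hypothetical helper: build_prompt <static file> <per-run context>
build_prompt() {
  cat "$1"
  # The leading newline keeps the marker on its own line even if the
  # file doesn't end with one.
  printf '\n__SYSTEM_PROMPT_DYNAMIC_BOUNDARY__\n'
  printf '%s\n' "$2"
}

# Hypothetical helper: run_with_context <static file> <per-run context> <query>
run_with_context() {
  claude -p "$3" --system-prompt "$(build_prompt "$1" "$2")"
}
```

For example, `run_with_context ./prompts/review.txt "Today is $(date +%F)" "Summarize README.md"` puts the date below the boundary, so the text above it stays identical between runs.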

Choose between appending and replacing based on whether Claude Code's default identity still fits your task. Use an append flag when Claude should remain a coding assistant that also follows your extra rules: per-invocation instructions, output formatting, or domain context for a `-p` script. Appending preserves the default tool guidance, safety instructions, and coding conventions, so you supply only what differs. Use a replacement flag when the surface, identity, or permission model differs from Claude Code's, such as a non-coding agent in a pipeline that no human watches. Replacing drops the entire default prompt, including tool guidance and safety instructions, so you take responsibility for whatever your task still needs.
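
The two cases can be sketched side by side. The function names, prompt text, and ticket labels below are assumptions for illustration, and both functions read their input from stdin.

```bash theme={null}
# Hypothetical coding task: keep the default prompt and add a formatting rule.
review_diff() {
  claude -p "Review this diff" \
    --append-system-prompt "Report findings as a Markdown list, one finding per item."
}

# Hypothetical non-coding task: replace the default prompt.
# --tools "" disables the built-in tools, which this task doesn't need.
classify_ticket() {
  claude -p "Classify this ticket" \
    --system-prompt "You label support tickets as billing, bug, or other. Reply with the label only." \
    --tools ""
}
```

Run them as `git diff | review_diff` and `classify_ticket < ticket.txt`, where `ticket.txt` is a placeholder file name.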

For persistent personas you can switch between and share across a project, use [output styles](/docs/en/output-styles). For project conventions Claude should always follow, use [CLAUDE.md](/docs/en/memory). The [Agent SDK guide on system prompts](/docs/en/agent-sdk/modifying-system-prompts#decide-on-a-starting-point) covers the same decision in more depth.

#### System prompt flags in resumed conversations

By default, Claude Code builds the system prompt once, on a conversation's first request, with the text from any system prompt flags applied, and records it in the session. Until the conversation is compacted, every later request uses that recorded prompt, including after you return to the conversation with `--resume` or `--continue`. If you pass different system prompt flag text, or none, on that later launch, the change takes effect only once the conversation is compacted or you start a new conversation.
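
The following sketch shows the effect across two launches of the same session, assuming recording applies and the conversation isn't compacted in between. The function name `start_then_resume` and the prompt text are illustrative.

```bash theme={null}
# Hypothetical demo: start_then_resume <uuid>
start_then_resume() {
  session_id=$1

  # First launch: the prompt, including this appended text, is recorded.
  claude -p "Summarize README.md" \
    --session-id "$session_id" \
    --append-system-prompt "Always reply in French"

  # Second launch: the flag text differs, but the recorded prompt should
  # still apply until the conversation is compacted.
  claude -p "Shorten that summary" \
    --resume "$session_id" \
    --append-system-prompt "Always reply in German"
}
```

Pass a fresh UUID, for example `start_then_resume "$(uuidgen)"` if `uuidgen` is installed.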

Outside [cloud sessions](/docs/en/cloud-environments), if you start Claude Code in [bare mode](/docs/en/headless#start-faster-with-bare-mode) by passing `--bare` or setting `CLAUDE_CODE_SIMPLE=1`, recording stays off unless you pass `--system-prompt-snapshot on`. Before v2.1.268, sessions that didn't [fetch feature flags](/docs/en/env-vars#features-that-need-feature-flag-fetching), including sessions on Amazon Bedrock, Google Cloud's Agent Platform, and Microsoft Foundry, rebuilt the prompt on every request, and `--system-prompt-snapshot` had no effect.
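
As a minimal sketch, opting in to recording from bare mode could look like either function below. The function names are hypothetical, and both assume `./prompts/review.txt` exists.

```bash theme={null}
# Hypothetical helper: bare mode through the flag, with recording turned on.
bare_recorded() {
  claude -p "$1" --bare \
    --system-prompt-file ./prompts/review.txt \
    --system-prompt-snapshot on
}

# Hypothetical helper: bare mode through the environment variable instead.
bare_recorded_env() {
  CLAUDE_CODE_SIMPLE=1 claude -p "$1" \
    --system-prompt-file ./prompts/review.txt \
    --system-prompt-snapshot on
}
```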

To rebuild the prompt on every request instead, for example while you iterate on its wording across `--continue` runs, pass `--system-prompt-snapshot off`. Before v2.1.265, passing any of the system prompt flags also turned recording off unless you passed `--system-prompt-snapshot on`.
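
A minimal sketch of that workflow, assuming your draft rules live in `./style-rules.txt` and a conversation already exists in the current directory. The function name `continue_with_rules` is hypothetical.

```bash theme={null}
# Hypothetical helper: continue the most recent conversation with the current rules.
continue_with_rules() {
  # With the snapshot off, this launch's flag text is used instead of
  # the prompt recorded on the conversation's first request.
  claude -c -p "$1" \
    --append-system-prompt-file ./style-rules.txt \
    --system-prompt-snapshot off
}
```

Edit `style-rules.txt`, then run `continue_with_rules "Check for type errors"` again. Each launch should pick up the file's current contents.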

## See also

* [Chrome extension](/docs/en/chrome) - Browser automation and web testing
* [Interactive mode](/docs/en/interactive-mode) - Shortcuts, input modes, and interactive features
* [Quickstart guide](/docs/en/quickstart) - Getting started with Claude Code
* [Common workflows](/docs/en/common-workflows) - Advanced workflows and patterns
* [Settings](/docs/en/settings) - Configuration options
* [Agent SDK documentation](/docs/en/agent-sdk/overview) - Programmatic usage and integrations