# Run tool calls from code with Code Mode
Source: https://code.claude.com/docs/en/code-mode

Try Code Mode, an experimental feature in which Claude writes JavaScript that makes several tool calls in one step.

Code Mode changes how Claude uses its [tools](/docs/en/tools-reference). Without Code Mode, Claude asks for tool calls such as Bash, Read, or Edit directly and reads each result before it decides what to do next. With Code Mode, Claude writes a piece of JavaScript that makes the tool calls, and Claude Code runs that code in your session.

> [!NOTE]
>
> Code Mode is experimental and off by default. It may change or be removed in any release. To share feedback, run `/feedback`.

## How Code Mode works

In a Code Mode session, you still describe your task in a prompt, and Claude writes JavaScript to carry it out. One piece of code can run commands in parallel, use one result in the next call, and return only the part of the output that Claude needs to read.

For example, if you ask Claude to raise a retry limit, Claude might write this code to find the file, edit it, and run the tests. The last line returns the file's path and the test output to Claude:

```javascript theme={null}
const files = await $`rg -l "function retryPolicy" src`.text();
const target = files.trim().split("\n")[0];
await edit(target, "maxAttempts: 3", "maxAttempts: 5");
({ edited: target, tests: $`npm test -- retryPolicy`.nothrow() });
```

In the conversation, you see the tool calls, such as the edit's diff, and not the code. To read the code, press `Ctrl+O` to open the [transcript viewer](/docs/en/interactive-mode#transcript-viewer). Each piece of code appears there as a collapsed **Code** row, with a hint for how to expand it.

### When to use Code Mode

Try Code Mode on tasks that take many related tool calls, such as:

* A change that repeats across many files
* A search whose results need filtering before Claude reads them
* Several independent commands that can run at the same time
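
The last two cases share a pattern: start independent commands together, then filter the results before anyone reads them. This minimal sketch shows that pattern in plain JavaScript. The `run` and `failingLines` functions, the commands, and their results are hypothetical stand-ins, not part of Code Mode:

```javascript
// Hypothetical canned results that stand in for real shell calls
const fakeResults = {
  "npm run lint": { exitCode: 0, output: "no problems" },
  "npm test": { exitCode: 1, output: "ok add\nFAIL retryPolicy\nok sub" },
  "npm run build": { exitCode: 0, output: "built" },
};
const run = async (command) => fakeResults[command];

// Start every command at once, then keep only the FAIL lines of failed commands
async function failingLines(commands, runCommand) {
  const results = await Promise.all(commands.map((c) => runCommand(c)));
  return results.flatMap((result, i) => {
    if (result.exitCode === 0) return [];
    const lines = result.output.split("\n").filter((l) => l.startsWith("FAIL"));
    return [{ command: commands[i], lines }];
  });
}

failingLines(Object.keys(fakeResults), run).then((failures) => {
  console.log(JSON.stringify(failures));
  // prints [{"command":"npm test","lines":["FAIL retryPolicy"]}]
});
```

Three commands run, but the value that comes back holds a single line of output.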

### Code Mode limitations

Before you turn on Code Mode, check that you can accept these limits:

* **Resuming**: you can resume a Code Mode session only with Code Mode on. After a Code Mode session has run with a Claude subscription or a Console account, you can't resume it on a cloud provider such as Amazon Bedrock
* **Auto mode**: auto mode's classifier [reviews the code, not each tool call](#permission-checks)
* **Long-running code**: unless [code can run in the background](#long-running-code), you wait for it to finish, and it stops after ten minutes
* **Connectors**: you can't use [file transfers](/docs/en/mcp#send-files-to-a-connector) to send files
* **Hooks**: by default, a [tool call is refused](#tool-call-refused-by-a-hook) when a `PreToolUse` hook doesn't finish, and the [call can still run](#tool-call-ran-after-a-hook-failed) when the hook fails another way
* **Unavailable features**: you can't use [Remote Control](/docs/en/remote-control), [Claude in Chrome](/docs/en/chrome), [computer use](/docs/en/computer-use), or [MCP events](/docs/en/mcp#mcp-events)
* **Moving the session**: you can't move the session to the Desktop app or turn it into a [background session](/docs/en/agent-view), and `/fork` can't start a background copy

## Requirements

* **Version**: Claude Code v2.1.323 or later, on either [release channel](/docs/en/setup#configure-release-channel). An older version starts without Code Mode and may or may not show the reason `it isn't open to your account yet`
* **Account or provider**: a Claude subscription, a Console account, or a [cloud provider](/docs/en/feature-availability#availability-by-model-provider) such as Amazon Bedrock, Google Cloud's Agent Platform, or Microsoft Foundry. With a cloud provider, you need v2.1.331 or later. You can't use Code Mode through a [gateway](/docs/en/gateways) or with Claude for Government. If you reach a cloud provider with an [Enterprise Admin Console sign-in](/docs/en/authentication#log-in-to-claude-code), you need Agent Platform, or Amazon Bedrock without the [Mantle endpoint](/docs/en/amazon-bedrock#use-the-mantle-endpoint)
* **Organization**: your organization doesn't use the [HIPAA configuration](/docs/en/hipaa-setup)
* **Model**: Claude Opus 5.5, Sonnet 5.5, Haiku 5.5, Fable 5.2, or a later model. If you select the model by a deployment name or an application inference profile, ask whoever manages that name whether it points to one of these models
* **Surface**: an interactive `claude` session in a terminal. Code Mode doesn't work with the VS Code panel, the Desktop app, or cloud sessions
* **Agent teams**: to use Code Mode with [agent teams](/docs/en/agent-teams) on, you need v2.1.326 or later. Teammates run in Code Mode in the default [in-process display mode](/docs/en/agent-teams#choose-a-display-mode), and start without it in split panes
* **Mods**: to use Code Mode with a [mod](/docs/en/plugins/mods/overview) that hooks tool calls, you need v2.1.327 or later. If you're on the `stable` channel and an update doesn't reach that version, [switch to `latest`](/docs/en/setup#configure-release-channel)
* **Telemetry settings**: to use Code Mode with [feature-flag fetching off](/docs/en/env-vars#features-that-need-feature-flag-fetching) or [OpenTelemetry](/docs/en/monitoring-usage) events and metrics on, you need v2.1.329 or later. With [tracing](/docs/en/monitoring-usage#traces-beta) on, you need v2.1.333 or later
* **Installation**: the [native build](/docs/en/setup) of Claude Code
* **Windows**: [Git for Windows](https://git-scm.com/downloads/win) is installed

Some settings also keep Code Mode from starting, such as an API key helper on a direct connection to Anthropic. To fix each one, see [Code Mode doesn't start](#code-mode-doesnt-start).
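
If several of these requirements apply to your setup, this sketch works out one version to aim for. It assumes that the highest minimum covers the combination. The version numbers come from the list above, and the key and function names are hypothetical:

```javascript
// Minimum versions from the requirements list; the key names are hypothetical
const MINIMUMS = {
  base: "2.1.323",
  agentTeams: "2.1.326",
  toolCallMods: "2.1.327",
  telemetry: "2.1.329", // feature-flag fetching off, or events and metrics on
  cloudProvider: "2.1.331",
  tracing: "2.1.333",
};

// Compare major.minor.patch numerically; a positive result means a is newer
function compareVersions(a, b) {
  const left = a.split(".").map(Number);
  const right = b.split(".").map(Number);
  for (let i = 0; i < 3; i++) {
    if (left[i] !== right[i]) return left[i] - right[i];
  }
  return 0;
}

// Assumption: the highest minimum among your features is the version you need
function requiredVersion(features) {
  return ["base", ...features]
    .map((key) => MINIMUMS[key])
    .reduce((max, v) => (compareVersions(v, max) > 0 ? v : max));
}

console.log(requiredVersion(["agentTeams", "cloudProvider"])); // prints 2.1.331
```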

## Try Code Mode

Turn on Code Mode, give Claude a task, and look at the code that Claude wrote.

**1. Check your version**

Run `claude --version`. If the version is older than the one you [need for your setup](#requirements), run `claude update`. If you're on the `stable` channel and the update doesn't reach that version, wait for `stable` to catch up or [switch to `latest`](/docs/en/setup#configure-release-channel).

**2. Start Claude Code with Code Mode on**

Set the [`CLAUDE_CODE_EXPERIMENTAL_CODE_MODE`](/docs/en/env-vars#variables) environment variable to `1`. To try Code Mode, set it in your shell. To turn on Code Mode for every new session, set it in your user settings.

> **macOS, Linux, WSL**
>
> ```bash theme={null}
> CLAUDE_CODE_EXPERIMENTAL_CODE_MODE=1 claude
> ```

> **Windows PowerShell**
>
> ```powershell theme={null}
> $env:CLAUDE_CODE_EXPERIMENTAL_CODE_MODE = "1"
> claude
> ```

> **settings.json**
>
> Save this `env` block in `~/.claude/settings.json` and start `claude`:
>
> ```json theme={null}
> {
>   "env": {
>     "CLAUDE_CODE_EXPERIMENTAL_CODE_MODE": "1"
>   }
> }
> ```
>
> Claude Code [ignores this variable in a project's settings files](/docs/en/settings-reference#variables-claude-code-ignores-in-env), so a repository you clone can't turn on Code Mode for you.

**3. Confirm that you want Code Mode**

Claude Code asks you to confirm before your first Code Mode session. Select **Yes, turn on Code Mode**.

This line near the top of the session means that Code Mode is on:

```text theme={null}
Code Mode (experimental) is on · this session can be resumed only with Code Mode on
```

If you see this line instead, Code Mode is off in this session:

```text theme={null}
Code Mode (experimental) will be on after you quit and start Claude Code again the same way. This session uses the ordinary tools.
```

To turn on Code Mode, exit Claude Code and start it again as you did in the previous step. Then look for the `is on` line.

If you see a different line or none, see [Code Mode doesn't start](#code-mode-doesnt-start).

**4. Give Claude a task with many tool calls**

In a project you know, send a prompt such as this one:

```text theme={null}
Read every Markdown file in this project and list the links that point to local files that don't exist.
```

**5. Read the code Claude wrote**

Press `Ctrl+O` and expand a **Code** row to see the JavaScript behind the tool calls. Press `Ctrl+O` again to return to the conversation.
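
The code that Claude writes can differ from run to run. As a rough idea of the logic that the prompt in step 4 calls for, this sketch checks inline Markdown links against a list of files. The `project` contents and the `brokenLinks` and `exists` functions are hypothetical, and Claude's code would get the files through tool calls instead:

```javascript
const path = require("node:path");

// Hypothetical project: relative path -> file contents
const project = new Map([
  ["README.md", "See [setup](docs/setup.md) and [old](docs/old.md#intro)."],
  ["docs/setup.md", "Back to [home](../README.md) or [site](https://example.com)."],
]);

// Return each inline link whose local target doesn't exist
function brokenLinks(markdownFiles, exists) {
  const broken = [];
  for (const [file, text] of markdownFiles) {
    for (const [, target] of text.matchAll(/\[[^\]]*\]\(([^)\s]+)\)/g)) {
      // Skip URLs with a scheme, same-page anchors, and root-relative paths
      if (/^([a-z][a-z0-9+.-]*:|#|\/)/i.test(target)) continue;
      // Drop the fragment and resolve against the linking file's folder
      const local = target.split("#")[0];
      const resolved = path.posix.join(path.posix.dirname(file), local);
      if (!exists(resolved)) broken.push({ file, target });
    }
  }
  return broken;
}

console.log(JSON.stringify(brokenLinks(project, (p) => project.has(p))));
// prints [{"file":"README.md","target":"docs/old.md#intro"}]
```

The regular expression covers simple inline links only, not reference-style links or links with titles.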

> [!WARNING]
>
> To resume a Code Mode session later, keep `CLAUDE_CODE_EXPERIMENTAL_CODE_MODE` set to `1` when you run `claude --continue` or `claude --resume`. With Code Mode off, Claude Code refuses to resume the session. Sessions that you started without Code Mode resume without it, even with the variable set.

### Use Code Mode in subagents

If your [subagent](/docs/en/sub-agents) has a `tools` list, add [`REPL`](/docs/en/tools-reference) to the list so that the subagent uses Code Mode:

```yaml theme={null}
tools: Read, Bash, REPL
```

### Turn off Code Mode

Remove `CLAUDE_CODE_EXPERIMENTAL_CODE_MODE` from your shell, `~/.claude/settings.json`, and any `--settings` file, then start a new session. You can also keep the variable and change its value to `0` in any of them. With a `0` in one place, Code Mode stays off even if you set `1` in another.

### Block Code Mode for your organization

Add `CLAUDE_CODE_EXPERIMENTAL_CODE_MODE` with the value `0` to your [managed settings](/docs/en/managed-settings) so that nobody in your organization can use Code Mode:

```json theme={null}
{
  "env": {
    "CLAUDE_CODE_EXPERIMENTAL_CODE_MODE": "0"
  }
}
```

> [!WARNING]
>
> If you already deploy a policy through MDM or a managed settings file, add the variable to its `env` block, and to any [server-managed settings](/docs/en/server-managed-settings) that already deliver a policy. If you put the variable in a new [higher-ranked source](/docs/en/managed-settings#how-claude-code-combines-managed-sources), such as server-managed settings, Claude Code ignores your existing policy's permission rules and most of its other settings [by default](/docs/en/managed-settings#compose-every-managed-source).
>
> If your MDM policy or file sets a [policy helper](/docs/en/managed-settings#compute-the-policy-with-a-helper-program), also add the variable to the `env` block of each [`managedSettings` object](/docs/en/settings-reference#write-the-helper-output) that the helper already outputs.

If your users can connect through a cloud provider, deploy the variable through [MDM or a managed settings file](/docs/en/managed-settings#delivery-mechanisms). A user who sets a provider variable such as `CLAUDE_CODE_USE_BEDROCK` in their shell or user settings can start Code Mode without receiving [server-managed settings](/docs/en/server-managed-settings#platform-availability).

Users who are in a Code Mode session stay in it until they exit or restart Claude Code. After that, they start without Code Mode and can't resume their Code Mode sessions while the `0` is in place. You can't turn on Code Mode for your users from managed settings.
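
The rules for where the variable counts can be sketched as one function. This is a reading of this page, not Claude Code's implementation. The function and field names are hypothetical:

```javascript
// Each field holds the variable's value in that place: "0", "1", or undefined.
// Project settings files are left out because Claude Code ignores the variable there.
function codeModeRequested({ shell, userSettings, settingsFlag, managed }) {
  // A 0 in any of these places keeps Code Mode off
  if ([shell, userSettings, settingsFlag, managed].includes("0")) return false;
  // Managed settings can't turn Code Mode on, so check the other places
  return shell === "1" || userSettings === "1" || settingsFlag === "1";
}

console.log(codeModeRequested({ shell: "1" })); // prints true
console.log(codeModeRequested({ shell: "1", managed: "0" })); // prints false
console.log(codeModeRequested({ managed: "1" })); // prints false
```

A `true` result means only that Code Mode was requested. The session still has to meet the [requirements](#requirements).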

### Monitor Code Mode with OpenTelemetry

If you collect [OpenTelemetry events](/docs/en/monitoring-usage#events), your backend receives `tool_decision` and `tool_result` events for the tool calls in the code that Claude writes, under each tool's usual name, such as `Bash`. Update your queries and settings for these calls:

* **Find calls from code**: filter on `tool_use_id` values that start with `repl_` or `toolu_cc_`. The `REPL` tool, which runs the code, has events of its own without either prefix
* **Read classifier verdicts**: in auto mode, a call that the classifier's [review of the code](#permission-checks) covers has no `classifier_verdict`. Look for the verdict on the `REPL` tool's `tool_decision` events that have that call's `request_id`. If you find more than one, the events don't show which piece of code made the call
* **Keep secrets out of your backend**: code can read a value, such as a token in a file, and pass it to another call. Leave `OTEL_LOG_TOOL_DETAILS` unset if your backend shouldn't receive those values
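
The first two items can be sketched as a filter and a lookup over exported events. The sketch treats each event as a flat object with the `event.name` and `tool_name` attributes next to the attributes named above, which may not match your backend. The function names, IDs, and verdict value are hypothetical:

```javascript
// Hypothetical flattened events; adapt the field names to your backend
const events = [
  { "event.name": "tool_decision", tool_name: "REPL", tool_use_id: "id_1",
    request_id: "req_1", classifier_verdict: "example-verdict" },
  { "event.name": "tool_decision", tool_name: "Bash", tool_use_id: "repl_2",
    request_id: "req_1" },
];

// Calls from code have one of these two prefixes
const isFromCode = (event) => /^(repl_|toolu_cc_)/.test(event.tool_use_id);

// Use the call's own verdict, or fall back to REPL decisions in the same request
function verdictFor(call, allEvents) {
  if (call.classifier_verdict !== undefined) {
    return { source: "call", verdicts: [call.classifier_verdict] };
  }
  const verdicts = allEvents
    .filter((e) => e["event.name"] === "tool_decision" && e.tool_name === "REPL")
    .filter((e) => e.request_id === call.request_id)
    .map((e) => e.classifier_verdict);
  if (verdicts.length === 0) return { source: "none", verdicts };
  // More than one match: the events don't show which code made the call
  return { source: verdicts.length === 1 ? "code" : "ambiguous", verdicts };
}

for (const call of events.filter(isFromCode)) {
  console.log(call.tool_name, verdictFor(call, events).source); // prints Bash code
}
```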

#### Trace calls from code

On v2.1.333 or later, look for calls from code under the `claude_code.tool.execution` span of the `REPL` call that ran the code. These calls have the same [span types](/docs/en/monitoring-usage#span-hierarchy) as a call that Claude makes directly. Before your users turn on Code Mode, decide what you export and what you audit from:

* **Keep tool output out of your backend**: code can read far more than it shows Claude. Leave `OTEL_LOG_TOOL_CONTENT` unset if your backend shouldn't receive what calls from code return. In that case, also leave `OTEL_LOG_TOOL_DETAILS`, `OTEL_LOG_RAW_API_BODIES`, `OTEL_LOG_ASSISTANT_RESPONSES`, and `OTEL_LOG_USER_PROMPTS` unset, because each can send parts of that output
* **Audit from events**: after code makes many calls, you can lose spans if Claude Code exits right away or your collector falls behind. Export [events](/docs/en/monitoring-usage#events) too and audit from those. To avoid losing events as well, run a collector that responds quickly and accepts large requests
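
To check an environment against the first item, you could use a small script like this sketch. The variable names come from that item. The `variablesToUnset` function is hypothetical, and it treats any value, even `0`, as set:

```javascript
// Variables that can send output from code, or parts of it, to your backend
const OUTPUT_VARIABLES = [
  "OTEL_LOG_TOOL_CONTENT",
  "OTEL_LOG_TOOL_DETAILS",
  "OTEL_LOG_RAW_API_BODIES",
  "OTEL_LOG_ASSISTANT_RESPONSES",
  "OTEL_LOG_USER_PROMPTS",
];

// Hypothetical helper: report every listed variable that has any value
function variablesToUnset(env) {
  return OUTPUT_VARIABLES.filter((name) => env[name] !== undefined);
}

console.log(variablesToUnset(process.env));
```

`process.env` covers only the shell that runs the script. Pass the `env` block of each settings file to the same function to check those too.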

## Permissions and long-running code

Your permission mode decides how the code that Claude writes is checked and whether you can talk to Claude while the code runs.

### Permission checks

In auto and `bypassPermissions` modes, code can run from start to finish without a permission prompt. Some calls still prompt you, such as the [actions no mode auto-approves](/docs/en/permission-modes#actions-no-mode-auto-approves).

To control tool calls in the code, write `deny` and `ask` [permission rules](/docs/en/permissions) and [`PreToolUse` hooks](/docs/en/hooks#pretooluse) under the tool's usual name, such as `Bash` or an [MCP tool's name](/docs/en/permissions#mcp). Beyond rules and hooks, a classifier reviews the code in auto mode, and you answer prompts in the modes that ask:

* **[Auto mode](/docs/en/permission-modes#eliminate-prompts-with-auto-mode)**: the classifier reviews each piece of code before it runs, not each tool call. It doesn't see values computed at run time, such as a path taken from search output, so keep rules or hooks for calls you must control. You can still be [prompted for some calls](#permission-prompt-with-a-countdown), such as calls in code that you approved yourself after repeated classifier blocks
* **Other [permission modes](/docs/en/permission-modes)**: you're prompted for each tool call that would prompt you in that mode

If you have a `PreToolUse` hook that allows or blocks shell commands, make it check each part of a command, as [Bash rules do](/docs/en/permissions#compound-commands). In Code Mode, a `git push` in a folder named `app` can reach your hook as `cd 'app' && git push`.
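
This minimal sketch splits a command at unquoted separators and denies it when any part starts with `git push`. The function names are hypothetical, and the `tool_input.command` field and the output shape are assumed to follow the [hooks reference](/docs/en/hooks#pretooluse). It uses a simple splitter, not a shell parser or the logic behind Bash rules:

```javascript
// Split at ; & | and newlines that are outside quotes and not escaped
function splitCommand(command) {
  const parts = [];
  let current = "";
  let quote = null;
  for (let i = 0; i < command.length; i++) {
    const ch = command[i];
    if (ch === "\\" && quote !== "'") {
      // Keep an escaped character together with its backslash
      current += ch + (command[i + 1] ?? "");
      i++;
    } else if (quote) {
      if (ch === quote) quote = null;
      current += ch;
    } else if (ch === "'" || ch === '"') {
      quote = ch;
      current += ch;
    } else if (";&|\n".includes(ch)) {
      parts.push(current);
      current = "";
    } else {
      current += ch;
    }
  }
  parts.push(current);
  // && and || leave empty parts, which this drops
  return parts.map((part) => part.trim()).filter(Boolean);
}

// Return a deny decision, or null to make no decision (assumed output shape)
function checkBash(input) {
  const parts = splitCommand(input.tool_input.command);
  if (!parts.some((part) => /^git\s+push(\s|$)/.test(part))) return null;
  return {
    hookSpecificOutput: {
      hookEventName: "PreToolUse",
      permissionDecision: "deny",
      permissionDecisionReason: "git push is blocked",
    },
  };
}

console.log(JSON.stringify(splitCommand("cd 'app' && git push")));
// prints ["cd 'app'","git push"]
```

A hook script would parse its input from stdin, call `checkBash`, and print a non-null result as JSON. The sketch misses forms such as `$(git push)` and `git -C app push`.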

To check the code itself, write a `PreToolUse` hook that matches `REPL`, the tool that runs the code, and read the JavaScript from `tool_input.code`. To check what the code returns, see [Check code output with a hook](#check-code-output-with-a-hook).
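
As a sketch, such a hook could ask for approval when the code's text matches a pattern. The patterns and the `checkCode` function are hypothetical, and the `tool_name` field and the output shape are assumed to follow the [hooks reference](/docs/en/hooks#pretooluse):

```javascript
// Hypothetical patterns that should trigger a review
const REVIEW_PATTERNS = [/\bgit\s+push\b/, /\brm\s+-rf\b/];

// Return an ask decision, or null to make no decision (assumed output shape)
function checkCode(input) {
  if (input.tool_name !== "REPL") return null;
  const code = String(input.tool_input.code ?? "");
  const match = REVIEW_PATTERNS.find((pattern) => pattern.test(code));
  if (!match) return null;
  return {
    hookSpecificOutput: {
      hookEventName: "PreToolUse",
      permissionDecision: "ask",
      permissionDecisionReason: `Code matches ${match}`,
    },
  };
}

const sample = { tool_name: "REPL", tool_input: { code: "await $`git push`" } };
console.log(checkCode(sample).hookSpecificOutput.permissionDecision); // prints ask
```

A text match can't see a command that the code builds at run time, so keep your `Bash` rules and hooks as well.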

> [!WARNING]
>
> Bash rules match command text, so Claude can run a denied command [in a form the rule doesn't match](/docs/en/permissions#bash-rule-limits), with or without Code Mode. For limits that don't depend on command text, see [sandboxing](/docs/en/sandboxing).

#### Check file searches from code

If you check file searches with `Bash` rules or hooks, cover the [`Grep` and `Glob` tools](/docs/en/tools-reference#glob-tool-behavior) too, because by default code can search with them without running a `Bash` command. Add the same kind of check that you use for `Bash`:

* **Hook**: use the matcher `Grep|Glob` and read [those tools' input](/docs/en/hooks#pretooluse-input), such as `pattern` and the optional `path`
* **Rules for the whole tool**: add `Grep` and `Glob` to your `ask` rules to require approval, or to your `deny` rules to remove both tools
* **Rule for a path**: in place of a [`Grep` or `Glob` path rule](/docs/en/permissions#path-rules-that-never-match), write a `Read` deny rule such as `Read(./secrets/**)`, and check [what `Read` rules cover](/docs/en/permissions#what-read-and-edit-rules-cover)
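
For the hook option, this sketch protects a `secrets` folder. It denies a search inside the folder and asks about a search that starts in a parent of it. The function names and the `/repo` path are hypothetical, and the `cwd` field and the output shape are assumed to follow the [hooks reference](/docs/en/hooks#pretooluse-input):

```javascript
const path = require("node:path");

// True when child is parent itself or a path under it
function isInside(child, parent) {
  const rel = path.relative(parent, child);
  if (rel === "") return true;
  return rel !== ".." && !rel.startsWith(".." + path.sep) && !path.isAbsolute(rel);
}

// Return a decision for a Grep or Glob call, or null to make no decision
function checkSearch(input) {
  const secrets = path.resolve(input.cwd, "secrets");
  // Assumption: a search with no path starts in the working directory
  const root = path.resolve(input.cwd, input.tool_input.path ?? ".");
  let decision = null;
  if (isInside(root, secrets)) decision = "deny";
  else if (isInside(secrets, root)) decision = "ask";
  if (decision === null) return null;
  return {
    hookSpecificOutput: {
      hookEventName: "PreToolUse",
      permissionDecision: decision,
      permissionDecisionReason: "This search can reach the secrets folder",
    },
  };
}

const search = { cwd: "/repo", tool_input: { pattern: "token", path: "src" } };
console.log(checkSearch(search)); // prints null
```

The sketch compares path text only. It doesn't resolve symbolic links or inspect `pattern`.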

#### Require approval for a command

To see a prompt for a specific command in auto or `bypassPermissions` mode, add an `ask` rule for it. You're prompted for the [forms of the command that the rule matches](/docs/en/permissions#bash-rule-limits). To be prompted for commands that start with `git push`, save this rule in `~/.claude/settings.json`:

```json theme={null}
{
  "permissions": {
    "ask": ["Bash(git push *)"]
  }
}
```

To test the rule, start a new session in auto mode in a repository with no remote, and ask Claude to run `git push origin main`. You see a prompt for that command.

#### Approve each piece of code first

To read and approve code before it starts, add an `ask` rule for `REPL`, the tool that runs the code. Save this rule in `~/.claude/settings.json`:

```json theme={null}
{
  "permissions": {
    "ask": ["REPL"]
  }
}
```

To test the rule, start a new session and give Claude a task. You see a prompt that doesn't include the code. To read the code before you answer, press `Ctrl+O`, expand the **Code** row, and press `Ctrl+O` again to return. From the main conversation, you don't see a [subagent](/docs/en/sub-agents)'s code in that view.

If you approve in auto mode, the code starts even when the classifier would have blocked it, and its project edits and read-only commands run without a prompt. If Claude reports that the code can't start a subagent, remove the rule.

#### Answer a permission prompt while code runs

To stop the code at a prompt for one of its tool calls, answer **No** without a comment. These results apply to prompts that aren't labeled as coming from a subagent:

* **No, or `Esc`**: the code stops, and changes from calls that already finished stay in place
* **No, with a [comment](/docs/en/permissions#add-a-comment-when-you-answer-a-permission-prompt)**: the call is refused, and the code can continue with its other calls

### Limit shell commands with the sandbox

Your [sandbox](/docs/en/sandboxing) settings apply to the shell commands that code runs. The JavaScript itself and its file, web, and MCP tool calls run [outside the sandbox](/docs/en/sandbox-reference#what-runs-outside-the-sandbox). To isolate the JavaScript and those calls too, run Claude Code in a [container or virtual machine](/docs/en/sandbox-environments).

To keep commands in the sandbox when code requests to run them unsandboxed, turn on [strict sandbox mode](/docs/en/sandbox-setup#turn-off-the-retry-with-strict-sandbox-mode). In auto mode, the classifier reviews the code that makes the request, and the command has no separate review.

### Long-running code

While code runs a long build or test, Claude either waits for it or lets it continue in the background:

* **Waiting**: Claude answers after the code finishes, and the code stops after ten minutes. In Manual and `acceptEdits` [modes](/docs/en/permission-modes#available-modes), time you spend at a tool's permission prompt doesn't count toward the ten minutes. Before v2.1.328, that time counted
* **Background**: you can keep talking to Claude, and the code can run for up to two hours

For background code, start your session in auto or `bypassPermissions` mode. If Claude still waits, check your current mode and how you started the session:

* **You're on a version before v2.1.328 and picked the session from the `claude --resume` list**: exit, [update Claude Code](/docs/en/setup#update-claude-code), then run the same `claude --resume` command with Code Mode on. To stay on your version, replace `--resume` with `--continue`. If Claude still waits after the update, start a new session in auto mode
* **You passed tool names to `--tools`**: start a new session in auto mode, with Code Mode on and without that flag
* **The session first started in auto or `bypassPermissions` mode**: press `Shift+Tab` until you're back in that mode. If that doesn't help, exit, then run `claude --continue --permission-mode auto` with Code Mode on
* **The session first started in another mode**: if [auto mode is available](/docs/en/permission-modes#eliminate-prompts-with-auto-mode) to you, exit, then run `claude --permission-mode auto` with Code Mode on to start a new session. On v2.1.331 or later, Claude can keep waiting if you resume the old session instead

### Stop code in progress

To stop code while Claude is responding or waiting for the code, press `Esc`. To stop background code after Claude finishes responding, run [`/tasks`](/docs/en/commands#all-commands) in the session, select the running task, and press `x`.

After you stop the code, check `/tasks` for [subagents](/docs/en/sub-agents), [shell commands](/docs/en/interactive-mode#background-bash-commands), and [MCP calls](/docs/en/mcp#automatic-backgrounding-of-long-tool-calls) that the code started and that are still running. To stop one, select it and press `x`.

### Check code output with a hook

To check or redact what the code returns, write a [`PostToolUse` hook](/docs/en/hooks#posttooluse) that matches `REPL`, the tool that runs the code. The same hook runs when [background code](#long-running-code) finishes and when code throws an error.

#### Read code output in the hook

In your `PostToolUse` hook, read the output from `tool_response`, which has fields such as these:

```json theme={null}
{
  "code": "(await $`cat notes.txt`.text())",
  "result": "deploy token: abc123",
  "stdout": "",
  "stderr": "",
  "toolsUsed": ["Bash"]
}
```

#### Redact code output

To hide part of the output, return a changed copy of `tool_response` as [`updatedToolOutput`](/docs/en/hooks#posttooluse-decision-control), and build the copy this way:

* **Change the text**: redact `result`, `stdout`, `stderr`, and `error`. Handle a `result` that's missing or `null`, and expect `error` only when the code failed or was stopped
* **Keep the shape**: return the `code`, `stdout`, and `stderr` fields as strings, and return the `error` field as a string or omit it. If you break this shape, Claude can get the unredacted output
* **Remove images, PDFs, and page errors**: to hide `images`, `documents`, or `imagePagesFailed`, set that field to `[]` and return the copy each time the hook runs. The `imagePagesFailed` field lists the file path and error for each PDF page that couldn't be shown
* **Remove the path to long output**: on v2.1.331 or later, omit `uncutOutputNote` from the copy. The field gives Claude a path to the uncut text

To hide the deploy token in the `notes.txt` result, print this JSON:

```json theme={null}
{
  "hookSpecificOutput": {
    "hookEventName": "PostToolUse",
    "updatedToolOutput": {
      "code": "(await $`cat notes.txt`.text())",
      "result": "deploy token: REDACTED",
      "stdout": "",
      "stderr": "",
      "toolsUsed": ["Bash"]
    }
  }
}
```
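
A hook could build that JSON with logic like this minimal sketch, which applies all four rules above. The field names come from this page. The `SECRET` pattern and the function names are hypothetical, and handling a `result` that isn't a string is a precaution:

```javascript
// Hypothetical pattern for the value to hide
const SECRET = /(deploy token: )\S+/g;

// Redact strings, including ones nested in arrays and objects; keep null as is
function redactValue(value) {
  if (typeof value === "string") return value.replace(SECRET, "$1REDACTED");
  if (Array.isArray(value)) return value.map((item) => redactValue(item));
  if (value !== null && typeof value === "object") {
    const entries = Object.entries(value).map(([k, v]) => [k, redactValue(v)]);
    return Object.fromEntries(entries);
  }
  return value;
}

function redactedOutput(response) {
  // Copy every field except the path to the uncut text
  const { uncutOutputNote, ...copy } = response;
  for (const field of ["result", "stdout", "stderr", "error"]) {
    if (field in copy) copy[field] = redactValue(copy[field]);
  }
  // error must be a string or absent
  if (typeof copy.error !== "string") delete copy.error;
  // Hide images, PDFs, and page errors on every run
  for (const field of ["images", "documents", "imagePagesFailed"]) {
    copy[field] = [];
  }
  return {
    hookSpecificOutput: { hookEventName: "PostToolUse", updatedToolOutput: copy },
  };
}

const response = {
  code: "(await $`cat notes.txt`.text())",
  result: "deploy token: abc123",
  stdout: "",
  stderr: "",
  toolsUsed: ["Bash"],
};
const { updatedToolOutput } = redactedOutput(response).hookSpecificOutput;
console.log(updatedToolOutput.result); // prints deploy token: REDACTED
```

A hook script would parse its input from stdin, pass `tool_response` to `redactedOutput`, and print the return value as JSON.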

To test the hook, create a file that contains a value your hook redacts. Then start a Code Mode session, and ask Claude to read and quote the file. Type the path without `@`, and check that Claude's reply shows your replacement text.

> [!WARNING]
>
> Don't rely on this hook to hide a value in a refused tool call's input, such as a Bash command. The `refusedCalls` field can repeat that input, and Claude reads it unchanged.

#### Redact when your hook blocks or hits an error

Return a changed copy of `tool_response` as `updatedToolOutput` even when your hook blocks or hits an error:

* **Your hook blocks**: print the [redacted copy](#redact-code-output) in the same JSON as [`"decision": "block"`](/docs/en/hooks#posttooluse-decision-control). Without the copy, Claude still reads the original output
* **Your hook hits an error**: catch the error, and print a copy with placeholder text in the fields that you redact. If the hook crashes, times out, or prints invalid JSON, Claude gets the original output
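
Both cases can be sketched as one wrapper that always returns a copy. The function names, the `redact` and `blockReason` callbacks, and the placeholder text are hypothetical. The top-level `reason` field is assumed to follow the [hooks reference](/docs/en/hooks#posttooluse-decision-control):

```javascript
const PLACEHOLDER = "[withheld: hook error]"; // hypothetical text

// Copy what is available, and replace result, stdout, stderr, and error
function placeholderCopy(response) {
  const { uncutOutputNote, ...rest } = response ?? {};
  const copy = {
    ...rest,
    code: String(rest.code ?? ""),
    result: PLACEHOLDER,
    stdout: PLACEHOLDER,
    stderr: PLACEHOLDER,
  };
  if ("error" in copy) copy.error = PLACEHOLDER;
  return copy;
}

// redact returns a changed copy; blockReason returns a string to block, or null
function hookOutput(rawInput, redact, blockReason) {
  let response;
  let updatedToolOutput;
  let reason = null;
  try {
    response = JSON.parse(rawInput).tool_response;
    updatedToolOutput = redact(response);
    reason = blockReason(response);
  } catch {
    updatedToolOutput = placeholderCopy(response);
  }
  const output = {
    hookSpecificOutput: { hookEventName: "PostToolUse", updatedToolOutput },
  };
  // A block goes in the same JSON as the redacted copy
  return reason ? { decision: "block", reason, ...output } : output;
}

const raw = JSON.stringify({
  tool_response: { code: "1", result: "abc123", stdout: "", stderr: "" },
});
const brokenRedact = () => {
  throw new Error("bug in the hook");
};
const fallback = hookOutput(raw, brokenRedact, () => null);
console.log(fallback.hookSpecificOutput.updatedToolOutput.result);
// prints [withheld: hook error]
```

The `try` block can't cover a timeout, so keep the hook fast.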

#### Move a check from a `UserPromptSubmit` hook

If you check code output in a [`UserPromptSubmit` hook](/docs/en/hooks#userpromptsubmit), move that check to your `PostToolUse` hook. On v2.1.328 or later, `UserPromptSubmit` hooks don't receive code output, even when an administrator sets them in [managed settings](/docs/en/managed-settings).

## Troubleshooting

### Code Mode doesn't start

`Code Mode (experimental) isn't available` near the top of the session means that Claude Code started without Code Mode. The reason follows on the same line, and `/status` shows it too. Find the reason in this table, make the change, and start a new session. For a reason that isn't listed, check the [requirements](#requirements).

| Reason includes | What to do |
| :- | :- |
| `it isn't open to your account in this version` or `it isn't open to your account yet` | If your version is older than v2.1.323, [update](#try-code-mode). Otherwise, check your network connection and start again. If the reason stays, try again another day |
| `Anthropic has turned it off for now` | [Update Claude Code](/docs/en/setup#update-claude-code), or start again later |
| `it only works directly with the Anthropic API` or `it only works with the Anthropic API` | If you use a cloud provider without a gateway, [update Claude Code](/docs/en/setup#update-claude-code) to v2.1.331 or later. If you use a gateway, follow the next row |
| `it isn't offered yet through a gateway or proxy` | If your administrator set up the [gateway](/docs/en/gateways), if you need the gateway, or if you use Claude for Government, [turn off Code Mode](#turn-off-code-mode) to stop seeing the line. Otherwise, remove [the gateway's settings](/docs/en/llm-gateway-connect) and key, and connect directly. You can keep `HTTPS_PROXY`. If you signed in to a Claude apps gateway, also remove [its entries from your user settings](/docs/en/claude-apps-gateway#set-the-gateway-url-in-user-settings) and run `/logout`, which removes saved MCP server logins and plugin secrets too |
| `it isn't offered yet through a gateway or proxy`, with an [Enterprise Admin Console sign-in](/docs/en/authentication#log-in-to-claude-code) | Run `/status`. If `API provider` shows a provider that the [requirements](#requirements) rule out, such as `Microsoft Foundry` or `Amazon Bedrock (Mantle)`, [turn off Code Mode](#turn-off-code-mode) to stop seeing the line. Otherwise, follow the previous row |
| `it doesn't work with an API key helper` | Remove `apiKeyHelper`, `ANTHROPIC_AUTH_TOKEN`, and any `Authorization` or `X-Api-Key` header in `ANTHROPIC_CUSTOM_HEADERS`. Then sign in or set `ANTHROPIC_API_KEY` |
| `it only works with Opus 5.5, Sonnet 5.5 and later models` | Pass the full name of a [supported model](#requirements) that your account can use, for example `--model claude-opus-5-5`, or on Microsoft Foundry the name of your deployment of one. Avoid aliases such as `sonnet`, which [select older models on some providers](/docs/en/model-config#model-aliases) |
| `it doesn't work in background jobs` | Start in the foreground, without `--remote-control`. If the reason shows in a teammate's split pane, use the [in-process display mode](/docs/en/agent-teams#choose-a-display-mode) to run teammates in Code Mode |
| `it needs settings that Claude Code downloads from Anthropic` | [Update Claude Code](/docs/en/setup#update-claude-code) to meet the [telemetry settings requirement](#requirements). To stay on your version, unset the variable that [turns off feature-flag fetching](/docs/en/env-vars#features-that-need-feature-flag-fetching), such as `DISABLE_TELEMETRY` |
| `OpenTelemetry tracing is on` | To keep [traces](/docs/en/monitoring-usage#traces-beta) on, [update Claude Code](/docs/en/setup#update-claude-code) to meet the [telemetry settings requirement](#requirements). To stay on your version, unset `CLAUDE_CODE_ENHANCED_TELEMETRY_BETA`, `ENABLE_ENHANCED_TELEMETRY_BETA`, and `ENABLE_BETA_TRACING_DETAILED` if you can work without traces |
| `OpenTelemetry is on` | To keep events and metrics on, [update Claude Code](/docs/en/setup#update-claude-code) to meet the [telemetry settings requirement](#requirements). To stay on your version, unset `CLAUDE_CODE_ENABLE_TELEMETRY` and `ENABLE_BETA_TRACING_DETAILED` if you can work without [OpenTelemetry export](/docs/en/monitoring-usage) |
| `it doesn't yet work with the plugin` | [Update Claude Code](/docs/en/setup#update-claude-code) to meet the [mods requirement](#requirements). To stay on your version, run `/plugin` and disable each plugin that the reason names. If your organization turned one on, ask your administrator to turn it off |
| `it doesn't yet work with an installed mod` | [Update Claude Code](/docs/en/setup#update-claude-code) to meet the [mods requirement](#requirements). To stay on your version, run `/plugin` and disable each mod you installed |
| `it can't be used together with agent teams yet` | To keep agent teams on, [update Claude Code](/docs/en/setup#update-claude-code) to v2.1.326 or later. To stay on your version, unset `CLAUDE_CODE_EXPERIMENTAL_AGENT_TEAMS` |
| `this launch's tool options` | Start without `--restricted`, add `REPL` to `--tools`, and remove `REPL` from `--disallowedTools` and your `deny` rules |
| `couldn't read your organization's settings or policy` | Start again. If your Enterprise Admin Console sign-in ended, run `claude auth login` and select your organization. If the reason stays and your network blocks `api.anthropic.com`, ask your administrator to allow that host. If you use a cloud provider and not that sign-in, you can instead unset `ANTHROPIC_API_KEY` and run `claude auth logout`, which also removes saved MCP server logins and plugin secrets |
| `couldn't save your answer` | Make `~/.claude.json` writable |
| `your organization's settings don't allow it` | Ask your administrator about the [managed setting](#block-code-mode-for-your-organization) |
| `it isn't offered yet to organizations under HIPAA` | [Turn off Code Mode](#turn-off-code-mode) to stop seeing the line |

If you see no line about Code Mode, run `claude --version`. If your version is older than v2.1.323, update. Then check that `CLAUDE_CODE_EXPERIMENTAL_CODE_MODE` is `1` in your shell or user settings, and remove any `0` from those and from any `--settings` file.

### Permission prompt with a countdown

In auto mode, if you approve code yourself after [repeated classifier blocks](/docs/en/permission-modes#when-auto-mode-falls-back), you can be asked about tool calls in that code and in earlier code that's still running. You can also be asked about those calls in auto mode when you approved the code because of an [`ask` rule](#approve-each-piece-of-code-first) or a `PreToolUse` hook on `REPL`.

With no IDE connected, the prompt can show a countdown:

```text theme={null}
Claude Code will automatically block this request in 1:59, to avoid holding up an unattended session
```

Answer before the countdown ends. Otherwise that call is refused, and later calls that would show a countdown are refused without a prompt. To see the prompts again, send Claude a message.

Before v2.1.327, you could also be asked about the remaining calls in running code after Claude started new code, even if the classifier allowed the new code. To see fewer of these prompts, [update Claude Code](/docs/en/setup#update-claude-code) to v2.1.327 or later.

### Tool call refused by a hook

If Claude reports a refused call, ask it for the error text. These errors mean your [`PreToolUse` hook](/docs/en/hooks#pretooluse) gave no decision:

* **`the hook did not finish`**: your hook timed out, or your agent hook ended without a decision. Raise the hook's [`timeout`](/docs/en/hooks#common-fields), or set [`"onFailure": "continue"`](#tool-call-ran-after-a-hook-failed) on a `command` or `http` hook. If an agent hook still gives this error, move the check to a `command` hook. After Claude runs code, you can see this error on calls outside code too
* **`the hook failed`**: your hook failed on a call from code, for example because it couldn't start. Find the failure in the [debug log](/docs/en/hooks#debug-hooks) and fix it. You see this error on versions before v2.1.329. On later versions, you can see it after you turn off [feature-flag fetching](/docs/en/env-vars#features-that-need-feature-flag-fetching) during a session

### Tool call ran after a hook failed

To stop a call from code when its `PreToolUse` hook fails, use a `command` or `http` hook and set [`"onFailure": "block"`](/docs/en/hooks#block-the-action-when-a-hook-fails). If several settings files have that hook, give it the same `onFailure` value in each.

On v2.1.329 or later, the call has these outcomes with `command` and `http` hooks:

| `onFailure` | Hook times out | Hook fails another way, such as a missing script |
| :- | :- | :- |
| Not set | Refused | Goes on to permission checks, [with rare exceptions](#tool-call-refused-by-a-hook) |
| `"block"` | Refused | Refused |
| `"continue"` | Goes on to permission checks | Goes on to permission checks |
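
To find a hook whose `onFailure` value differs between settings files, you could compare the parsed files, as in this sketch. It uses the `hooks.PreToolUse` nesting from the [hooks reference](/docs/en/hooks), with `onFailure` next to `type`, and it groups hooks by their `command` and `args`, or by their `url`. The function names, file labels, and `./check.sh` are hypothetical:

```javascript
// Return each command or http hook whose onFailure value differs across files
function onFailureConflicts(settingsByFile) {
  const seen = new Map(); // command with args, or URL -> { file label: onFailure value }
  for (const [file, settings] of Object.entries(settingsByFile)) {
    for (const group of settings.hooks?.PreToolUse ?? []) {
      for (const hook of group.hooks ?? []) {
        if (hook.type !== "command" && hook.type !== "http") continue;
        // Group by the command with its args, or by the URL
        const key =
          hook.type === "http" ? hook.url : [hook.command, ...(hook.args ?? [])].join(" ");
        if (!seen.has(key)) seen.set(key, {});
        seen.get(key)[file] = hook.onFailure ?? "not set";
      }
    }
  }
  return [...seen]
    .filter(([, values]) => new Set(Object.values(values)).size > 1)
    .map(([hook, values]) => ({ hook, values }));
}

// Build hypothetical settings that hold one command hook
const settingsWith = (extra) => ({
  hooks: {
    PreToolUse: [
      { matcher: "Bash", hooks: [{ type: "command", command: "./check.sh", ...extra }] },
    ],
  },
});

const conflicts = onFailureConflicts({
  user: settingsWith({ onFailure: "block" }),
  project: settingsWith({}),
});
console.log(JSON.stringify(conflicts));
// prints [{"hook":"./check.sh","values":{"user":"block","project":"not set"}}]
```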

### Code output withheld by a hook

If you expected output from code and see `UserPromptSubmit operation blocked by hook` in Claude's reply, your [`UserPromptSubmit`](/docs/en/hooks#userpromptsubmit) hook received the output as a prompt and blocked it. If Claude reports only the hook's reason, ask it to quote the message it received.

On v2.1.328 or later, `UserPromptSubmit` hooks don't receive code output. To let the output through on an earlier version, update Claude Code or change the hook:

* **Update**: if you rely on the hook to check code output, first [move the check to a `PostToolUse` hook](#check-code-output-with-a-hook). Then [update Claude Code](/docs/en/setup#update-claude-code) to v2.1.328 or later
* **Stay on your version**: change the hook so that it doesn't block when `source` in its input is `poll_event`
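
For the second option, the change can be as small as an early return, as in this sketch. The `source` check comes from the item above. The token pattern and `checkPrompt` are hypothetical, and the `prompt` field and the output shape are assumed to follow the [hooks reference](/docs/en/hooks#userpromptsubmit):

```javascript
// Return a block decision, or null to let the input through (assumed output shape)
function checkPrompt(input) {
  // Code output arrives with this source on versions before v2.1.328
  if (input.source === "poll_event") return null;
  // Hypothetical check that stands in for your existing rule
  if (/deploy token: \S+/.test(input.prompt ?? "")) {
    return { decision: "block", reason: "The prompt contains a token" };
  }
  return null;
}

const text = "deploy token: abc123";
console.log(checkPrompt({ prompt: text }).decision); // prints block
console.log(checkPrompt({ prompt: text, source: "poll_event" })); // prints null
```

With this change, the hook no longer checks code output, so use a [`PostToolUse` hook](#check-code-output-with-a-hook) if you still need that check.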

## Related resources

* [Permission modes](/docs/en/permission-modes): compare auto mode with the modes that prompt you
* [Hooks reference](/docs/en/hooks): write `PreToolUse` and `PostToolUse` hooks
* [Managed settings](/docs/en/managed-settings): apply one configuration across an organization