# Commands
Source: https://code.claude.com/docs/en/commands

Reference for commands available in Claude Code, including built-in commands and bundled skills.

Commands control Claude Code from inside a session. They provide a quick way to switch models, manage permissions, clear context, run a workflow, and more.

Type `/` to see the commands available to you, or type `/` followed by letters to filter. [How the command menu matches what you type](#how-the-command-menu-matches-what-you-type) covers highlighting, typos, and the few commands Claude Code hides from the menu until you type their full name.

A command is only recognized at the start of your message. Text that follows the command name becomes its arguments. At the terminal prompt, you can start one message with several [skills](/docs/en/skills#stack-several-skills-in-one-message): typing `/skill-a /skill-b do XYZ` loads both skills and passes the trailing text to each as arguments. Up to six skills can be chained.
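
These parsing rules can be sketched in a few lines of Python. This is a rough model, not Claude Code's parser: `parse_message` is a hypothetical helper, and it leaves out the six-skill limit.

```python
def parse_message(message: str, skills: set[str]) -> tuple[list[str], str]:
    """Hypothetical helper: split a message into command names and arguments."""
    names: list[str] = []
    rest = message
    # A command counts only at the start, so a later slash is ordinary text.
    while rest.startswith("/"):
        token, _, tail = rest.partition(" ")
        name = token[1:]
        if names and name not in skills:
            break  # the trailing text after the skills is their arguments
        names.append(name)
        rest = tail.lstrip()
        if name not in skills:
            break  # text after the command name becomes its arguments
    return names, rest


print(parse_message("/skill-a /skill-b do XYZ", {"skill-a", "skill-b"}))
# (['skill-a', 'skill-b'], 'do XYZ')
```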

If you send a command while Claude is responding, Claude Code queues it and runs it after the current turn finishes. Claude Code runs some commands immediately without interrupting the response, such as `/status`, `/tasks`, and `/usage`. In [fullscreen rendering](/docs/en/fullscreen), Claude Code also opens dialog commands such as `/theme` and `/help` immediately. Before v2.1.234, Claude Code queued those dialogs until the turn finished.
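
A minimal sketch of that mid-turn decision follows. `mid_turn_handling` is a hypothetical name, and the two sets hold only the example commands named here, so they are not complete lists.

```python
# Example commands only; the real lists are longer.
IMMEDIATE = {"/status", "/tasks", "/usage"}
DIALOGS = {"/theme", "/help"}


def mid_turn_handling(
    command: str, fullscreen: bool, version: tuple[int, int, int]
) -> str:
    """Hypothetical helper: what happens to a command sent during a response."""
    if command in IMMEDIATE:
        return "run now"
    # Dialogs open right away only in fullscreen rendering on v2.1.234 or later.
    if command in DIALOGS and fullscreen and version >= (2, 1, 234):
        return "run now"
    return "queue"  # default: wait for the current turn to finish


print(mid_turn_handling("/theme", True, (2, 1, 233)))  # queue
```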

## Commands across a typical workflow

Most commands are useful at a specific point in a session, from setting up a project to shipping a change.

### First session in a repo

In your first session in a repository, run `/init` to generate a starter `CLAUDE.md`, then `/memory` to refine it, unless the repository already has an [`AGENTS.md`](/docs/en/memory#agents-md). Use `/mcp` to set up any servers the project needs, ask Claude to create any [subagents](/docs/en/sub-agents) you want, and run `/permissions` to set your approval rules.
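
One way to read that setup order is as a short checklist that depends on the files in the repository root. `first_session_steps` is a hypothetical helper, and it assumes `AGENTS.md` sits at the root. Creating subagents is left out because you ask Claude for it rather than run a command.

```python
def first_session_steps(root_files: set[str]) -> list[str]:
    """Hypothetical helper: list setup commands for a first session."""
    steps: list[str] = []
    # Assumption: AGENTS.md lives at the repository root.
    if "AGENTS.md" not in root_files:
        steps += ["/init", "/memory"]  # generate CLAUDE.md, then refine it
    steps += ["/mcp", "/permissions"]  # servers, then approval rules
    return steps


print(first_session_steps({"README.md", "AGENTS.md"}))  # ['/mcp', '/permissions']
```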

### During a task

Before a large change, run `/plan` to have Claude write a plan. `/model` switches which model you're using, and `/effort` sets how much reasoning it applies. When the conversation gets long, `/context` shows what's filling the context window and `/compact` summarizes the conversation to free space. Use `/btw` for a side question that shouldn't add to the conversation history.
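
The difference between a normal prompt, `/btw`, and `/compact` comes down to what each does to the history. This toy model is a sketch: the `Conversation` class is hypothetical, and the placeholder answer and summarizer stand in for calls to the model.

```python
from dataclasses import dataclass, field
from typing import Callable


@dataclass
class Conversation:
    """Hypothetical model of a session's history."""

    history: list[str] = field(default_factory=list)

    def ask(self, prompt: str) -> None:
        # A normal prompt grows the history.
        self.history.append(prompt)

    def btw(self, question: str) -> str:
        # A side question can read the history but leaves it unchanged.
        return f"placeholder answer to {question!r} ({len(self.history)} turns seen)"

    def compact(self, summarize: Callable[[list[str]], str]) -> None:
        # Free up context by summarizing the conversation so far.
        self.history = [summarize(self.history)]


chat = Conversation()
chat.ask("add tests")
chat.ask("fix the lint errors")
chat.btw("which file did we edit?")
chat.compact(lambda turns: f"summary of {len(turns)} turns")
print(chat.history)  # ['summary of 2 turns']
```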

### Run work in parallel

Claude delegates side tasks to [subagents](/docs/en/sub-agents), and `/tasks` lists the current session's background work, including subagents that have finished. `/background` detaches the whole session so it keeps running as a [background agent](/docs/en/agent-view), which frees your terminal. For a large change that spans the codebase, `/batch` decomposes the work into independent units and runs each in its own [worktree](/docs/en/worktrees). See [Run agents in parallel](/docs/en/agents) for how these approaches relate.
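
To picture the isolation `/batch` relies on, the sketch below builds one plain `git worktree add` command per unit. It doesn't reproduce what `/batch` runs: `worktree_commands`, the branch prefix, and the directory names are hypothetical. The 5 to 30 range comes from the `/batch` entry in the command table.

```python
def worktree_commands(units: list[str]) -> list[list[str]]:
    """Hypothetical helper: one isolated checkout per unit of work."""
    if not 5 <= len(units) <= 30:
        raise ValueError("expected 5 to 30 independent units")
    # -b creates a new branch; the naming scheme here is an assumption.
    return [
        ["git", "worktree", "add", "-b", f"batch/{unit}", f"../wt-{unit}"]
        for unit in units
    ]


commands = worktree_commands(["api", "cli", "db", "ui", "utils"])
print(" ".join(commands[0]))  # git worktree add -b batch/api ../wt-api
```

Because each unit gets its own directory and branch, parallel edits don't overwrite each other's working files.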

### Before you ship

Before you ship, run `/diff` to see what changed. `/code-review` checks the current diff for correctness bugs and can apply the findings with `--fix`; to review a pull request instead, pass its number, as in `/code-review high 1234`. `/review` is an alias for `/code-review`. `/code-review ultra` runs a multi-agent review in the cloud. `/security-review` checks the diff for security vulnerabilities.
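
The pieces of a review command combine as level, flags, then target. As a minimal sketch, the hypothetical `review_command` helper below assembles the text you would type, assuming the argument order shown in the `/code-review` table entry and covering only the `--fix` flag.

```python
LEVELS = {"low", "medium", "high", "xhigh", "max", "ultra"}


def review_command(level: str = "", fix: bool = False, target: str = "") -> str:
    """Hypothetical helper: build a /code-review command line."""
    if level and level not in LEVELS:
        raise ValueError(f"unknown level: {level}")
    parts = ["/code-review"]
    if level:
        parts.append(level)
    if fix:
        parts.append("--fix")  # have Claude apply the findings
    if target:
        parts.append(target)  # PR number, branch, or path; omit for the current diff
    return " ".join(parts)


print(review_command("high", target="1234"))  # /code-review high 1234
```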

### Between sessions

To start fresh on a new task while keeping project memory, run `/clear`. `/resume` returns to an earlier conversation, `/branch` branches the current one to try a different direction, and `/fork` copies it into a new [background session](/docs/en/agent-view). `/teleport` pulls a cloud session into this terminal, and `/remote-control` lets you continue this local session from another device.
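
`/branch` and `/fork` both copy the conversation; they differ in which copy you end up in. The toy model below is one way to picture this. The `Sessions` class and the session names are hypothetical and don't reflect how Claude Code stores conversations.

```python
class Sessions:
    """Hypothetical model of saved conversations and the active one."""

    def __init__(self) -> None:
        self.saved: dict[str, list[str]] = {"main": []}
        self.active = "main"
        self.background: set[str] = set()

    def branch(self, name: str) -> None:
        # Copy the conversation and switch into the copy.
        self.saved[name] = list(self.saved[self.active])
        self.active = name

    def fork(self, name: str) -> None:
        # Copy the conversation into a background session and stay here.
        self.saved[name] = list(self.saved[self.active])
        self.background.add(name)

    def clear(self, name: str) -> None:
        # Label the previous conversation with the name, then start empty.
        self.saved[name] = self.saved.pop(self.active)
        self.active = f"session-{len(self.saved)}"
        self.saved[self.active] = []

    def resume(self, name: str) -> None:
        # Return to an earlier conversation.
        self.active = name


sessions = Sessions()
sessions.saved["main"].append("plan the refactor")
sessions.fork("copy")
sessions.branch("experiment")
print(sessions.active)  # experiment
sessions.resume("main")
```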

### When something is wrong

When something goes wrong in a session, `/rewind` rolls code and conversation back to a checkpoint. `/doctor` runs a setup checkup that diagnoses installation and configuration issues and can fix them, `/debug` diagnoses runtime issues, and `/feedback` reports a bug with session context attached.
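
A checkpoint can be thought of as a paired snapshot of files and conversation. This sketch shows the idea with in-memory copies; `Checkpoints` and its methods are hypothetical.

```python
import copy


class Checkpoints:
    """Hypothetical model: snapshot code and conversation together."""

    def __init__(self) -> None:
        self.files: dict[str, str] = {}
        self.history: list[str] = []
        self._snapshots: list[tuple[dict[str, str], list[str]]] = []

    def save(self) -> int:
        # Deep-copy so later edits don't alter the snapshot.
        self._snapshots.append(copy.deepcopy((self.files, self.history)))
        return len(self._snapshots) - 1

    def rewind(self, index: int) -> None:
        # Restore both parts.
        self.files, self.history = copy.deepcopy(self._snapshots[index])


state = Checkpoints()
state.files["app.py"] = "v1"
good = state.save()
state.files["app.py"] = "broken"
state.history.append("rewrite app.py")
state.rewind(good)
print(state.files, state.history)  # {'app.py': 'v1'} []
```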

## All commands

The table below lists all the commands included in Claude Code. Most are built-in commands whose behavior is coded into the CLI. Two kinds of entries are marked:

* **[Skill](/docs/en/skills#bundled-skills)**: a bundled skill. It works like skills you write yourself: a prompt handed to Claude.
* **[Workflow](/docs/en/workflows#bundled-workflows)**: a bundled [dynamic workflow](/docs/en/workflows) that fans work out across many subagents and runs in the background.

To add your own commands, see [skills](/docs/en/skills).

In the table below, `<arg>` indicates a required argument and `[arg]` indicates an optional one.
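
Brackets can nest, as in `/doctor [prompt-audit [path]]`, and the outermost bracket decides whether a group is required. A minimal sketch of that reading, using a hypothetical `split_usage` helper that assumes balanced brackets:

```python
def split_usage(usage: str) -> tuple[str, list[str], list[str]]:
    """Hypothetical helper: return (command, required, optional) groups."""
    name, _, spec = usage.partition(" ")
    required: list[str] = []
    optional: list[str] = []
    depth = start = 0
    for i, char in enumerate(spec):
        if char in "<[":
            if depth == 0:
                start = i  # remember where the outermost group opens
            depth += 1
        elif char in ">]":
            depth -= 1
            if depth == 0:
                group = required if spec[start] == "<" else optional
                group.append(spec[start + 1:i])
    return name, required, optional


print(split_usage("/add-dir <path>"))  # ('/add-dir', ['path'], [])
```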

> [!NOTE]
>
> Not every command appears for every user. Availability depends on your platform, plan, and environment. For example, `/upgrade` doesn't show on Enterprise plans.
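
Many entries also list a minimum version. If you check those requirements in a script, compare versions numerically: as strings, `2.1.91` sorts after `2.1.221`. This sketch uses hypothetical helper names and assumes plain dotted version numbers with an optional `v` prefix.

```python
def parse_version(text: str) -> tuple[int, ...]:
    """Hypothetical helper: turn 'v2.1.221' into (2, 1, 221)."""
    # Assumption: no pre-release or build suffix on the version string.
    return tuple(int(part) for part in text.lstrip("v").split("."))


def meets_minimum(installed: str, minimum: str) -> bool:
    """Hypothetical helper: True when installed is minimum or later."""
    return parse_version(installed) >= parse_version(minimum)


print("2.1.91" >= "2.1.221")  # True, which is the wrong answer
print(meets_minimum("v2.1.91", "v2.1.221"))  # False
```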

| Command | Purpose |
| :- | :- |
| `/access` | Open a read-only list of the verification programs your account is in, such as the [Cyber Verification Program](https://support.claude.com/en/articles/14604842-cyber-verification-program). Requires a Claude subscription and Claude Code v2.1.334 or later |
| `/add-dir <path>` | Add a working directory for file access. Type a partial path to see matching directory suggestions; press `Tab` to accept one. Most `.claude/` configuration [isn't discovered](/docs/en/permissions#additional-directories-grant-file-access-not-configuration) from the added directory. You can't add most [network paths](/docs/en/errors#working-directory-is-a-network-path), such as `\\server\share`. After a successful add, your [`DirectoryAdded` hooks](/docs/en/hooks#directoryadded) run. If you run `/add-dir` while Claude is responding, Claude's next tool call can access the directory once you confirm the add |
| `/advisor [model\|off]` | Enable or disable the [advisor tool](/docs/en/advisor), which consults a second model for guidance at key moments during a task. The advisor is deprecated and turns off starting in January 2027. Accepts `fable`, `opus`, `sonnet`, or a full model ID. `fable` requires [Fable access](/docs/en/advisor#choose-an-advisor-model) |
| `/agents` | Print a reminder to ask Claude to create or manage [subagents](/docs/en/sub-agents), or to edit `.claude/agents/` or `~/.claude/agents/` directly. On v2.1.197 and earlier, opens an interactive interface for creating and managing subagent configurations |
| `/artifact-capabilities` | **[Skill](/docs/en/skills#bundled-skills).** Load the reference for the runtime capabilities a published [artifact](/docs/en/artifacts) can use, such as [calling your connectors](/docs/en/artifacts#pull-live-data-with-mcp-connectors) or [offering a file download](/docs/en/artifacts#offer-a-file-download), including which ones your account has. Offered in some sessions that have [artifacts](/docs/en/artifacts#availability) |
| `/artifact-diagramming` | **[Skill](/docs/en/skills#bundled-skills).** Load diagramming guidance for Claude to follow in [artifacts](/docs/en/artifacts): when a diagram helps, what to draw, and how to write inline SVG that stays legible in light and dark themes. Offered in some sessions that have [artifacts](/docs/en/artifacts#availability). Requires Claude Code v2.1.221 or later |
| `/artifacts` | List the [artifacts](/docs/en/artifacts#find-an-artifact-again) you own or that are shared with you, then attach one to the session, open it in your browser, or copy its link. Available where [artifacts](/docs/en/artifacts#availability) are |
| `/auto-mode-setup` | [Draft `autoMode.environment` entries](/docs/en/auto-mode-config#generate-environment-entries) from your project and recent sessions, then review the draft and save it to your user settings. On a Pro, Max, Ultra, or Team plan, requires Claude Code v2.1.228 or later, or v2.1.233 or later on native Windows. On an Enterprise plan or with a Claude Console API key, requires v2.1.283 or later. If the command is missing, see [`/auto-mode-setup` returns "Unknown command"](/docs/en/auto-mode-config#auto-mode-setup-returns-unknown-command) |
| `/autocompact [auto\|<tokens>]` | Set the auto-compact window: how full the context window gets before Claude Code compacts automatically. Pass a size such as `500k`, or `auto` to return to the window tuned for your model. Claude Code saves the value to user settings and applies it to the current session. See [Set the auto-compact window](/docs/en/model-config#set-the-auto-compact-window) for accepted values and what overrides it. Without an argument, opens a dialog that shows the current window. Requires Claude Code v2.1.221 or later |
| `/autofix-pr [prompt]` | Spawn a [cloud session](/docs/en/claude-code-on-the-web#auto-fix-pull-requests) that watches the current branch's PR and pushes fixes when CI fails or reviewers leave comments. Detects the open PR from your checked-out branch with `gh pr view`; to watch a different PR, check out its branch first. By default the cloud session is told to fix every CI failure and review comment; pass a prompt to give it different instructions, for example `/autofix-pr only fix lint and type errors`. Requires the `gh` CLI and access to [cloud sessions](/docs/en/claude-code-on-the-web) |
| `/background [prompt]` | Detach the current session to run as a [background agent](/docs/en/agent-view) and free this terminal. Pass a prompt to send one more instruction before detaching. Monitor the session with `claude agents`. To copy the conversation into a new background session while this one keeps running, use `/fork`. While a `/ship` or `/steward` watch is on, see [Messages during a watch](/docs/en/ship-command-troubleshooting#messages-during-a-watch). Alias: `/bg` |
| `/batch <instruction>` | **[Skill](/docs/en/skills#bundled-skills).** Orchestrate large-scale changes across a codebase in parallel. Researches the codebase, decomposes the work into 5 to 30 independent units, and presents a plan. Once approved, spawns one [background subagent](/docs/en/sub-agents#run-subagents-in-foreground-or-background) per unit in an isolated [worktree](/docs/en/worktrees). Each subagent implements its unit, runs tests, and opens a PR or reports what happened. Requires a git repository or a [`WorktreeCreate` hook](/docs/en/worktrees#non-git-version-control) that creates the worktrees. Outside a git repository, `/batch` requires Claude Code v2.1.281 or later. Example: `/batch migrate src/ from JavaScript to TypeScript` |
| `/big-bets [area or idea]` | Start a cloud session to find the [work that could make or save you the most money](/docs/en/claude-code-on-the-web#big-bets). Rolling out gradually, so check whether your `/` menu lists it. Requires Claude Code v2.1.354 or later |
| `/branch [name]` | Create a branch of the current conversation at this point, so you can try a different direction without losing the conversation as it stands. Switches you into the branch and preserves the original, which you can return to with `/resume`. To run a copy as a separate [background session](/docs/en/agent-view) instead of switching into it, use `/fork`; to hand a side task to a [subagent](/docs/en/sub-agents) that reports back into this conversation, use `/subtask` |
| `/btw [question]` | Ask a [side question](/docs/en/interactive-mode#side-questions-with-%2Fbtw) about the current session without adding to the conversation |
| `/buddy` | Removed. Through January 3, 2027 UTC, hatched a virtual pet that sat beside the message box |
| `/bug [report]` | Report a bug or share your conversation. You choose how much session history to include and confirm on a consent screen before anything is sent. When you're signed in to Anthropic on a first-party connection, the report goes to Anthropic. On a third-party provider, or without Anthropic credentials, Claude Code writes the report to a [local archive under `~/.claude/feedback-bundles/`](/docs/en/data-usage#telemetry-services) that you forward yourself. In the [VS Code extension](/docs/en/vs-code#use-the-prompt-box), `/bug` opens the extension's own feedback dialog instead, which requires Claude Code v2.1.229 or later. When you run `/bug` while Claude is responding, Claude Code opens the dialog immediately. Before v2.1.232, Claude Code queued the command until the turn finished. Alias: `/share`. Before v2.1.212, `/bug` and `/share` were aliases of `/feedback` |
| `/cd <path>` | Move this session to a new working directory, keeping the conversation. Type a partial path to see matching directory suggestions; press `Tab` to accept one. For what Claude Code applies from the new directory as soon as you move, and how `/cd` differs from `/add-dir`, see [Move the session to another directory](/docs/en/permissions#move-the-session-to-another-directory) |
| `/changelog` | Browse and search the release notes for each version. Requires Claude Code v2.1.345 or later. Alias: `/release-notes` |
| `/chrome` | Configure [Claude in Chrome](/docs/en/chrome) settings |
| `/claude-api [migrate\|upgrade\|api-version\|managed-agents-onboard\|managed-agents-secure\|prompt-audit\|harness-audit\|cost-optimize\|latency-optimize\|build-eval\|hillclimb\|preserved-thinking-migration]` | **[Skill](/docs/en/skills#bundled-skills).** Load [Claude API](https://platform.claude.com/docs/en/api/overview) and [Managed Agents](https://platform.claude.com/docs/en/managed-agents/overview) reference material for your project's language. For what each subcommand does and the version it requires, see [Work on Claude API projects](/docs/en/skills#work-on-claude-api-projects) |
| `/claude-approvals [what to change or explain]` | **[Skill](/docs/en/skills#bundled-skills).** Edit, explain, or tune a [Claude Approvals](/docs/en/approvals) policy file or classifier. Requires Claude Code v2.1.331 or later and [feature-flag fetching](/docs/en/env-vars#features-that-need-feature-flag-fetching) |
| `/claude-in-chrome [task]` | **[Skill](/docs/en/skills#bundled-skills).** Have Claude carry out a task in your browser, such as testing a page, filling a form, or reading console logs, through [Claude in Chrome](/docs/en/chrome). Available when Chrome integration is enabled for the session, for example with `claude --chrome`, or when Claude Code can offer to [install the extension](/docs/en/chrome#install-the-extension-when-claude-asks) |
| `/clear [name]` | Start a new conversation with empty context. Pass a name to label the previous conversation in the `/resume` picker. To free up context while continuing the same conversation, use `/compact` instead. Resume the previous conversation with `/resume`, or, in the same Claude Code process, restore it from [the rewind menu's previous-session entry](/docs/en/checkpointing#rewind-past-a-cleared-conversation). Aliases: `/reset`, `/new` |
| `/code-review [low\|medium\|high\|xhigh\|max\|ultra] [--fix] [--comment] [--include-nits] [--include-pre-existing] [--max-findings n\|all\|default] [pr#\|branch\|path]` | **[Skill](/docs/en/skills#bundled-skills).** Review the current diff, or a PR number, branch, or path you pass, for correctness bugs. Pass `--fix` to have Claude apply the findings, `--comment` to post them on the GitHub PR or GitLab merge request, or `ultra` to run a deep [cloud review](/docs/en/ultrareview). See [Review locally with `/code-review`](/docs/en/code-review-local) for the effort levels, the `--post` flag, version requirements, targeting, and how it relates to `/simplify`. Alias: `/review` |
| `/color [color\|default]` | Set the prompt bar color for the current session. Available colors: `red`, `blue`, `green`, `yellow`, `purple`, `orange`, `pink`, `cyan`. Use `default` to reset, or run with no argument to pick a random color. When [Remote Control](/docs/en/remote-control) is connected, the color syncs to claude.ai/code. Also available in non-interactive mode (`-p`) |
| `/compact [instructions]` | Free up context by summarizing the conversation so far. Optionally pass focus instructions for the summary. See [how compaction handles rules, skills, and memory files](/docs/en/context-window#what-survives-compaction) |
| `/config [key=value ...]` | Open the [Settings](/docs/en/settings) interface to adjust preferences. Pass `key=value` pairs to set a setting directly, for example `/config verbose=true`, `/config theme=dark`, or `/config model=sonnet`. That form also works in non-interactive mode (`-p`) and from the Claude mobile app via [Remote Control](/docs/en/remote-control). It can't turn on a setting that needs your confirmation in the panel, such as [`autoContinueAtUsageLimit`](/docs/en/interactive-mode#turn-automatic-continue-off). Run `/config --help` to list the keys it accepts. Alias: `/settings` |
| `/context [all]` | Visualize current context usage as a colored grid. Shows optimization suggestions for context-heavy tools and memory bloat, along with capacity warnings. When the conversation exceeds the context window, the output includes a [warning](/docs/en/errors#context-exceeds-the-token-limit) showing how far over the limit you are and which command frees space. In [fullscreen mode](/docs/en/fullscreen), `/context` collapses the per-item breakdown to keep the grid visible. Pass `all` to expand it |
| `/copy [N]` | Copy the last assistant response to the clipboard. Pass a number `N` to copy the Nth-latest response: `/copy 2` copies the second-to-last. When code blocks or blockquotes are present, shows an interactive picker to select individual blocks or the full response. Press `w` in the picker to write the selection to a file instead of the clipboard, which is useful over SSH |
| `/cost` | Alias for `/usage` |
| `/dataviz [request]` | **[Skill](/docs/en/skills#bundled-skills).** Load design guidance for charts, graphs, and dashboards. Claude picks the chart form for the data, assigns color by role, validates the palette for colorblind safety and contrast with a bundled script, and applies mark, interaction, and accessibility rules. Uses a brand-neutral placeholder palette that you replace with your own |
| `/debug [description]` | **[Skill](/docs/en/skills#bundled-skills).** Enable debug logging for the current session and troubleshoot issues by reading the session debug log. Debug logging is off by default unless you started with `claude --debug`, so running `/debug` mid-session starts capturing logs from that point forward. Optionally describe the issue to focus the analysis |
| `/deep-research <question>` | **[Workflow](/docs/en/workflows#bundled-workflows).** Fan out web searches on a question, fetch and cross-check sources, and synthesize a cited report |
| `/design [brief]` | **[Skill](/docs/en/skills#bundled-skills).** Draft UI mockups, screen flows, landing pages, or posters as artboards on one canvas, published as a Claude Design [artifact](/docs/en/artifacts#draft-a-design-canvas), for example `/design a settings screen for a mobile banking app`. Requires Claude Code v2.1.265 or later, a session where [artifacts are available](/docs/en/artifacts#availability), and an account where the [Design template is available](/docs/en/artifacts#start-from-a-slides-design-or-docs-template). Claude Desktop on a [third-party provider](/docs/en/third-party-integrations) has [separate requirements](https://claude.com/docs/third-party/claude-desktop/design-and-slides) |
| `/design consent`, `/design revoke`, `/design-login` | Removed in v2.1.349, because standalone Claude Design at claude.ai/design has closed. [`/design-sync`](/docs/en/artifacts#move-a-design-system-from-standalone-claude-design) no longer needs them. On earlier versions, run `/design-login` if `/design-sync` asks for it |
| `/design-sync [hint]` | **[Skill](/docs/en/skills#bundled-skills).** Publish your repo's React design system to claude.ai as a [Design System artifact](/docs/en/artifacts#sync-a-design-system-from-your-repository). Optionally name the design system, for example `/design-sync Acme DS`. Publishing an artifact requires Claude Code v2.1.329 or later and a session that [meets the requirements](/docs/en/artifacts#design-sync-requirements). Otherwise, the sync stops. The command is unavailable on [third-party providers](/docs/en/third-party-integrations) and through a [Claude apps gateway](/docs/en/claude-apps-gateway#availability-and-limitations) |
| `/desktop` | Continue the current session in the Claude Code Desktop app. See the [`/desktop` requirements](/docs/en/desktop#coming-from-the-cli) for supported platforms, sign-ins, and their minimum versions. Alias: `/app` |
| `/diff` | Review the changes in your working tree, including the edits Claude has made so far. See [Review changes with /diff](/docs/en/interactive-mode#review-changes-with-%2Fdiff) |
| `/doctor [prompt-audit [path]]` | **[Skill](/docs/en/skills#bundled-skills).** Run a setup checkup that diagnoses installation, settings, extension, and `CLAUDE.md` problems and proposes fixes that Claude applies after you confirm. For what the checkup covers, or to audit your instructions with `prompt-audit` instead, see [Check your setup with `/doctor`](/docs/en/skills#check-your-setup-with-/doctor). The `prompt-audit` subcommand requires Claude Code v2.1.283 or later. Alias: `/checkup` |
| `/effort [level\|auto\|status\|ultracode [on\|off]]` | Set the [effort level](/docs/en/model-config#adjust-effort-level): `low` to `xhigh`, `max`, or `auto`; `status` prints the current level. `ultracode` or `ultracode on` turns [ultracode](/docs/en/workflows#let-claude-decide-with-ultracode) on for the session, and `ultracode off` turns it off; the [`ultracode`](/docs/en/settings-reference#ultracode) settings key persists across sessions. `max` is session-only. The `on` and `off` arguments require Claude Code v2.1.284 or later. If you run `/effort` while Claude is working, see [when the new level starts](/docs/en/model-config#when-a-new-effort-level-starts). Works in non-interactive mode (`-p`) on v2.1.205 or later |
| `/eval-builder [question]` | **[Skill](/docs/en/skills#bundled-skills).** [Test `/code-review`](/docs/en/eval-builder) on your repository's past bugs and tune `REVIEW.md` from the results, or [test a Claude Approvals custom classifier](/docs/en/eval-builder#test-a-claude-approvals-classifier). Requires a Claude subscription sign-in, Claude Code v2.1.346 or later, and [feature-flag fetching](/docs/en/env-vars#features-that-need-feature-flag-fetching) |
| `/exit` | Exit the CLI. In an attached [background session](/docs/en/agent-view#attach-to-a-session), this detaches and the session keeps running. Alias: `/quit` |
| `/export [filename]` | Export the current conversation as plain text. With a filename, writes directly to that file; on v2.1.327 or later, refuses if the file already exists. Without a filename, opens a dialog to copy to the clipboard or save to a file |
| `/fast [on\|off]` | Toggle [fast mode](/docs/en/fast-mode) on or off, including [while Claude is working](/docs/en/fast-mode#toggle-fast-mode-while-claude-is-working). Availability in non-interactive mode with `-p` is limited; see [Toggle fast mode](/docs/en/fast-mode#toggle-fast-mode) |
| `/feedback [report]` | Send product feedback about Claude Code. Opens the same dialog as [`/bug`](#all-commands), with the same consent step, sending rules, and mid-turn behavior. For feedback drafts that Claude saved earlier, see [SendFeedback tool behavior](/docs/en/tools-reference#sendfeedback-tool-behavior) |
| `/fewer-permission-prompts` | **[Skill](/docs/en/skills#bundled-skills).** Scan your transcripts for common read-only Bash and MCP tool calls, then add a prioritized allowlist to project `.claude/settings.json` to reduce permission prompts |
| `/focus` | Toggle the focus view, which shows only your last prompt, a one-line tool-call summary with edit diffstats, and the final response. In the terminal, `/focus` requires [fullscreen rendering](/docs/en/fullscreen) and stays in effect across sessions; set [`viewMode`](/docs/en/settings-reference#viewmode) in settings to override it. From a Remote Control client, `/focus` [lasts for the current session only](/docs/en/remote-control#limitations) and requires Claude Code v2.1.281 or later |
| `/fork [prompt]` | [Copy the current conversation](/docs/en/agent-view#copy-the-session-with-%2Ffork) into a new background session and keep working here. Pass a prompt and the copy starts working on it immediately; without one it waits in agent view for its first prompt. Except when the copy [edits in place](/docs/en/agent-view#how-file-edits-are-isolated), Claude Code instructs it to create a worktree of its own before making code changes; the isolation instruction requires Claude Code v2.1.221 or later. To hand a side task to a subagent whose result comes back into this conversation, use `/subtask`; to switch into a copy yourself, use `/branch`. When [agent view is turned off](/docs/en/agent-view#turn-off-agent-view), `/fork` starts a [forked subagent](/docs/en/sub-agents#fork-the-current-conversation) instead |
| `/goal [condition\|clear]` | Set a [goal](/docs/en/goal): Claude keeps working across turns until the condition is met or the goal [clears for another reason](/docs/en/goal#how-evaluation-works). With no argument, shows the current or most recently met goal. `clear`, `stop`, `off`, `reset`, `none`, or `cancel` removes an active goal early |
| `/heapdump [--with-text]` | Write a JavaScript heap snapshot and a memory breakdown to `~/Desktop`, or your home directory if that folder doesn't exist, for diagnosing high memory usage. Attach only the `-diagnostics.json` file when reporting a memory issue; the `.heapsnapshot` can contain your full conversation and credentials, so don't share it. [Hidden from the command menu](#how-the-command-menu-matches-what-you-type); type it in full. See [what to do with the output and when to add `--with-text`](/docs/en/troubleshooting#capture-a-heap-snapshot) |
| `/help` | Show help and available commands |
| `/hooks` | View [hook](/docs/en/hooks#the-%2Fhooks-menu) configurations |
| `/ide` | Manage IDE integrations and show status |
| `/import [codex\|gemini\|cursor] [--dry-run] [--yes]` | Bring configuration from OpenAI Codex, Google Gemini CLI, or Cursor on your machine into Claude Code, including instruction files, MCP servers, commands, subagents, and skills. In [non-interactive mode](/docs/en/headless) with `-p`, `/import` lists what it found and gives you the command that confirms the import. Add `--dry-run` to preview without writing anything, or `--yes` to skip the interactive picker. Not available on Amazon Bedrock, Google Cloud's Agent Platform, Microsoft Foundry, or Claude Platform on AWS, or through a [Claude apps gateway](/docs/en/claude-apps-gateway#availability-and-limitations). Also unavailable when you turn off [feature-flag fetching](/docs/en/env-vars#features-that-need-feature-flag-fetching). Importing from Cursor requires v2.1.265 or later |
| `/init` | Initialize the project with a `CLAUDE.md` guide. Set `CLAUDE_CODE_NEW_INIT=1` for an interactive flow that also walks through skills, hooks, and personal memory files. If `/init` finds OpenAI Codex or Google Gemini CLI configuration, it offers to carry it over with `/import` |
| `/insights` | Generate an HTML report analyzing your recent sessions on this machine: which projects you work in, how you use Claude Code, where things go wrong, and features to try. Not available in [cloud sessions](/docs/en/claude-code-on-the-web). See [Analyze your usage patterns](/docs/en/costs#analyze-your-usage-patterns) for the report location, retention, and cost |
| `/install-github-app` | Install the Claude GitHub App for a repository, with an optional step to set up [GitHub Actions](/docs/en/github-actions) workflows and secrets. Walks you through selecting a repo and configuring the integration. Works only with github.com repositories. When your repository's git remote is on gitlab.com or bitbucket.org, the command prints a notice and exits instead of starting setup. To run Claude Code from GitLab pipelines, see [GitLab CI/CD](/docs/en/gitlab-ci-cd) |
| `/install-slack-app` | Install the Claude Slack app. Opens a browser to complete the OAuth flow |
| `/keybindings` | Open your [keyboard shortcuts](/docs/en/keybindings) file |
| `/list-agents` | List the subagents, [agent team](/docs/en/agent-teams) teammates, and other Claude Code sessions Claude can message, with the name to use for each. See [cross-session messaging](/docs/en/cross-session-messaging). Teammate rows and the first line showing this session's own name require v2.1.239 or later. Available only in sessions where [cross-session messaging is enabled](/docs/en/cross-session-messaging#availability). Alias: `/peers` |
| `/login` | Sign in to your Anthropic account |
| `/logout` | Sign out of your Anthropic account |
| `/loop [interval] [prompt]` | **[Skill](/docs/en/skills#bundled-skills).** Run a prompt repeatedly while the session stays open. Omit the interval and Claude [self-paces between iterations](/docs/en/scheduled-tasks#let-claude-choose-the-interval). Omit the prompt and Claude runs the [built-in maintenance prompt](/docs/en/scheduled-tasks#run-the-built-in-maintenance-prompt) or your [`loop.md`](/docs/en/scheduled-tasks#customize-the-default-prompt-with-loop-md). Example: `/loop 5m check if the deploy finished`. See [Run prompts on a schedule](/docs/en/scheduled-tasks). Alias: `/proactive` |
| `/mcp [(reconnect\|enable\|disable) (<server>\|all)]` | Manage MCP server connections and OAuth authentication. Run with no argument to open the interactive list, or pass `reconnect`, `enable`, or `disable` with a server name or `all` to change connection state without opening it. `reconnect all` [retries every server that failed or needs authentication](/docs/en/mcp#retry-failed-servers-yourself). In non-interactive mode (`-p`), `/mcp` with no argument prints a text summary of server status |
| `/memory` | Edit `CLAUDE.md` files, enable or disable [auto memory](/docs/en/memory#auto-memory), and view auto memory entries |
| `/mobile` | Show a QR code to download the Claude mobile app. Aliases: `/ios`, `/android` |
| `/model [model]` | Switch the AI model and save it as your default for new sessions. With no argument, opens a picker; press `s` on a row to switch for the current session only. For models that support it, use the left/right arrows to [adjust effort level](/docs/en/model-config#adjust-effort-level). See [when the new model starts](/docs/en/interactive-mode#when-claude-code-sends-what-you-queued). Before v2.1.242, the switch could be delayed. With `-p`, pass a model argument, which isn't saved as your default; requires v2.1.205 or later |
| `/motion [brief]` | **[Skill](/docs/en/skills#bundled-skills).** Make a new animation from your brief as a [Claude Motion](https://support.claude.com/en/articles/17454997-get-started-with-claude-motion) artifact, for example `/motion an explainer of how our deploy pipeline works`. Available in local sessions in the [Desktop app](/docs/en/desktop) and in Anthropic-hosted [cloud sessions](/docs/en/claude-code-on-the-web), not in the terminal or IDE extensions. Requires Claude Code v2.1.323 or later and a Team or Enterprise account where the [Motion template is available](/docs/en/artifacts#start-from-a-slides-design-or-docs-template) |
| `/notifications` | List this session's notifications, such as an expiring login or an MCP server that needs sign-in. Rolling out gradually, so check whether your `/` menu lists it. Requires Claude Code v2.1.348 or later |
| `/output-style [style]` | List [output styles](/docs/en/output-styles) or switch to one, for example `/output-style concise`. See [Change your output style](/docs/en/output-styles#change-your-output-style). Requires Claude Code v2.1.269 or later |
| `/passes` | Share a free week of Claude Code with friends. Only visible if your account is eligible |
| `/permissions` | Manage allow, ask, and deny rules for tool permissions. Opens an interactive dialog where you can view rules by scope, add or remove rules, manage working directories, and review [recent auto mode denials](/docs/en/auto-mode-config#review-denials). You can also view and edit [auto mode classifier rules](/docs/en/auto-mode-config#edit-rules-from-permissions) from the dialog's **Auto mode** tab. In the desktop app, edit your [settings files](/docs/en/auto-mode-config#where-the-classifier-reads-configuration) instead. Alias: `/allowed-tools` |
| `/plan [open\|description]` | Have Claude write a plan before it starts the work, in [plan mode](/docs/en/permission-modes#analyze-before-you-edit-with-plan-mode) or [a sidebar](/docs/en/permission-modes#plan-in-a-sidebar). Pass an optional description to start with that task, for example `/plan fix the auth bug`. To open the session's plan in the sidebar or your editor, run `/plan open` in a local terminal session. When `/plan open` uses your editor, Claude Code also turns on plan mode |
| `/plugin [subcommand]` | Manage Claude Code [plugins](/docs/en/plugins/overview). Run with no argument to open the plugin menu, or pass a subcommand such as `list`, `install`, `enable`, or `disable` to act directly. Claude Code can activate a plugin during the install; the [install summary](/docs/en/plugins/install#install-a-plugin) tells you whether it did or whether to run `/reload-plugins` |
| `/plugin-authoring` | Load the reference Claude works from to [write a mod](/docs/en/plugins/mods/create#ask-claude-for-a-mod). Claude can load it on its own when you ask for a mod. This is a skill from a [built-in plugin](/docs/en/plugins/mods/overview#mods-built-into-claude-code), which you can turn off in `/plugin`. Requires Claude Code v2.1.287 or later |
| `/powerup` | Discover Claude Code features through quick interactive lessons with animated demos |
| `/pr-comments [PR]` | Removed in v2.1.91. Ask Claude directly to view pull request comments instead. On earlier versions, fetches and displays comments from a GitHub pull request; automatically detects the PR for the current branch, or pass a PR URL or number. Requires the `gh` CLI |
| `/privacy-settings` | View and update your privacy settings or get a link to them on claude.ai. Only available for Pro, Max, and Ultra plan subscribers |
| `/project [id\|address\|clear] [--save]` | Set the claude.ai Project for this session's usage reports. Requires Claude Code v2.1.345 or later and [feature-flag fetching](/docs/en/env-vars#features-that-need-feature-flag-fetching). Available on Enterprise plans, depending on your organization's [data and compliance setup](https://support.claude.com/en/articles/18251257-track-spend-by-cost-code-with-project-tags). See [Set the claude.ai Project for a session](/docs/en/settings-reference#set-the-claude-ai-project-for-a-session) |
| `/radio` | Open Claude FM lo-fi radio in your browser. Prints the stream URL when no browser is available |
| `/rate-limit-options` | Show ways to keep working when a claude.ai usage limit blocks a request: wait and [continue automatically when the limit resets](/docs/en/interactive-mode#wait-for-a-usage-limit-to-reset), add [usage credits](/docs/en/costs#add-usage-credits-to-your-subscription), or upgrade your plan. Claude Code can also open this menu on its own when you hit a limit at your own terminal. See [Turn automatic continue off](/docs/en/interactive-mode#turn-automatic-continue-off). Requires a claude.ai subscription. The wait-and-continue rows require Claude Code v2.1.234 or later |
| `/recap` | Generate a one-line summary of the current session on demand. See [Session recap](/docs/en/interactive-mode#session-recap) for the automatic recap that appears after you've been away |
| `/reload-plugins [--force]` | Reload all active [plugins](/docs/en/plugins/overview) to apply pending changes without restarting. Reports counts for each reloaded component and flags any load errors. When the reload would change which MCP tools are loaded and invalidate the prompt cache, the command warns you and skips the reload unless you pass `--force`. Also available in non-interactive mode (`-p`), the Agent SDK, and the desktop app, where it runs only on input typed directly into the session and doesn't apply plugin MCP server changes; requires Claude Code v2.1.260 or later. See [Apply plugin changes without restarting](/docs/en/plugins/cli-reference#reload-plugins) |
| `/reload-skills` | Re-scan [skill](/docs/en/skills) and command directories so skills added or changed on disk during the session become available without restarting. Reports how many skills are available and how many were added or removed |
| `/remote-control` | Make this session available for [Remote Control](/docs/en/remote-control) from claude.ai. Running it while signed out prints that Remote Control requires a claude.ai subscription and tells you how to sign in. Alias: `/rc` |
| `/remote-env` | Choose the default [cloud environment](/docs/en/cloud-environments#select-an-environment-from-the-cli) for cloud sessions you start from the CLI |
| `/rename [name]` | Rename the current session and show the name on the prompt bar. Without a name, generates one from the conversation history. Also available in non-interactive mode (`-p`). Claude Code caps the name at 200 characters and replaces its control characters and most invisible characters with spaces. If that leaves the name empty, you see `That name is empty once invisible characters are removed. Usage: /rename <name>` |
| `/restart` | Restart Claude Code and resume this session, which applies an installed update. Run it when the footer offers it after an update installs. Requires Claude Code v2.1.288 or later, a Pro, Max, or Ultra plan, and a native install on macOS or Linux, not WSL. Alias: `/update` |
| `/resume [session]` | Resume a conversation by ID or name, or open the session picker. [Background sessions](/docs/en/agent-view) appear in the picker marked with `bg`. Resuming one that is still running, from the picker or by ID or name, [opens that session](/docs/en/sessions#resume-a-running-background-session): your current conversation moves to the background and this terminal attaches to the running one. Press `←` on an empty prompt to return to agent view, which also lists the conversation you left. Before v2.1.285, Claude Code refused and told you to open the session with `claude attach` or stop it first. Alias: `/continue` |
| `/review [low\|medium\|high\|xhigh\|max\|ultra] [--fix] [--comment] [--include-nits] [--include-pre-existing] [--max-findings n\|all\|default] [pr#\|branch\|path]` | Alias of [`/code-review`](/docs/en/code-review-local): reviews the current diff, or a PR number, branch, or path you pass, such as `/review 1234`, and takes the same effort levels and flags. For a deep cloud review, use [`/code-review ultra`](/docs/en/ultrareview) |
| `/rewind` | Rewind the conversation, the code, or both to a previous point, or summarize from a selected message. See [checkpointing](/docs/en/checkpointing). Aliases: `/checkpoint`, `/undo` |
| `/run` | **[Skill](/docs/en/skills#bundled-skills).** Launch and drive your project's app to see a change working, rather than only passing tests. See [Run and verify your app](/docs/en/skills#run-and-verify-your-app) |
| `/run-skill-generator` | **[Skill](/docs/en/skills#bundled-skills).** Teach `/run` and `/verify` how to build, launch, and drive your project's app from a clean environment by writing a per-project [skill](/docs/en/skills#run-and-verify-your-app) |
| `/sandbox` | Toggle [sandbox mode](/docs/en/sandboxing). Available on supported platforms only |
| `/schedule [description]` | Create, update, list, or run [cloud scheduled tasks](/docs/en/routines), formerly called routines. Claude walks you through the setup conversationally. You can also ask about a [scheduled task's recent runs](/docs/en/routines#manage-scheduled-tasks-from-the-cli). Alias: `/routines` |
| `/scroll-speed` | Adjust mouse wheel [scroll speed](/docs/en/fullscreen#mouse-wheel-scrolling) interactively. Available in [fullscreen rendering](/docs/en/fullscreen) only and not in the JetBrains IDE terminal |
| `/security-review` | Analyze the changes on your current branch for security vulnerabilities. Reviews the diff between your branch and the default branch of `origin`, identifying risks such as injection, auth issues, and data exposure. Needs an `origin` remote; if the review fails with an `ambiguous argument` error, see the [error reference](/docs/en/errors#security-review-fails-without-origin-head) |
| `/setup-bedrock` | Configure [Amazon Bedrock](/docs/en/amazon-bedrock) authentication, region, and model pins through an interactive wizard. [Hidden from the command menu](#how-the-command-menu-matches-what-you-type) until `CLAUDE_CODE_USE_BEDROCK=1` is set; type it in full. First-time Amazon Bedrock users can also access this wizard from the login screen |
| `/setup-vertex` | Configure [Google Cloud's Agent Platform](/docs/en/google-vertex-ai) authentication, project, region, and model pins through an interactive wizard. [Hidden from the command menu](#how-the-command-menu-matches-what-you-type) until `CLAUDE_CODE_USE_VERTEX=1` is set; type it in full. First-time users of Google Cloud's Agent Platform can also access this wizard from the login screen |
| `/ship [level] [pr] [+bot]` | **[Skill](/docs/en/skills#bundled-skills).** Commit and push your work [where `/ship` can](/docs/en/ship-command#what-%2Fship-commits-and-pushes), open a GitHub, [GitLab, Bitbucket, or Azure DevOps](/docs/en/ship-command#set-up-%2Fship-and-%2Fsteward) pull request if your branch has none, then review the change. Claude then watches the pull request in this session and pushes fixes for review feedback and failing checks. `/ship stop` ends the watch. See [Get a pull request ready with `/ship`](/docs/en/ship-command). If the command is missing, see [Troubleshooting](/docs/en/ship-command-troubleshooting) |
| `/ship:review` | Alias for [`/code-review`](/docs/en/code-review-local) |
| `/simplify [target]` | **[Skill](/docs/en/skills#bundled-skills).** Review the changed code for cleanup opportunities and apply the fixes. Four review [agents](/docs/en/sub-agents) run in parallel, covering reuse of existing helpers, simplification, efficiency, and whether the change is at the right level of abstraction. The review doesn't look for correctness bugs. Use `/code-review` to find bugs. Pass a path or PR reference to review a specific target |
| `/skill-doctor` | Show what each of your [skills](/docs/en/skills) costs in context and how often it gets used, so you can [find skills to turn off](/docs/en/skills#find-unused-skills). Requires Claude Code v2.1.252 or later and [feature-flag fetching](/docs/en/env-vars#features-that-need-feature-flag-fetching) |
| `/skills` | List available [skills](/docs/en/skills). Type to filter the list by name, description, or source. Press `t` to sort by token count, `Space` or `Enter` to [cycle a skill's visibility to Claude and the `/` menu](/docs/en/skills#override-skill-visibility-from-settings), and `Esc` to save and close. You can't cycle plugin skills, skills whose frontmatter sets `disable-model-invocation: true`, or skills with a `skillOverrides` entry in managed settings or the `--settings` flag |
| `/slides [brief]` | **[Skill](/docs/en/skills#bundled-skills).** Make a new presentation as a [Claude Slides](https://support.claude.com/en/articles/17153992-what-are-artifacts-and-how-do-i-use-them#h_11d5a9a5fa) artifact filled from your brief, for example `/slides a quarterly review of the platform team`. Requires Claude Code v2.1.265 or later, a session where [artifacts are available](/docs/en/artifacts#availability), and an account where the [Slides template is available](/docs/en/artifacts#start-from-a-slides-design-or-docs-template); otherwise the command doesn't appear. Claude Desktop on a [third-party provider](/docs/en/third-party-integrations) has [separate requirements](https://claude.com/docs/third-party/claude-desktop/design-and-slides) |
| `/stats` | Alias for `/usage`. Opens on the Stats tab |
| `/status` | Open the Settings interface on the Status tab, showing version, model, account, and connectivity. A `Session kind` row reads `background job · attached` or `background job · unattended` in a [background session](/docs/en/agent-view), depending on whether a terminal is attached, and `interactive` in any other session. Works while Claude is responding |
| `/statusline` | Configure Claude Code's [status line](/docs/en/statusline). Describe what you want, or run without arguments to auto-configure from your shell prompt |
| `/steward [pr] [+bot]` | **[Skill](/docs/en/skills#bundled-skills).** Watch your open pull request on GitHub, GitLab, Bitbucket, or Azure DevOps in this session and push fixes for review feedback and failing checks. Skips the review that [`/ship`](/docs/en/ship-command) runs first. `/steward stop` ends the watch. See [Watch without a review using `/steward`](/docs/en/ship-command#start-a-watch-with-%2Fsteward). If the command is missing, see [Troubleshooting](/docs/en/ship-command-troubleshooting). Alias: `/ship:steward` |
| `/stickers` | Check Claude Code sticker availability |
| `/stop` | Stop the [background session](/docs/en/agent-view) you're attached to, or the session you send `/stop` to as a [peek reply](/docs/en/agent-view#peek-and-reply). The transcript and any worktree are kept. To detach without stopping, use `/exit` or press `←` |
| `/subtask <task>` | Spawn a [forked subagent](/docs/en/sub-agents#fork-the-current-conversation): a background subagent that inherits the full conversation and works on the task while you keep working. Its result returns to this conversation when it finishes. To copy the conversation into a separate background session instead, use `/fork`. When [agent view is turned off](/docs/en/agent-view#turn-off-agent-view), `/subtask` isn't available and `/fork` spawns the forked subagent instead |
| `/tags [tag=value ...\|clear]` | Choose up to five of your admin's tags for this session's usage reports. Run `/tags` alone to pick from a list. Available on Enterprise plans, depending on your organization's [data and compliance setup](https://support.claude.com/en/articles/18251257-track-spend-by-cost-code-with-project-tags). Requires Claude Code v2.1.345 or later, a claude.ai sign-in, [feature-flag fetching](/docs/en/env-vars#features-that-need-feature-flag-fetching), and a tag with predefined values that's **Optional** or **Required** for **Chats and sessions**. Not available in [cloud sessions](/docs/en/claude-code-on-the-web) |
| `/tasks` | View and manage background work in the current session, including subagents that have finished. Alias: `/bashes` |
| `/team-onboarding` | Generate a team onboarding guide from your Claude Code usage history. Claude analyzes your sessions, commands, and MCP server usage from the past 30 days, then produces a Markdown guide a teammate can paste as a first message to get set up quickly. For claude.ai subscribers on Team and Enterprise plans, it can also return a share link teammates can open directly in Claude Code |
| `/teleport` | Pull a [cloud session](/docs/en/claude-code-on-the-web#from-cloud-to-terminal) into this terminal. Opens a picker, then loads the conversation. Requires a claude.ai subscription. Alias: `/tp` |
| `/terminal-setup` | [Install a Shift+Enter keybinding for newlines](/docs/en/terminal-config#enter-multiline-prompts) in VS Code, Cursor, Devin Desktop, Alacritty, or Zed. In Apple Terminal, [turn off the audible bell](/docs/en/terminal-config#enable-option-key-shortcuts-on-macos) instead. In iTerm2, [turn on clipboard access so that `/copy` works](/docs/en/terminal-config#enable-option-key-shortcuts-on-macos) |
| `/theme` | Change the color theme. Includes an `auto` option that matches your terminal's light or dark background, light and dark variants, colorblind-accessible (daltonized) themes, ANSI themes that use your terminal's color palette, and any [custom themes](/docs/en/terminal-config#create-a-custom-theme) from `~/.claude/themes/` or plugins. Select **New custom theme…** to create one |
| `/tui [default\|classic\|fullscreen]` | Set the terminal UI renderer and relaunch into it. `fullscreen` enables the [flicker-free alt-screen renderer](/docs/en/fullscreen). `default`, or `classic` on v2.1.327 or later, selects the classic renderer. With no argument, prints the active renderer |
| `/ultraplan <prompt>` | Removed. Use [plan mode](/docs/en/permission-modes#analyze-before-you-edit-with-plan-mode) instead. Previously sent a planning task to a [cloud session](/docs/en/claude-code-on-the-web) for review in your browser |
| `/ultrareview [PR or branch]` | Run a deep, multi-agent code review in a cloud sandbox with [ultrareview](/docs/en/ultrareview). Pass a PR reference to review that pull request, or a base branch or commit to change the comparison base. The preferred invocation is `/code-review ultra`, and `/ultrareview` is an alias. Includes 3 free runs on Pro, Max, and Ultra, then requires [usage credits](https://support.claude.com/en/articles/12429409-extra-usage-for-paid-claude-plans) |
| `/update-config [request]` | **[Skill](/docs/en/skills#bundled-skills).** Describe a settings change, such as allowing a command, setting an environment variable, or adding a [hook](/docs/en/hooks), and Claude edits the matching [`settings.json`](/docs/en/settings) file. For options such as theme and model, use `/config` instead |
| `/upgrade` | Open the upgrade page in your browser to switch to a higher plan tier. When no browser can open the page, for example over SSH, the command prints the page's URL above its sign-in prompt. Printing the URL requires Claude Code v2.1.323 or later |
| `/usage` | Show session cost, plan usage limits, and activity stats. On a Pro, Max, Ultra, Team, or Enterprise plan, includes a [breakdown of what counts against your plan limits](/docs/en/costs#plan-usage-breakdown). Behind a Claude apps gateway that tracks spend, shows [your spend through the gateway](/docs/en/claude-apps-gateway-spend-limits#usage-warnings-in-claude-code). `/cost` and `/stats` are aliases |
| `/usage-credits` | Configure usage credits, or request them from your admin, when you hit a limit. Opens your [usage-credits billing settings](/docs/en/costs#add-usage-credits-to-your-subscription) in the browser. Team and Enterprise members without billing access instead send a usage-credits request to their admin from the CLI. At a terminal where no browser can open the page, for example over SSH, the command prints the URL. Printing the URL requires Claude Code v2.1.205 or later. Previously named `/extra-usage` |
| `/verify` | **[Skill](/docs/en/skills#bundled-skills).** Confirm a code change does what it should by building your project's app, running it, and observing the result, rather than relying on tests or type checks. See [Run and verify your app](/docs/en/skills#run-and-verify-your-app) |
| `/vim` | Removed in v2.1.92. To toggle between Vim and Normal editing modes, use `/config` → Editor mode |
| `/voice [hold\|tap\|off]` | Toggle [voice dictation](/docs/en/voice-dictation), or enable it in a specific mode. Requires a claude.ai account |
| `/web-setup` | Connect your GitHub account for [cloud sessions](/docs/en/web-quickstart#connect-from-your-terminal) using your local `gh` CLI credentials |
| `/whiteboard [brief]` | **[Skill](/docs/en/skills#bundled-skills).** Make a new whiteboard from your brief as a [Claude Whiteboards](https://support.claude.com/en/articles/18324319-get-started-with-claude-whiteboards) artifact, for example `/whiteboard a service map of the checkout flow`. Requires Claude Code v2.1.323 or later, a session where [artifacts are available](/docs/en/artifacts#availability), and an account where the [Whiteboards template is available](/docs/en/artifacts#start-from-a-slides-design-or-docs-template). When your organization has that template off, the command doesn't appear, so ask an Owner to [turn it on](https://support.claude.com/en/articles/16994751-artifacts-admin-guide-for-team-and-enterprise-plans#h_6e06d8f1a8) |
| `/workflow-authoring` | **[Skill](/docs/en/skills#bundled-skills).** Load the reference for writing [dynamic workflow](/docs/en/workflows) scripts: the script API, resume behavior, quality patterns, and worked examples. Claude normally loads it on its own before writing a script; run it yourself before [editing a saved script by hand](/docs/en/workflows#edit-a-saved-script). Available when dynamic workflows are enabled, and requires Claude Code v2.1.248 or later |
| `/workflows` | Open the [workflow](/docs/en/workflows#watch-the-run) progress view to watch, pause, resume, or save running and completed workflows |
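
Many rows in the table name a minimum version. If you check those minimums in a script, compare each part as a number: compared as text, `2.1.91` sorts after `2.1.252`. This minimal sketch copies three minimums from the table. The `parse_version` and `meets_minimum` helpers are hypothetical, and the sketch assumes a version string contains three dot-separated numbers.

```python
import re
from typing import Tuple

# Minimum versions copied from the table.
MIN_VERSIONS = {
    "/skill-doctor": "v2.1.252",
    "/restart": "v2.1.288",
    "/notifications": "v2.1.348",
}


def parse_version(text: str) -> Tuple[int, ...]:
    """Hypothetical helper: extract major.minor.patch as integers."""
    # Assumption: the text contains three dot-separated numbers.
    match = re.search(r"(\d+)\.(\d+)\.(\d+)", text)
    if match is None:
        raise ValueError(f"no version number in {text!r}")
    return tuple(int(part) for part in match.groups())


def meets_minimum(installed: str, command: str) -> bool:
    """Hypothetical helper: check only the version requirement of a command."""
    # Tuples compare element by element, so 91 < 252 as expected.
    return parse_version(installed) >= parse_version(MIN_VERSIONS[command])


print("2.1.91" > "2.1.252")                       # True, the text comparison misleads
print(meets_minimum("2.1.91", "/skill-doctor"))   # False
print(meets_minimum("2.1.288", "/restart"))       # True
```

The version is only one condition. A command can still be unavailable because of your plan, your platform, or a gradual rollout.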

## How the command menu matches what you type

Claude Code filters the `/` menu as you type. Each bullet below covers one thing you might notice while filtering:

* **Highlighting**: Claude Code highlights the top suggestion only when the letters after the `/` match a command's name or alias, from the start of the name or from a word within it, ignoring the `:`, `_`, and `-` separators. Typing `/adddir` highlights `/add-dir`, and typing `/new` highlights `/clear` through its alias. Press `Enter` to run the highlighted suggestion. These highlighting rules require Claude Code v2.1.236 or later.
* **After a typo**: Claude Code highlights nothing. The close matches stay listed, and you can pick one with `Tab` or the arrow keys, but `Enter` submits your text as typed and reports [Unknown command](/docs/en/errors#unknown-command).
* **Commands that aren't available to you**: Claude Code leaves most of them out of the menu. When nothing matches, Claude Code shows `No commands match "/name"`. If you submit an unavailable command, you see [Unknown command](/docs/en/errors#unknown-command) or a message that says why the command is unavailable.
* **Hidden commands**: Claude Code keeps a few available commands, such as `/heapdump`, out of the menu by design. A partial name never brings a hidden command into the menu: if the partial name matches nothing visible, Claude Code shows the same no-match message. Claude Code lists the command only once you've typed its full name, and submitting the full name runs it.
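
The highlighting, typo, and hidden-command rules above can be sketched as a small matcher. This is an illustration, not Claude Code's source: `Command`, `matches`, and `highlight` are hypothetical names. The sketch doesn't rank suggestions, and it doesn't build the list of close matches shown after a typo.

```python
import re
from dataclasses import dataclass
from typing import Optional, Sequence, Tuple

SEPARATORS = re.compile(r"[:_-]")  # ignored when matching


@dataclass(frozen=True)
class Command:
    """Hypothetical record for one menu entry."""
    name: str
    aliases: Tuple[str, ...] = ()
    hidden: bool = False


def matches(typed: str, name: str) -> bool:
    """True if `typed` matches from the start of `name` or of a word in it."""
    needle = SEPARATORS.sub("", typed)
    words = SEPARATORS.split(name)
    # Join each tail of the word list, so "adddir" and "dir" both match "add-dir".
    return any("".join(words[i:]).startswith(needle) for i in range(len(words)))


def highlight(text: str, commands: Sequence[Command]) -> Optional[str]:
    """Return the command to highlight, or None when nothing matches."""
    typed = text[1:] if text.startswith("/") else text
    for command in commands:
        if command.hidden:
            # A hidden command is considered only once its full name is typed.
            if typed == command.name:
                return "/" + command.name
        elif any(matches(typed, n) for n in (command.name, *command.aliases)):
            return "/" + command.name
    return None


COMMANDS = [
    Command("add-dir"),
    Command("clear", aliases=("new",)),
    Command("heapdump", hidden=True),
]

print(highlight("/adddir", COMMANDS))    # /add-dir
print(highlight("/new", COMMANDS))       # /clear
print(highlight("/claer", COMMANDS))     # None
print(highlight("/heap", COMMANDS))      # None
print(highlight("/heapdump", COMMANDS))  # /heapdump
```

A result of `None` corresponds to the case where nothing is highlighted, so `Enter` submits the text as typed instead of running a guess.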

## MCP prompts

MCP servers can expose prompts that appear as commands. See [MCP prompts](/docs/en/mcp#use-mcp-prompts-as-commands) for details.

## See also

* [Skills](/docs/en/skills): create your own commands
* [Interactive mode](/docs/en/interactive-mode): keyboard shortcuts, Vim mode, and command history
* [CLI reference](/docs/en/cli-reference): launch-time flags