# Environment variables
Source: https://code.claude.com/docs/en/env-vars

Reference for environment variables that control Claude Code behavior.

Environment variables can control Claude Code behavior such as model selection, authentication, request routing, and feature toggles. Many of the same behaviors can also be configured through a [settings file](/docs/en/settings) field, a [CLI flag](/docs/en/cli-reference), or an in-session command like `/model`.

This page covers how to:

* [Set environment variables](#set-environment-variables) in your shell or in a settings file
* [Check which value applies](#precedence) when a behavior can be set more than one way
* [Look up the variables Claude Code reads](#variables)
* [See which features stop working](#features-that-need-feature-flag-fetching) when a variable turns feature-flag fetching off

## Set environment variables

A variable you set in your shell lasts for that terminal session, while a variable in a settings file applies every time `claude` runs.

### Set variables in your shell

Set the variable before launching `claude`:

> [tab] macOS, Linux, WSL
>
> ```bash theme={null}
> export API_TIMEOUT_MS="1200000"
> claude
> ```
>
> To set it for every session, add the `export` line to `~/.bashrc`, `~/.zshrc`, or your shell's profile file.

> [tab] Windows PowerShell
>
> ```powershell theme={null}
> $env:API_TIMEOUT_MS = "1200000"
> claude
> ```
>
> To set it for every session, run `[Environment]::SetEnvironmentVariable("API_TIMEOUT_MS", "1200000", "User")` and open a new terminal.

> [tab] Windows CMD
>
> ```batch theme={null}
> set API_TIMEOUT_MS=1200000
> claude
> ```
>
> To set it for every session, run `setx API_TIMEOUT_MS "1200000"` and open a new terminal.

The assignment line prints nothing on success. To confirm the variable is set, print it in the same shell:

> [tab] macOS, Linux, WSL
>
> ```bash theme={null}
> echo "$API_TIMEOUT_MS"
> ```

> [tab] Windows PowerShell
>
> ```powershell theme={null}
> echo $env:API_TIMEOUT_MS
> ```

> [tab] Windows CMD
>
> ```batch theme={null}
> echo %API_TIMEOUT_MS%
> ```
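
On macOS, Linux, and WSL, `echo` also prints a variable that was assigned without `export`, even though child processes such as `claude` never receive it. The following is a minimal sketch of a stricter check. It uses `printenv` as a stand-in child process, and `seen_by_child` is a hypothetical helper name.

```bash
# Hypothetical helper: print the value a child process inherits, or "missing".
# printenv is an external command, so it sees only exported variables.
seen_by_child() {
  printenv "$1" || echo "missing"
}

unset API_TIMEOUT_MS
API_TIMEOUT_MS="1200000"        # shell variable only, not exported
seen_by_child API_TIMEOUT_MS    # prints: missing

export API_TIMEOUT_MS           # now part of the environment
seen_by_child API_TIMEOUT_MS    # prints: 1200000
```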

### Set variables in settings files

Add variables under the `env` key in a `settings.json` file, creating the file if it doesn't exist. Claude Code reads them directly from the file, so they take effect no matter how `claude` was launched.

A running session applies new and changed values to its environment when you save the file, but a feature that reads its variables once at startup, such as [OpenTelemetry monitoring](/docs/en/monitoring-usage), keeps its startup values until you relaunch. Removing a variable from the file doesn't unset it in a running session; the removal takes effect the next time you launch `claude`.

```json ~/.claude/settings.json theme={null}
{
  "env": {
    "API_TIMEOUT_MS": "1200000",
    "BASH_DEFAULT_TIMEOUT_MS": "300000"
  }
}
```

Claude Code copies these values into its environment as written. No shell processes them, so shorthand such as `~` or `$HOME` stays as typed. For a variable that takes a path, such as `CLAUDE_CONFIG_DIR`, write the absolute path: `"CLAUDE_CONFIG_DIR": "/home/you/.claude-work"`.
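
One way to get an absolute path is to let your shell expand it once and paste the result into the file. This minimal sketch first shows a `~` passing through unexpanded, then prints a ready-to-paste entry. `DEMO_DIR` and `config_dir_entry` are hypothetical names, and the sketch assumes the home path contains no quotes or backslashes that would need JSON escaping.

```bash
# A value that no shell expands reaches the process exactly as typed.
# DEMO_DIR is a hypothetical variable used only for illustration.
env DEMO_DIR='~/.claude-work' printenv DEMO_DIR    # prints: ~/.claude-work

# Hypothetical helper: print an `env` entry built from an absolute home path.
# Assumption: the path needs no JSON escaping.
config_dir_entry() {
  printf '"CLAUDE_CONFIG_DIR": "%s/.claude-work"\n' "$1"
}

# The shell expands $HOME here, so the printed entry holds the full path.
config_dir_entry "$HOME"
```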

The file you choose controls who the variables apply to:

| File | Applies to |
| :- | :- |
| `~/.claude/settings.json` | You, in every project |
| `.claude/settings.json` | Everyone working in the project, checked into source control |
| `.claude/settings.local.json` | You, in this project only. Gitignored when Claude Code saves a setting to it; if you create it by hand, add it to your gitignore yourself |
| Managed settings | Everyone in your organization, deployed by an admin |
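
If you create `.claude/settings.local.json` by hand, a small helper can add the ignore rule without duplicating it. This is a minimal sketch: `ignore_once` is a hypothetical name, and it assumes the ignore file is empty or ends with a newline.

```bash
# Hypothetical helper: append pattern $2 to file $1 unless that exact line exists.
# Assumption: the file is empty or ends with a newline.
ignore_once() {
  grep -qxF "$2" "$1" 2>/dev/null || printf '%s\n' "$2" >> "$1"
}

# Demonstrate on a scratch file; the second call adds nothing.
demo_file="$(mktemp)"
ignore_once "$demo_file" ".claude/settings.local.json"
ignore_once "$demo_file" ".claude/settings.local.json"
cat "$demo_file"    # prints: .claude/settings.local.json
```

From a project root, pass `.gitignore` as the first argument instead of the scratch file.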

See [Settings files](/docs/en/settings#where-settings-live) for where each file lives and [Settings precedence](/docs/en/settings#settings-precedence) for how they combine when more than one sets the same variable.

## Precedence

Some behaviors have both an environment variable and a dedicated settings key, and which one Claude Code reads first differs per key. For `ANTHROPIC_MODEL` and `CLAUDE_CODE_AUTO_CONNECT_IDE`, Claude Code reads the variable first and uses the `model` or `autoConnectIde` setting only when the variable is unset. For the pair you're setting, check the variable's row below and the key's entry on the [settings reference](/docs/en/settings-reference).
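
The variable-first order for `ANTHROPIC_MODEL` can be modeled with shell parameter expansion. This is a minimal sketch rather than Claude Code's own logic: `resolve_model` is a hypothetical helper, and its argument stands in for the `model` setting.

```bash
# Hypothetical helper: prefer ANTHROPIC_MODEL, fall back to the setting in $1.
# ${VAR-default} falls back only when the variable is unset.
resolve_model() {
  printf '%s\n' "${ANTHROPIC_MODEL-$1}"
}

unset ANTHROPIC_MODEL
resolve_model "sonnet"    # prints: sonnet

export ANTHROPIC_MODEL="opus"
resolve_model "sonnet"    # prints: opus
```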

When the same variable is set in both your shell and a settings file `env` block, the settings file value applies in most sessions. Claude Code writes each `env` entry into the process environment, replacing the value inherited from the shell. [How `env` values interact with your shell](/docs/en/settings-reference#how-env-values-interact-with-your-shell) covers the sessions that keep the inherited value instead, and the [`env` setting](/docs/en/settings-reference#when-claude-code-applies-env-values) describes when Claude Code applies `env` values. A few variables are special-cased; the [`env` setting](/docs/en/settings-reference#env) lists the exceptions.
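
The overwrite can be pictured with the standard `env` command standing in for the settings file. This is a minimal sketch of the common case only; `with_settings_env` is a hypothetical helper and the two timeout values are illustrative.

```bash
export API_TIMEOUT_MS="600000"    # value exported by the shell

# Hypothetical helper: run a command with one entry overwritten, roughly as a
# settings file `env` block would overwrite the inherited value.
with_settings_env() {
  env API_TIMEOUT_MS="1200000" "$@"
}

with_settings_env printenv API_TIMEOUT_MS    # prints: 1200000
printenv API_TIMEOUT_MS                      # prints: 600000
```

The overwrite affects only the launched process and its children, so checking the variable in your own terminal still shows the shell's value.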

In a settings file you can set a variable but you can't remove one. To override a variable you can't unset, such as a stale `CLAUDE_CODE_USE_VERTEX` exported by a shell profile you don't control, set it to an empty string in the `env` block: `"CLAUDE_CODE_USE_VERTEX": ""`. Claude Code treats the empty value as unset for provider selection. Subprocesses still inherit the empty value.
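
Because subprocesses inherit the empty value, a script can still tell an empty variable from an unset one. A minimal sketch of the three states, assuming a POSIX `sh` as the subprocess; `vertex_state` is a hypothetical helper.

```bash
# Hypothetical helper: report how a subprocess sees CLAUDE_CODE_USE_VERTEX.
# ${VAR+x} expands to "x" whenever VAR is set, even to an empty string.
vertex_state() {
  sh -c '
    if [ -z "${CLAUDE_CODE_USE_VERTEX+x}" ]; then echo "unset"
    elif [ -z "$CLAUDE_CODE_USE_VERTEX" ]; then echo "empty"
    else echo "set"
    fi
  '
}

export CLAUDE_CODE_USE_VERTEX="1"
vertex_state    # prints: set

export CLAUDE_CODE_USE_VERTEX=""
vertex_state    # prints: empty

unset CLAUDE_CODE_USE_VERTEX
vertex_state    # prints: unset
```

A script of your own that should follow the same convention can test for a non-empty value with `[ -n "$CLAUDE_CODE_USE_VERTEX" ]` instead of testing for presence.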

Between settings files, `env` values follow [settings precedence](/docs/en/settings#settings-precedence), so a managed settings entry overrides the same variable in user or project settings. Project and local settings can't set some variables, such as `CLAUDE_CONFIG_DIR` and the OpenTelemetry exporter variables. [Variables Claude Code ignores in `env`](/docs/en/settings-reference#variables-claude-code-ignores-in-env) lists them, along with the OpenTelemetry off values that still apply.

How an environment variable interacts with CLI flags and in-session commands varies per feature: `--model` and `/model` override `ANTHROPIC_MODEL`, while `CLAUDE_CODE_EFFORT_LEVEL` overrides `--effort` and `/effort`. When a variable interacts with another configuration source, its row in the [Variables](#variables) list states the precedence or links to the page that documents it.
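
The two opposite orderings can be sketched as a first-match lookup over an ordered list of sources. This is an illustration, not Claude Code's implementation: `first_non_empty`, `model_flag`, and `effort_flag` are hypothetical names, and the values are examples.

```bash
# Hypothetical helper: print the first non-empty argument (highest priority first).
first_non_empty() {
  for value in "$@"; do
    if [ -n "$value" ]; then
      printf '%s\n' "$value"
      return 0
    fi
  done
  return 1
}

# Model: the flag wins over the variable.
ANTHROPIC_MODEL="sonnet"
model_flag="opus"     # stands in for --model
first_non_empty "$model_flag" "$ANTHROPIC_MODEL"             # prints: opus

# Effort: the variable wins over the flag.
CLAUDE_CODE_EFFORT_LEVEL="low"
effort_flag="high"    # stands in for --effort
first_non_empty "$CLAUDE_CODE_EFFORT_LEVEL" "$effort_flag"   # prints: low
```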

Claude Code reads shell environment variables at startup, so changes to them take effect the next time you launch `claude`. Variables set under the `env` key in settings files are reapplied to a running session when the file changes, with the startup-only exception described in [Set variables in settings files](#set-variables-in-settings-files).

## Variables

Numeric variables such as timeouts, token budgets, and retry counts accept scientific notation and digit-separator spellings, except where a variable's row notes it takes plain digits only. For example, Claude Code reads `2e3` as 2000 and `64_000` as 64000.
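
For a variable that takes plain digits only, you can normalize these spellings yourself before setting it. A minimal sketch that covers the two forms above and may not match Claude Code's parser on other input; `to_plain_digits` is a hypothetical helper and assumes the value is a valid whole number.

```bash
# Hypothetical helper: drop digit separators, then expand scientific notation.
# Assumption: the input represents a whole number; there is no validation.
to_plain_digits() {
  printf '%.0f\n' "$(printf '%s' "$1" | tr -d '_')"
}

to_plain_digits "2e3"       # prints: 2000
to_plain_digits "64_000"    # prints: 64000
```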

> [!NOTE]
>
> For variables that turn a behavior on or off, set `1`, `true`, `yes`, or `on` to turn it on and `0`, `false`, `no`, or `off` to turn it off, in any casing.
>
> For some variables, Claude Code checks only whether they are set, so any non-empty value, including `0`, turns the behavior on. To turn the behavior off, unset the variable or set it to an empty value. These variables work that way:
>
> * `CLAUDE_CODE_DISABLE_NONESSENTIAL_TRAFFIC`
> * `DISABLE_TELEMETRY`
> * `DISABLE_ERROR_REPORTING`
> * `CLAUDE_CODE_TMUX_TRUECOLOR`
>
> Each variable's row also states its own rule.
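
The two rules give opposite results for `0`. A minimal sketch of both, not Claude Code's own parser: `parse_toggle` and `parse_presence` are hypothetical helpers.

```bash
# Hypothetical helper for on/off variables: match known words in any casing.
parse_toggle() {
  case "$(printf '%s' "$1" | tr '[:upper:]' '[:lower:]')" in
    1|true|yes|on)  echo "on" ;;
    0|false|no|off) echo "off" ;;
  esac
}

# Hypothetical helper for presence-only variables such as DISABLE_TELEMETRY:
# any non-empty value counts as on.
parse_presence() {
  if [ -n "$1" ]; then echo "on"; else echo "off"; fi
}

parse_toggle "TRUE"    # prints: on
parse_toggle "0"       # prints: off
parse_presence "0"     # prints: on
parse_presence ""      # prints: off
```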

| Variable | Purpose |
| :- | :- |
| `ANTHROPIC_API_KEY` | API key sent as `X-Api-Key` header. When set, this key is used instead of your Claude Pro, Max, Ultra, Team, or Enterprise subscription even if you are logged in. In non-interactive mode (`-p`), the key is always used when present. In interactive mode, you are prompted to approve the key once before it overrides your subscription. To use your subscription instead, run `unset ANTHROPIC_API_KEY` |
| `ANTHROPIC_AUTH_TOKEN` | Custom value for the `Authorization` header. Claude Code prefixes the value you set with `Bearer ` |
| `ANTHROPIC_AWS_API_KEY` | Workspace API key for [Claude Platform on AWS](/docs/en/claude-platform-on-aws), generated in the AWS Console. Sent as `x-api-key` and takes precedence over AWS SigV4 |
| `ANTHROPIC_AWS_BASE_URL` | Override the [Claude Platform on AWS](/docs/en/claude-platform-on-aws) endpoint URL. Use for custom regions or when routing through an [LLM gateway](/docs/en/llm-gateway). Defaults to `https://aws-external-anthropic.{region}.api.aws`. Claude Code resolves the region with the [same precedence as on Amazon Bedrock](/docs/en/amazon-bedrock#3-configure-claude-code) |
| `ANTHROPIC_AWS_WORKSPACE_ID` | Required for [Claude Platform on AWS](/docs/en/claude-platform-on-aws). Sent on every request as the `anthropic-workspace-id` header |
| `ANTHROPIC_BASE_URL` | Override the API endpoint to route requests through a proxy or gateway. For what happens when that gateway rejects MCP tool search, see [Tool search through an LLM gateway](/docs/en/mcp#tool-search-through-a-gateway). [Remote Control](/docs/en/remote-control#requirements) is disabled when this points at a host other than `api.anthropic.com`, matching its behavior on Amazon Bedrock, Google Cloud's Agent Platform, and Microsoft Foundry |
| `ANTHROPIC_BEDROCK_BASE_URL` | Override the Amazon Bedrock endpoint URL. Use for custom Amazon Bedrock endpoints or when routing through an [LLM gateway](/docs/en/llm-gateway). See [Amazon Bedrock](/docs/en/amazon-bedrock) |
| `ANTHROPIC_BEDROCK_MANTLE_BASE_URL` | Override the Amazon Bedrock Mantle endpoint URL. See [Mantle endpoint](/docs/en/amazon-bedrock#use-the-mantle-endpoint) |
| `ANTHROPIC_BEDROCK_REGION_PREFIX` | Cross-region inference profile prefix (`us`, `eu`, `apac`, `jp`, `au`, or `global`) Claude Code tries first instead of the one derived from the AWS region. Ignored in AWS GovCloud regions. Requires Claude Code v2.1.224 or later. See [Amazon Bedrock](/docs/en/amazon-bedrock#cross-region-inference-profile-prefixes) |
| `ANTHROPIC_BEDROCK_SERVICE_TIER` | Amazon Bedrock [service tier](https://docs.aws.amazon.com/bedrock/latest/userguide/service-tiers-inference.html) (`default`, `flex`, or `priority`). See [Amazon Bedrock](/docs/en/amazon-bedrock#service-tiers) |
| `ANTHROPIC_BETAS` | Comma-separated list of additional `anthropic-beta` header values to include in API requests. Claude Code already sends the beta headers it needs; use this to opt into an [Anthropic API beta](https://platform.claude.com/docs/en/api/beta-headers) before Claude Code adds native support. Unlike the [`--betas` flag](/docs/en/cli-reference#cli-flags), which requires API key authentication, this variable also works with a claude.ai subscription |
| `ANTHROPIC_CONFIG_DIR` | Override the path of the Anthropic configuration directory that contains your [Anthropic profiles](/docs/en/authentication#anthropic-profiles-and-federation-credentials) |
| `ANTHROPIC_CUSTOM_HEADERS` | Custom headers to add to requests (`Name: Value` format, newline-separated for multiple headers). If a name or value contains a character an HTTP header can't carry, such as a curly quote or a zero-width space, the request fails with an error that identifies the pair by position. Requires Claude Code v2.1.227 or later. [Invalid request header value](/docs/en/errors#invalid-request-header-value) lists the exact character set and where the check runs. A value that sets a credential, org or tenant, routing, or API-behavior header, such as `Authorization` or `Host`, counts as a [setting that needs approval](/docs/en/server-managed-settings#environment-variables-and-the-approval-dialog) when server-managed settings deliver it. From project or local settings, such a value follows the [rules for when `env` values apply](/docs/en/settings-reference#when-claude-code-applies-env-values) |
| `ANTHROPIC_CUSTOM_MODEL_OPTION` | Model ID to add as a custom entry in the `/model` picker. Use this to make a non-standard or gateway-specific model selectable without replacing built-in aliases. See [Model configuration](/docs/en/model-config#add-a-custom-model-option) |
| `ANTHROPIC_CUSTOM_MODEL_OPTION_DESCRIPTION` | Display description for the custom model entry in the `/model` picker. Defaults to `Custom model (<model-id>)` when not set |
| `ANTHROPIC_CUSTOM_MODEL_OPTION_NAME` | Display name for the custom model entry in the `/model` picker. When not set, the entry shows the model's name if Claude Code [recognizes the ID](/docs/en/model-config#customize-pinned-model-display-and-capabilities), and the model ID otherwise |
| `ANTHROPIC_CUSTOM_MODEL_OPTION_SUPPORTED_CAPABILITIES` | Comma-separated list of [capabilities](/docs/en/model-config#customize-pinned-model-display-and-capabilities) the custom model supports, for example `effort,thinking`. See [Model configuration](/docs/en/model-config#customize-pinned-model-display-and-capabilities) |
| `ANTHROPIC_DEFAULT_FABLE_MODEL` | Model ID that the `fable` alias resolves to, and the ID Claude Code recognizes as a Fable model for [automatic model fallback](/docs/en/model-config#automatic-model-fallback) on third-party providers. See [Model configuration](/docs/en/model-config#environment-variables) |
| `ANTHROPIC_DEFAULT_FABLE_MODEL_DESCRIPTION` | Display description for the pinned Fable model in the `/model` picker. When not set, the row shows a default description that begins `Custom Fable model`. See [Model configuration](/docs/en/model-config#customize-pinned-model-display-and-capabilities) |
| `ANTHROPIC_DEFAULT_FABLE_MODEL_NAME` | Display name for the pinned Fable model in the `/model` picker. When not set, the row shows the model's name if Claude Code recognizes the pinned ID, and the pinned ID otherwise. See [Model configuration](/docs/en/model-config#customize-pinned-model-display-and-capabilities) |
| `ANTHROPIC_DEFAULT_FABLE_MODEL_SUPPORTED_CAPABILITIES` | Comma-separated list of [capabilities](/docs/en/model-config#customize-pinned-model-display-and-capabilities) the pinned Fable model supports, for example `effort,thinking`. See [Model configuration](/docs/en/model-config#customize-pinned-model-display-and-capabilities) |
| `ANTHROPIC_DEFAULT_HAIKU_MODEL` | Model ID that the `haiku` alias resolves to, also used for [background functionality](/docs/en/costs#background-token-usage). See [Model configuration](/docs/en/model-config#environment-variables) |
| `ANTHROPIC_DEFAULT_HAIKU_MODEL_DESCRIPTION` | Display description for the pinned Haiku model in the `/model` picker. When not set, the row shows a default description that begins `Custom Haiku model`. See [Model configuration](/docs/en/model-config#customize-pinned-model-display-and-capabilities) |
| `ANTHROPIC_DEFAULT_HAIKU_MODEL_NAME` | Display name for the pinned Haiku model in the `/model` picker. When not set, the row shows the model's name if Claude Code recognizes the pinned ID, and the pinned ID otherwise. See [Model configuration](/docs/en/model-config#customize-pinned-model-display-and-capabilities) |
| `ANTHROPIC_DEFAULT_HAIKU_MODEL_SUPPORTED_CAPABILITIES` | Comma-separated list of [capabilities](/docs/en/model-config#customize-pinned-model-display-and-capabilities) the pinned Haiku model supports, for example `effort,thinking`. See [Model configuration](/docs/en/model-config#customize-pinned-model-display-and-capabilities) |
| `ANTHROPIC_DEFAULT_MODEL` | Model that new sessions start on by default. Requires Claude Code v2.1.236 or later. See [Set a default model for new sessions](/docs/en/model-config#set-a-default-model-for-new-sessions) |
| `ANTHROPIC_DEFAULT_OPUS_MODEL` | Model ID that the `opus` alias resolves to, and that `opusplan` uses while Plan Mode is active. See [Model configuration](/docs/en/model-config#environment-variables) |
| `ANTHROPIC_DEFAULT_OPUS_MODEL_DESCRIPTION` | Display description for the pinned Opus model in the `/model` picker. When not set, the row shows a default description that begins `Custom Opus model`. See [Model configuration](/docs/en/model-config#customize-pinned-model-display-and-capabilities) |
| `ANTHROPIC_DEFAULT_OPUS_MODEL_NAME` | Display name for the pinned Opus model in the `/model` picker. When not set, the row shows the model's name if Claude Code recognizes the pinned ID, and the pinned ID otherwise. See [Model configuration](/docs/en/model-config#customize-pinned-model-display-and-capabilities) |
| `ANTHROPIC_DEFAULT_OPUS_MODEL_SUPPORTED_CAPABILITIES` | Comma-separated list of [capabilities](/docs/en/model-config#customize-pinned-model-display-and-capabilities) the pinned Opus model supports, for example `effort,thinking`. See [Model configuration](/docs/en/model-config#customize-pinned-model-display-and-capabilities) |
| `ANTHROPIC_DEFAULT_SONNET_MODEL` | Model ID that the `sonnet` alias resolves to, and that `opusplan` uses when Plan Mode is not active. See [Model configuration](/docs/en/model-config#environment-variables) |
| `ANTHROPIC_DEFAULT_SONNET_MODEL_DESCRIPTION` | Display description for the pinned Sonnet model in the `/model` picker. When not set, the row shows a default description that begins `Custom Sonnet model`. See [Model configuration](/docs/en/model-config#customize-pinned-model-display-and-capabilities) |
| `ANTHROPIC_DEFAULT_SONNET_MODEL_NAME` | Display name for the pinned Sonnet model in the `/model` picker. When not set, the row shows the model's name if Claude Code recognizes the pinned ID, and the pinned ID otherwise. See [Model configuration](/docs/en/model-config#customize-pinned-model-display-and-capabilities) |
| `ANTHROPIC_DEFAULT_SONNET_MODEL_SUPPORTED_CAPABILITIES` | Comma-separated list of [capabilities](/docs/en/model-config#customize-pinned-model-display-and-capabilities) the pinned Sonnet model supports, for example `effort,thinking`. See [Model configuration](/docs/en/model-config#customize-pinned-model-display-and-capabilities) |
| `ANTHROPIC_FEDERATION_RULE_ID` | Federation rule ID for [Workload Identity Federation](https://platform.claude.com/docs/en/manage-claude/workload-identity-federation). Set it together with `ANTHROPIC_ORGANIZATION_ID`. See [authentication precedence](/docs/en/authentication#authentication-precedence) |
| `ANTHROPIC_FOUNDRY_API_KEY` | API key for Microsoft Foundry authentication (see [Microsoft Foundry](/docs/en/microsoft-foundry#use-an-api-key)) |
| `ANTHROPIC_FOUNDRY_AUTH_TOKEN` | Bearer token for Microsoft Foundry authentication, such as a Microsoft Entra access token. Claude Code sends it as the `Authorization: Bearer` header. Takes precedence over `ANTHROPIC_FOUNDRY_API_KEY` and over the Azure default credential chain. See [Microsoft Foundry](/docs/en/microsoft-foundry#use-a-bearer-token) |
| `ANTHROPIC_FOUNDRY_BASE_URL` | Full base URL for the Microsoft Foundry resource (for example, `https://my-resource.services.ai.azure.com/anthropic`). Alternative to `ANTHROPIC_FOUNDRY_RESOURCE` (see [Microsoft Foundry](/docs/en/microsoft-foundry)) |
| `ANTHROPIC_FOUNDRY_RESOURCE` | Microsoft Foundry resource name (for example, `my-resource`). Claude Code [refuses a URL or host name](/docs/en/errors#anthropic-foundry-resource-must-be-a-foundry-resource-name). Required if `ANTHROPIC_FOUNDRY_BASE_URL` is not set (see [Microsoft Foundry](/docs/en/microsoft-foundry)) |
| `ANTHROPIC_GOOGLE_CLOUD_BASE_URL` | Override the [Claude Models on Google Cloud (Anthropic managed)](/docs/en/claude-models-on-google-cloud-anthropic-managed) endpoint URL, for example when routing through an [LLM gateway](/docs/en/llm-gateway) |
| `ANTHROPIC_GOOGLE_CLOUD_LOCATION` | Google Cloud location that Claude Code puts in the [Claude Models on Google Cloud (Anthropic managed)](/docs/en/claude-models-on-google-cloud-anthropic-managed) request URL. Defaults to `global` |
| `ANTHROPIC_GOOGLE_CLOUD_PROJECT` | Google Cloud project ID for [Claude Models on Google Cloud (Anthropic managed)](/docs/en/claude-models-on-google-cloud-anthropic-managed) |
| `ANTHROPIC_GOOGLE_CLOUD_WORKSPACE_ID` | Workspace ID for [Claude Models on Google Cloud (Anthropic managed)](/docs/en/claude-models-on-google-cloud-anthropic-managed). Required, unless you're on v2.1.307 or later and `ANTHROPIC_GOOGLE_CLOUD_BASE_URL` is set |
| `ANTHROPIC_MODEL` | Name of the model setting to use (see [Model configuration](/docs/en/model-config#setting-your-model)) |
| `ANTHROPIC_ORGANIZATION_ID` | Organization ID for [Workload Identity Federation](https://platform.claude.com/docs/en/manage-claude/workload-identity-federation). Set it together with `ANTHROPIC_FEDERATION_RULE_ID`. See [authentication precedence](/docs/en/authentication#authentication-precedence) |
| `ANTHROPIC_PROFILE` | Name of the Anthropic profile to authenticate with, such as one created by [`ant auth login`](https://platform.claude.com/docs/en/cli-sdks-libraries/cli/authentication) or by [signing in to a Console account without an API key](/docs/en/authentication#sign-in-without-an-api-key). See [authentication precedence](/docs/en/authentication#authentication-precedence) |
| `ANTHROPIC_SMALL_FAST_MODEL` | \[DEPRECATED] Name of the [Haiku-class model for background tasks](/docs/en/costs) |
| `ANTHROPIC_SMALL_FAST_MODEL_AWS_REGION` | Override the AWS region for the Haiku-class model when using Amazon Bedrock or Amazon Bedrock Mantle. On Amazon Bedrock, this takes effect only when `ANTHROPIC_DEFAULT_HAIKU_MODEL` or the deprecated `ANTHROPIC_SMALL_FAST_MODEL` is also set, since Amazon Bedrock otherwise runs background tasks on the [default Sonnet model or the primary model](/docs/en/amazon-bedrock#4-pin-model-versions) in the session region |
| `ANTHROPIC_VERTEX_BASE_URL` | Override the endpoint URL for Google Cloud's Agent Platform. Use for custom endpoints or when routing through an [LLM gateway](/docs/en/llm-gateway). See [Google Cloud's Agent Platform](/docs/en/google-vertex-ai) |
| `ANTHROPIC_VERTEX_PROJECT_ID` | GCP project ID that Google Cloud's Agent Platform requests are addressed to. See [Configure GCP credentials](/docs/en/google-vertex-ai#3-configure-gcp-credentials) |
| `ANTHROPIC_WORKSPACE_ID` | Workspace ID for [Workload Identity Federation](https://platform.claude.com/docs/en/manage-claude/workload-identity-federation). Set this when your federation rule is scoped to more than one workspace so the token exchange knows which workspace to target |
| `API_FORCE_IDLE_TIMEOUT` | Override the 5-minute body idle timeout that aborts a streaming model response when no bytes arrive. Set to `0` to turn the timeout off, for example when a slow [gateway](/docs/en/llm-gateway) or local model pauses longer than 5 minutes between chunks, or `1` to keep it on for every provider. When unset, the timeout is active on providers other than the direct Anthropic API, [Claude Platform on AWS](/docs/en/claude-platform-on-aws), and Amazon Bedrock with `CLAUDE_ENABLE_BYTE_WATCHDOG_BEDROCK=1` set. The [stream watchdogs](/docs/en/network-config#streaming-idle-watchdogs) run independently of it and abort a long silent pause even when you set `0` here |
| `API_TIMEOUT_MS` | Time in milliseconds that each API request attempt has to receive its response headers. It doesn't limit how long a streaming response runs after that. The default is 600000, or 10 minutes, and the maximum is 2147483647. When you set a positive value, each attempt at a [non-streaming request](/docs/en/errors#streaming-response-ended-before-any-complete-data-was-received) has to finish within it. Increase this when requests time out on slow networks or when routing through a proxy. Set to `0` to remove this limit, which requires Claude Code v2.1.305 or later. With `0`, a non-streaming attempt still times out after 300 seconds in a local session |
| `AWS_BEARER_TOKEN_BEDROCK` | Amazon Bedrock API key for authentication (see [Amazon Bedrock API keys](https://aws.amazon.com/blogs/machine-learning/accelerate-ai-development-with-amazon-bedrock-api-keys/)) |
| `BASH_DEFAULT_BACKGROUND_TIMEOUT_MS` | Set above `1800000` milliseconds to raise the 30-minute default [time limit](/docs/en/tools-reference#raise-the-time-limit-for-background-commands) for background commands in unattended sessions. Foreground timeouts stay the same. The value is capped at the background maximum, 2 hours by default. Ignored in a `-p` run whose prompt you pass as text. Requires Claude Code v2.1.336 or later |
| `BASH_DEFAULT_TIMEOUT_MS` | Default timeout for a foreground Bash or PowerShell tool command, in milliseconds (default: 120000, or 2 minutes). A value above the [default time limit for background commands](/docs/en/tools-reference#time-limit-for-background-commands) replaces that default in unattended sessions. The background time limit requires Claude Code v2.1.285 or later |
| `BASH_MAX_OUTPUT_LENGTH` | Maximum number of characters of bash output that Claude Code reads back into a command's result (default: 30000; maximum: 150000). If you set the [`bashOutputMaxChars`](/docs/en/settings-reference#bashoutputmaxchars) setting, Claude Code ignores this variable. See [Output limits](/docs/en/tools-reference#output-limits) |
| `BASH_MAX_TIMEOUT_MS` | Maximum timeout the model can set for a foreground Bash or PowerShell tool command, in milliseconds (default: 600000, or 10 minutes). The effective ceiling is the larger of this and `BASH_DEFAULT_TIMEOUT_MS`. An effective ceiling longer than 2 hours also becomes the maximum [time limit for background commands](/docs/en/tools-reference#time-limit-for-background-commands) in unattended sessions. The background time limit requires Claude Code v2.1.285 or later |
| `BETA_TRACING_ENDPOINT` | OTLP/HTTP endpoint for [detailed beta tracing](/docs/en/monitoring-usage#traces-beta): with `ENABLE_BETA_TRACING_DETAILED=1`, logs and traces go there instead of to the configured exporters. Set it in your shell, user settings, or managed settings. Ignored in [project and local settings](/docs/en/settings-reference#variables-claude-code-ignores-in-env) |
| `CCR_FORCE_BUNDLE` | Set to `1` to force [`claude --cloud`](/docs/en/claude-code-on-the-web#send-local-repositories-without-github) to bundle and upload your local repository. Requires [feature-flag fetching](#features-that-need-feature-flag-fetching) |
| `CLAUDECODE` | Claude Code sets this to `1` in the subprocesses it spawns (Bash and PowerShell tools, tmux sessions, [hook](/docs/en/hooks) commands, [status line](/docs/en/statusline) commands, stdio [MCP server](/docs/en/mcp) subprocesses). IDE extensions also set it in their integrated terminals. Read it to detect when a script is running inside a subprocess spawned by Claude Code. To check whether the current process was spawned directly by a tool call or hook, rather than inside a stdio MCP server that Claude Code started, use `CLAUDE_CODE_CHILD_SESSION` instead |
| `CLAUDE_AGENT_SDK_DISABLE_BUILTIN_AGENTS` | Set to `1` to disable all built-in [subagent](/docs/en/sub-agents) types such as Explore and Plan. Only applies in non-interactive mode (the `-p` flag). Useful for SDK users who want a blank slate. This also removes `general-purpose`, the subagent Claude Code runs when an Agent tool call omits `subagent_type`. Such a call then fails with [`subagent_type is required`](/docs/en/errors#subagent-type-is-required) |
| `CLAUDE_AGENT_SDK_MCP_NO_PREFIX` | Set to `1` to skip the `mcp__<server>__` prefix on tool names from SDK-created MCP servers. Tools use their original names. SDK usage only |
| `CLAUDE_ASYNC_AGENT_STALL_TIMEOUT_MS` | Stall timeout in milliseconds for subagents. Also covers [workflow agents](/docs/en/workflows#when-an-agent-stalls-and-restarts) on Claude Code v2.1.286 or later. Default `600000` (10 minutes); if you raise `CLAUDE_STREAM_IDLE_TIMEOUT_MS` while the stream watchdog is on, the default rises with it, as [Handle slow or stalled API responses](/docs/en/agent-sdk/typescript#handle-slow-or-stalled-api-responses) describes |
| `CLAUDE_AUTOCOMPACT_PCT_OVERRIDE` | Set the percentage (1-100) of the auto-compact window at which auto-compaction triggers. Lower values compact earlier in that window, and higher values are capped at the window's default threshold. It applies only in sessions that [compact before the model's context limit](/docs/en/model-config#context-window-and-auto-compaction). On [native 1M models](/docs/en/model-config#default-auto-compact-thresholds) outside cloud sessions, it makes the default window 1M. Applies to both main conversations and subagents |
| `CLAUDE_AUTO_BACKGROUND_TASKS` | Set to `1` to force-enable automatic backgrounding of long-running agent tasks. When enabled, a [subagent](/docs/en/sub-agents#run-subagents-in-foreground-or-background) moves to the background after running for approximately two minutes. If Claude queued a tool call such as a file edit behind the subagent, the subagent finishes in the foreground before that call starts. Also enables [automatic backgrounding of long MCP tool calls](/docs/en/mcp#automatic-backgrounding-of-long-tool-calls) in non-interactive mode on Claude Code v2.1.212 or later |
| `CLAUDE_AX_ANNOUNCEMENT_HOLD_MS` | In [screen reader mode](/docs/en/accessibility), how many milliseconds the screen stops updating after you approve a plan. Default `1000`. Claude Code caps the hold at `10000`. Ignored in [project and local settings](/docs/en/settings-reference#variables-claude-code-ignores-in-env). Requires Claude Code v2.1.288 or later |
| `CLAUDE_AX_PREPARK_MS` | In [screen reader mode](/docs/en/accessibility), how many milliseconds Claude Code waits before it writes a new or changed line. Default `0`, so Claude Code doesn't wait. Before v2.1.287, the default was `50`. Claude Code caps the wait at `5000`. Ignored in [project and local settings](/docs/en/settings-reference#variables-claude-code-ignores-in-env). Requires Claude Code v2.1.233 or later |
| `CLAUDE_AX_SCREEN_READER` | Set to `1` to render screen-reader-friendly output: flat text without decorative borders or animations. Set to `0` to force screen reader mode off even when [`axScreenReader`](/docs/en/settings-reference#axscreenreader) is `true`. The [`--ax-screen-reader`](/docs/en/cli-reference#cli-flags) flag takes precedence. Ignored in [project and local settings](/docs/en/settings-reference#variables-claude-code-ignores-in-env). Requires Claude Code v2.1.181 or later |
| `CLAUDE_AX_STARTUP_QUIET_MS` | In [screen reader mode](/docs/en/accessibility), how many milliseconds Claude Code holds the first interface render after the startup confirmation line. Your screen reader can then speak the line in full before new output interrupts it. Default `3000`. Set to `0` to render immediately. Claude Code caps the hold at `600000` (10 minutes). Your first keystroke ends the hold early. Ignored in [project and local settings](/docs/en/settings-reference#variables-claude-code-ignores-in-env). Requires Claude Code v2.1.217 or later |
| `CLAUDE_BASH_MAINTAIN_PROJECT_WORKING_DIR` | Return to the original working directory after each Bash or PowerShell command in the main session |
| `CLAUDE_BYTE_STREAM_IDLE_TIMEOUT_MS` | Timeout in milliseconds for the byte-level streaming idle watchdog; when set, it takes precedence over `CLAUDE_STREAM_IDLE_TIMEOUT_MS` for that watchdog and leaves the event-level watchdog unchanged. Claude Code clamps this variable to between 10 seconds and 30 minutes |
| `CLAUDE_CLIENT_PRESENCE_FILE` | Path to a file that an external tool, such as a screen-lock listener, creates when you unlock your screen and deletes when you lock it. While the file exists, Claude Code skips [Remote Control mobile push notifications](/docs/en/remote-control#mobile-push-notifications) for permission prompts and questions, except in [server mode](/docs/en/remote-control#start-a-remote-control-session). Requires Claude Code v2.1.181 or later |
| `CLAUDE_CODE_ACCESSIBILITY` | Set to `1` to keep the native terminal cursor visible and disable the inverted-text cursor indicator. Allows screen magnifiers like macOS Zoom to track cursor position |
| `CLAUDE_CODE_ADDITIONAL_DIRECTORIES_CLAUDE_MD` | Set to `1` to load memory files from directories specified with `--add-dir`. Loads `CLAUDE.md`, `.claude/CLAUDE.md`, `.claude/rules/*.md`, and `CLAUDE.local.md`. By default, additional directories do not load memory files |
| `CLAUDE_CODE_ALT_SCREEN_FULL_REPAINT` | Set to `1` to repaint the entire screen on every frame in [fullscreen rendering](/docs/en/fullscreen) instead of sending incremental updates. Use this if fullscreen mode shows stale or misplaced text fragments. Claude Code enables this automatically for background sessions and [agent view](/docs/en/agent-view) on Windows |
| `CLAUDE_CODE_ALWAYS_ENABLE_EFFORT` | Set to `1` to send the [effort](/docs/en/model-config#adjust-effort-level) parameter with every request, even when Claude Code does not recognize the model ID as effort-capable. Use this when routing through an [LLM gateway](/docs/en/llm-gateway) or third-party provider that serves models under custom identifiers. Models that reject the effort parameter at the API, including Claude Opus 4.1, Claude Sonnet 4.5, Claude Haiku 4.5, and earlier models, are still excluded so requests do not fail |
| `CLAUDE_CODE_API_KEY_HELPER_TTL_MS` | Interval in milliseconds at which Claude Code refreshes credentials when you use [`apiKeyHelper`](/docs/en/settings-reference#apikeyhelper) |
| `CLAUDE_CODE_ARTIFACT_AUTO_OPEN` | Set to `0` to stop Claude Code from opening the browser automatically when a new [artifact](/docs/en/artifacts#create-an-artifact) is published |
| `CLAUDE_CODE_ARTIFACT_COMMENTS` | Set to `0` to stop Claude Code from watching for [comments on an artifact](/docs/en/artifacts#collect-comments-on-an-artifact) and to stop the [`Artifact` tool](/docs/en/tools-reference) from reading and replying to them. Has no effect when `CLAUDE_CODE_DISABLE_NONESSENTIAL_TRAFFIC` has [turned artifacts off](/docs/en/artifacts#availability). Requires Claude Code v2.1.221 or later |
| `CLAUDE_CODE_ARTIFACT_COMMENTS_AUTOREACT` | Set to `0` to stop Claude from [replying on its own to comments sent to it](/docs/en/artifacts#let-claude-reply-to-comments-on-its-own). Requires Claude Code v2.1.228 or later |
| `CLAUDE_CODE_ARTIFACT_PUBLISH_EDITS` | Set to `0` to stop Claude from [applying small changes](/docs/en/artifacts#turn-off-one-step-artifact-updates) to an artifact's local file as part of publishing it. Requires Claude Code v2.1.300 or later |
| `CLAUDE_CODE_ATTRIBUTION_HEADER` | Set to `0` to omit the [attribution block](/docs/en/llm-gateway-protocol#system-prompt-attribution-block), which carries the client version and a prompt fingerprint, from the start of the system prompt. Caching on a direct connection to the Anthropic API is unaffected either way. In some direct-connection setups, Claude Code keeps the block on [auto mode](/docs/en/permission-modes#eliminate-prompts-with-auto-mode) classifier requests even when you set `0`. See [System prompt attribution block](/docs/en/llm-gateway-protocol#system-prompt-attribution-block) for the connections and credentials this covers. Before v2.1.181, the block included a per-request token on custom base URLs and Microsoft Foundry connections. On those versions, set this variable to `0` when your LLM gateway caches on the request body or forwards requests to a third-party provider, or when you connect to Microsoft Foundry directly |
| `CLAUDE_CODE_ATTRIBUTION_PROJECT` | UUID or ID of the claude.ai Project your usage is reported under. Set it in the launch environment. Takes precedence over [`/project`](/docs/en/settings-reference#set-the-claude-ai-project-for-a-session), [`attributionProject`](/docs/en/settings-reference#attributionproject), and your organization's default, and is sent under the same conditions as the `attributionProject` setting. Requires Claude Code v2.1.305 or later |
| `CLAUDE_CODE_AUTO_BACKGROUND_TIMEOUT_MS` | Milliseconds after which a foreground Bash or PowerShell command in the main conversation [moves to the background](/docs/en/tools-reference#foreground-commands-that-move-to-the-background), if that's sooner than the command's timeout. Unset by default. The minimum is `2000` |
| `CLAUDE_CODE_AUTO_BACKGROUND_WORKER_CHECKIN_SECONDS` | Removed in v2.1.283. Use `CLAUDE_CODE_WORKER_CHECKIN_SCHEDULE` instead |
| `CLAUDE_CODE_AUTO_COMPACT_WINDOW` | Set the auto-compact window, which is how full the context gets before compaction, to a token count of `100000` or more. Suffixed values such as `200k` require v2.1.304 or later. For precedence over the other ways to set the window, see [Set the auto-compact window](/docs/en/model-config#set-the-auto-compact-window) |
| `CLAUDE_CODE_AUTO_CONNECT_IDE` | Override automatic [IDE connection](/docs/en/vs-code-settings#run-cli-in-vs-code). By default, Claude Code connects automatically when launched inside a supported IDE's integrated terminal. Set to `false` to prevent this. Set to `true` to force a connection attempt when auto-detection fails, such as when tmux obscures the parent terminal. Takes precedence over the [`autoConnectIde`](/docs/en/settings-reference#autoconnectide) global config setting |
| `CLAUDE_CODE_AUTO_MODE_MODEL` | Sets the model for the classifier requests Claude Code sends in [auto mode](/docs/en/permission-modes#eliminate-prompts-with-auto-mode). Use a full model ID such as `claude-sonnet-4-6`. For the cases where Claude Code ignores it, see [Choose the classifier model](/docs/en/permission-modes#choose-the-classifier-model). Requires Claude Code v2.1.302 or later |
| `CLAUDE_CODE_AUTO_MODE_SERVER` | Controls whether Claude Code asks the server to [review auto mode actions](/docs/en/permission-modes#server-side-classifier-review). Set to `0` to stop asking the server. From February 16, 2027, v2.1.345 or later [ignores the `0` outside cloud sessions](/docs/en/auto-mode-classifier-billing#when-the-fallback-ends). Requires Claude Code v2.1.271 or later, or v2.1.281 or later on a direct connection to the Anthropic API. If your self-hosted runners run PR Steward, see [what PR Steward needs from them](/docs/en/pr-steward-setup#run-pr-steward-in-a-self-hosted-environment) |
| `CLAUDE_CODE_AUTOMOUNT_ROOTS` | List of automount root folders that Claude Code skips when it searches the folders above your working directory for files such as `CLAUDE.md`, skills, and `.mcp.json`. Set it when those lookups wait on your automounter. Separate multiple paths with `:` on Unix or `;` on Windows, and give each as an absolute path that contains no symlink. Requires Claude Code v2.1.323 or later |
| `CLAUDE_CODE_AWS_CHAIN_RESOLVE_TIMEOUT_MS` | Time in milliseconds Claude Code waits for the AWS default credential provider chain to produce credentials before the request fails with [`AWS default-chain credential resolve timed out`](/docs/en/errors#aws-default-chain-credential-resolve-timed-out) (default: `60000`). Raise it when a step in your chain legitimately needs longer, such as a browser-based SSO sign-in with MFA through a wrapper like `aws-vault`. Applies on Amazon Bedrock, [Claude Platform on AWS](/docs/en/claude-platform-on-aws), and the [Mantle endpoint](/docs/en/amazon-bedrock#use-the-mantle-endpoint). See [credential caching and resolution timeout](/docs/en/amazon-bedrock#credential-caching-and-resolution-timeout). Requires Claude Code v2.1.207 or later |
| `CLAUDE_CODE_BASH_EDIT_DIFF` | Set to `0` to turn off the [diff of the files that changed while a Bash command ran](/docs/en/hooks#bash), or `1` to record it in every permission mode. Takes precedence over the [`bashEditDiffEnabled`](/docs/en/settings-reference#basheditdiffenabled) setting. Requires Claude Code v2.1.269 or later |
| `CLAUDE_CODE_BG_TASKS_REPORT_RUNNING` | Set to `0` to make a non-interactive session report an idle status to its host at every turn end, even while background work is still running. By default, the session keeps reporting a running status past turn end while background work such as a background agent or a [workflow](/docs/en/workflows) run is still live. This keeps a host that watches the status, such as a remote session list, from announcing that Claude is waiting for your input mid-work. Background shell commands, such as a dev server, don't hold the running status. The running-status default and the `0` opt-out require Claude Code v2.1.269 or later; on earlier versions, set `1` to hold the running status |
| `CLAUDE_CODE_BRIDGE_SESSION_ID` | Set automatically in Bash tool and [hook command](/docs/en/hooks) subprocesses while the session has an active [Remote Control](/docs/en/remote-control) connection, and removed when the connection ends. The value is the session's ID in `session_` form, the same identifier that appears in the session's `claude.ai/code` URL, so a script can link back to the session that ran it. Requires Claude Code v2.1.199 or later. In [cloud sessions](/docs/en/claude-code-on-the-web), read `CLAUDE_CODE_REMOTE_SESSION_ID` instead |
| `CLAUDE_CODE_BS_AS_CTRL_BACKSPACE` | Set to `0` to make Claude Code read the `0x08` byte, also written `^H`, as plain Backspace, or `1` to read it as Ctrl+Backspace. Either value replaces the platform default. By default, Claude Code reads the byte as Ctrl+Backspace on Windows, except when `TERM_PROGRAM` is `mintty` or `TERM` is `cygwin`, and as plain Backspace on macOS and Linux. Set it to `0` in a Windows terminal where [Backspace deletes a whole word](/docs/en/terminal-config#fix-backspace-deleting-a-whole-word-on-windows) |
| `CLAUDE_CODE_CERT_STORE` | Comma-separated list of CA certificate sources for TLS connections. `bundled` is the Mozilla CA set shipped with Claude Code. `system` is the operating system trust store, read only on runtimes with `tls.getCACertificates`: the native binary, or Node 22.15 or later for npm installs. See [CA certificate store](/docs/en/network-config#ca-certificate-store). Default is `bundled,system` |
| `CLAUDE_CODE_CHILD_SESSION` | Set automatically to `1` in subprocesses Claude Code spawns via the Bash, PowerShell, and Monitor tools, [hook](/docs/en/hooks) commands, and [status line](/docs/en/statusline) commands. Not set for stdio [MCP server](/docs/en/mcp) subprocesses. Requires Claude Code v2.1.172 or later |
| `CLAUDE_CODE_CLIENT_CERT` | Path to the client certificate file for mTLS authentication |
| `CLAUDE_CODE_CLIENT_KEY` | Path to the client private key file for mTLS authentication |
| `CLAUDE_CODE_CLIENT_KEY_PASSPHRASE` | Optional passphrase for an encrypted `CLAUDE_CODE_CLIENT_KEY` file |
| `CLAUDE_CODE_CONFIG_LOCK_WAIT_MS` | Time in milliseconds that a command adding or removing a `user` or `local` scope MCP server, such as `claude mcp add`, keeps trying to acquire the lock on `~/.claude.json` before it [fails](/docs/en/errors#mcp-server-was-not-saved-or-removed). When unset, the command waits about 10 to 20 seconds; a value shorter than that has no effect. Requires Claude Code v2.1.318 or later |
| `CLAUDE_CODE_CONNECT_TIMEOUT_MS` | Removed in v2.1.186 and now a no-op. Previously set a separate timeout for the connect, TLS, and response-header phase of a streaming API request. Use `API_TIMEOUT_MS` instead. For the response-header phase of a streaming request, see `CLAUDE_STREAM_FIRST_BYTE_TIMEOUT_MS` |
| `CLAUDE_CODE_CUSTOM_HEADERS_HELPER_TTL_MS` | Interval in milliseconds after which Claude Code refreshes the headers from [`customHeadersHelper`](/docs/en/settings-reference#customheadershelper). Defaults to `300000`, or five minutes. Requires Claude Code v2.1.341 or later |
| `CLAUDE_CODE_DEBUG_LOGS_DIR` | Override the debug log file path. Requires debug mode to be enabled separately via `--debug`, `/debug`, or the `DEBUG` environment variable. The [`--debug-file`](/docs/en/cli-reference#cli-flags) flag sets the path and enables debug mode at once. Defaults to `~/.claude/debug/<session-id>.txt` |
| `CLAUDE_CODE_DEBUG_LOG_LEVEL` | Minimum log level written to the debug log file. Values: `verbose`, `debug` (default), `info`, `warn`, `error`. Set to `verbose` to include high-volume diagnostics like full status line command output, or raise to `error` to reduce noise |
| `CLAUDE_CODE_DIM_BEHIND_DIALOGS` | Set to `0` to keep the conversation at full brightness behind command dialogs such as `/model` in [fullscreen rendering](/docs/en/fullscreen), or `1` to dim it unless `CLAUDE_CODE_ACCESSIBILITY` is `1`. Requires Claude Code v2.1.346 or later |
| `CLAUDE_CODE_DISABLE_1M_CONTEXT` | Set to `1` to turn off [1M context window](/docs/en/model-config#extended-context) support. Claude Code removes `[1m]` model variants from the model picker and holds models that run with the 1M window by default to a 200K window. See [Turn off 1M context](/docs/en/model-config#turn-off-1m-context). Useful for enterprise environments with compliance requirements. For its role in correcting the window for an unrecognized `[1m]` model ID, see [Correct the window for a gateway or custom model ID](/docs/en/model-config#correct-the-window-for-a-gateway-or-custom-model-id) |
| `CLAUDE_CODE_DISABLE_ACCOUNT_DIALOG` | Set to `1` to turn off the "This session belongs to another account" [dialog](/docs/en/sessions#session-owner-dialog). When you continue a session started under another account or organization, your current account receives the session's history, including the contents of files Claude read. Claude Code ignores this variable in project and local settings. Requires Claude Code v2.1.337 or later |
| `CLAUDE_CODE_DISABLE_ADAPTIVE_THINKING` | Set to `1` to disable [adaptive reasoning](/docs/en/model-config#adjust-effort-level) on Opus 4.6 and Sonnet 4.6 and fall back to the fixed thinking budget controlled by `MAX_THINKING_TOKENS`. Has no effect on [Fable models](/docs/en/model-config#extended-thinking), Sonnet 5 and later, Haiku 5.5, or Opus 4.7 and later, which always use adaptive reasoning |
| `CLAUDE_CODE_DISABLE_ADVISOR_TOOL` | Set to `1` to disable the [advisor tool](/docs/en/advisor). The `/advisor` command becomes unavailable, any configured `advisorModel` is ignored, and the `--advisor` flag is accepted but has no effect, so existing scripts that pass it continue to work without errors |
| `CLAUDE_CODE_DISABLE_AGENT_PROGRESS_SUMMARIES` | Set to `1` to stop the requests that write [subagents](/docs/en/sub-agents)' progress summaries, such as "Running auth module tests". Those requests have `query_source` set to `agent_summary` in the [API request event](/docs/en/monitoring-usage#api-request-event). Subagents keep working without them. Overrides [`agentProgressSummaries`](/docs/en/agent-sdk/typescript#options): Agent SDK apps passing `true` get subagents' `task_progress` events without the `summary` field. Requires Claude Code v2.1.318 or later |
| `CLAUDE_CODE_DISABLE_AGENT_VIEW` | Set to `1` to turn off [background agents and agent view](/docs/en/agent-view): `claude agents`, `--bg`, `/background`, and the on-demand supervisor. Equivalent to the [`disableAgentView`](/docs/en/settings-reference#disableagentview) setting |
| `CLAUDE_CODE_DISABLE_ALTERNATE_SCREEN` | Set to `1` to disable [fullscreen rendering](/docs/en/fullscreen) and use the classic main-screen renderer. The conversation stays in your terminal's native scrollback so `Cmd+f` and tmux copy mode work as usual. Takes precedence over `CLAUDE_CODE_NO_FLICKER` and the [`tui`](/docs/en/settings-reference#tui) setting. You can also switch with `/tui default`. Does not apply to background sessions opened from [agent view](/docs/en/agent-view), which always use fullscreen rendering |
| `CLAUDE_CODE_DISABLE_ARTIFACT` | Set to `1` to turn off the [Artifact](/docs/en/artifacts) tool, which publishes session output as a private web page on claude.ai. Once you set it, no settings file turns the tool back on. To turn the tool off from a settings file instead, set [`enableArtifact`](/docs/en/settings-reference#enableartifact) to `false`; the deprecated [`disableArtifact`](/docs/en/settings-reference#disableartifact) key also turns it off |
| `CLAUDE_CODE_DISABLE_ATTACHMENTS` | Set to `1` to disable attachment processing. File mentions with `@` syntax are sent as plain text instead of being expanded into file content. Ignored in [project and local settings](/docs/en/settings-reference#variables-claude-code-ignores-in-env) |
| `CLAUDE_CODE_DISABLE_AUTH_REFRESH_LOCK` | Set to `1` to make a Claude Code process run its [`gcpAuthRefresh`](/docs/en/settings-reference#gcpauthrefresh) or [`awsAuthRefresh`](/docs/en/settings-reference#awsauthrefresh) command itself instead of waiting while another process runs it. Requires Claude Code v2.1.286 or later |
| `CLAUDE_CODE_DISABLE_AUTO_MEMORY` | Set to `1` to disable [auto memory](/docs/en/memory#auto-memory). Set to `0` to force auto memory on even when [`autoMemoryEnabled: false`](/docs/en/settings-reference#automemoryenabled) would otherwise disable it. When disabled, Claude does not create or load auto memory files |
| `CLAUDE_CODE_DISABLE_BACKGROUND_TASKS` | Set to `1` to remove the `run_in_background` parameter from the Bash, PowerShell, and subagent tools and to turn off the Ctrl+B shortcut and background runs of [forked skills](/docs/en/skills#run-skills-in-a-subagent). Claude Code then also stops moving subagents, long MCP tool calls, and timed-out shell commands to the background automatically. [MCP tasks](/docs/en/mcp#make-claude-wait-for-the-result-of-an-mcp-task) and the [Monitor tool](/docs/en/tools-reference#monitor-tool) still run in the background. To turn off [background sessions](/docs/en/agent-view#turn-off-agent-view) too, set `CLAUDE_CODE_DISABLE_AGENT_VIEW` to `1` |
| `CLAUDE_CODE_DISABLE_BEDROCK_CONTENT_TYPE_DEFAULT` | Set to `1` to stop Claude Code from treating an [Amazon Bedrock](/docs/en/amazon-bedrock) streaming response with a missing or empty `Content-Type` header as Amazon Bedrock's binary event stream. By default, Claude Code assumes a gateway dropped the header from an otherwise unmodified response, so it decodes the body and streaming keeps working. Set this only for a gateway that also re-emits the stream as server-sent events; Claude Code then reads the header-less body as server-sent events instead. Requires Claude Code v2.1.239 or later |
| `CLAUDE_CODE_DISABLE_BEDROCK_CONTENT_TYPE_GUARD` | Set to `1` to skip the check that an [Amazon Bedrock](/docs/en/amazon-bedrock) streaming response carries the `application/vnd.amazon.eventstream` content type. Without this variable, when a response carries a different content type, Claude Code fails the request with an error naming that type. That error means a [gateway or proxy is transforming the response](/docs/en/amazon-bedrock#streaming-errors-behind-a-gateway-or-proxy). Configure the gateway to forward the `Content-Type` header and body unmodified rather than setting this variable. Requires Claude Code v2.1.208 or later |
| `CLAUDE_CODE_DISABLE_BG_EXIT_HANDOFF` | Set to `1` to stop the background shell commands started by a [background session's](/docs/en/agent-view) process when the [supervisor](/docs/en/agent-view#the-supervisor-process) stops, restarts, or updates that process. By default, the commands carry over to the session's next process. Backgrounding a session with `←` or [`/background`](/docs/en/agent-view#from-inside-a-session) still carries in-flight background work over. Requires Claude Code v2.1.196 or later |
| `CLAUDE_CODE_DISABLE_BG_SHELL_PRESSURE_REAP` | Set to `1` to stop Claude Code from terminating [background shell commands](/docs/en/interactive-mode#background-bash-commands) under memory pressure. By default, on macOS and Linux, Claude Code terminates background shells when the operating system reports critical memory pressure and the session has been idle for 30 minutes with no turn or subagent running. Windows has no memory-pressure signal, so this variable has no effect there. Requires Claude Code v2.1.193 or later |
| `CLAUDE_CODE_DISABLE_BG_STABLE_PATH` | On macOS with the native installer, set to `1` to run each [background session's](/docs/en/agent-view) host process from the installed binary, not `~/.local/share/claude/ClaudeCode.app`. macOS may then ask again for permissions such as [folder access](/docs/en/agent-view#background-sessions-can’t-read-desktop-documents-or-downloads-on-macos), including after each update. Set it in the [`env` block](#in-settings-files) of user settings, a managed settings file, or an MDM policy, not your shell. Requires Claude Code v2.1.295 or later |
| `CLAUDE_CODE_DISABLE_BUNDLED_SKILLS` | Set to `1` to remove [bundled skills](/docs/en/skills#bundled-skills) and [bundled workflows](/docs/en/workflows#bundled-workflows). Built-in commands like `/init` stay typable but are hidden from the model. `/doctor` stays typable like the built-in commands; hide it with `DISABLE_DOCTOR_COMMAND` instead. Skills from installed plugins, `.claude/skills/`, and `.claude/commands/` are unaffected. Equivalent to the [`disableBundledSkills`](/docs/en/settings-reference#disablebundledskills) setting |
| `CLAUDE_CODE_DISABLE_CFC_PROMPT` | For hosts that embed Claude Code and supply their own browser guidance. Set to `1` to keep the [Claude in Chrome](/docs/en/chrome) browser tools available while omitting the Chrome section of the system prompt and the `/claude-in-chrome` [bundled skill](/docs/en/skills#bundled-skills). In VS Code, the extension at v2.1.314 or later also leaves the Claude in Chrome instructions out of a session's messages. Requires Claude Code v2.1.257 or later |
| `CLAUDE_CODE_DISABLE_CLAUDE_MDS` | Set to `1` to prevent loading any `CLAUDE.md` memory files into context, including user, project, and auto memory files |
| `CLAUDE_CODE_DISABLE_CRON` | Set to `1` to disable [session-scoped scheduled tasks](/docs/en/scheduled-tasks#disable-scheduled-tasks). The `/loop` skill and `CronCreate` become unavailable and any already-scheduled tasks stop firing, including tasks that are already running mid-session |
| `CLAUDE_CODE_DISABLE_DANGEROUS_RM_TIMEOUT` | Set to `1` to turn off the `auto` and `bypassPermissions` [time limit and denials](/docs/en/permission-modes#time-limits-and-denials-in-auto-and-bypasspermissions-modes) on critical-path removals. These removals then go to the classifier in `auto` mode, and get an untimed prompt in `bypassPermissions` mode wherever Claude Code can show one. Set it in the environment that launches Claude Code, since Claude Code ignores a copy delivered through a settings `env` block. Requires Claude Code v2.1.281 or later |
| `CLAUDE_CODE_DISABLE_DEFERRED_TOOL_RESUME` | Set to `1` to skip a [deferred tool call](/docs/en/hooks#defer-a-tool-call-for-later) when you resume or continue with `-p`. Claude can still repeat the call. Ignored in a settings `env` block. Requires Claude Code v2.1.328 or later |
| `CLAUDE_CODE_DISABLE_EARLY_KEY_GUARD` | When a [mod](/docs/en/plugins/mods/overview)'s pane fills the terminal, a prompt that asks you a question over it ignores most keys until you pause typing, except in [screen reader mode](/docs/en/accessibility). Set to `1` to turn off that wait. Ignored in [project and local settings](/docs/en/settings-reference#variables-claude-code-ignores-in-env). Requires Claude Code v2.1.334 or later |
| `CLAUDE_CODE_DISABLE_EXPERIMENTAL_BETAS` | Set to `1` to strip pre-release `anthropic-beta` request headers, the body fields that pair with them, and beta tool-schema fields such as `defer_loading` and `eager_input_streaming` from API requests. Use this when a proxy gateway rejects requests with an `Unexpected value(s)` error for the `anthropic-beta` header or an `Extra inputs are not permitted` error. [Disable pre-release capabilities](/docs/en/llm-gateway-protocol#disable-pre-release-capabilities) lists what the variable removes, including [MCP tool search](/docs/en/mcp#scale-with-mcp-tool-search), and what Claude Code keeps sending |
| `CLAUDE_CODE_DISABLE_EXPLORE_PLAN_AGENTS` | Set to `1` to disable the built-in [Explore and Plan subagents](/docs/en/sub-agents#built-in-subagents). Claude explores with its search tools or the general-purpose subagent instead. To remove every built-in subagent type in the Agent SDK or non-interactive mode, use `CLAUDE_AGENT_SDK_DISABLE_BUILTIN_AGENTS` instead. Requires Claude Code v2.1.198 or later |
| `CLAUDE_CODE_DISABLE_FAST_MODE` | Set to `1` to disable [fast mode](/docs/en/fast-mode) |
| `CLAUDE_CODE_DISABLE_FEATURE_FLAGS` | Set to `1` to turn off feature-flag fetching. Requires Claude Code v2.1.319 or later. With this variable set, [Remote Control](/docs/en/remote-control#requirements) and the other [features that need feature-flag fetching](#features-that-need-feature-flag-fetching) are unavailable. Telemetry event logging stays on unless `DISABLE_TELEMETRY` is also set. The older name, `DISABLE_GROWTHBOOK`, still works, and it is the only one that v2.1.124 through v2.1.318 read |
| `CLAUDE_CODE_DISABLE_FEEDBACK_SURVEY` | Set to `1` to disable the "How is Claude doing?" session quality surveys. Surveys are also disabled when `DISABLE_TELEMETRY`, `DO_NOT_TRACK`, or `CLAUDE_CODE_DISABLE_NONESSENTIAL_TRAFFIC` is set, unless `CLAUDE_CODE_ENABLE_FEEDBACK_SURVEY_FOR_OTEL` opts back in. To set a sample rate instead of disabling outright, use the [`feedbackSurveyRate`](/docs/en/settings-reference#feedbacksurveyrate) setting. See [Session quality surveys](/docs/en/data-usage#session-quality-surveys) |
| `CLAUDE_CODE_DISABLE_FILE_CHECKPOINTING` | Set to `1` to disable file [checkpointing](/docs/en/checkpointing). The `/rewind` command will not be able to restore code changes. Overrides the [`fileCheckpointingEnabled`](/docs/en/settings-reference#filecheckpointingenabled) setting |
| `CLAUDE_CODE_DISABLE_FILE_MENTIONS` | Set to `1` to stop Claude Code from expanding [`@` mentions](/docs/en/common-workflows#reference-files-and-directories) of files and directories. Claude instead gets the mentioned paths with a note to read them using its file tools. Ignored in [project and local settings](/docs/en/settings-reference#variables-claude-code-ignores-in-env). Requires Claude Code v2.1.299 or later |
| `CLAUDE_CODE_DISABLE_GIT_INSTRUCTIONS` | Set to `1` to remove built-in commit and PR workflow instructions and the git status snapshot from Claude's context. Useful when using your own git workflow skills. Takes precedence over the [`includeGitInstructions`](/docs/en/settings-reference#includegitinstructions) setting when set |
| `CLAUDE_CODE_DISABLE_INLINE_SHELL_RM_PROMPT` | Set to `1` to stop Claude Code from reading scripts passed to a shell with `-c`, such as `bash -c 'rm -rf ~'`, for [critical-path](/docs/en/permission-modes#removals-inside-nested-commands-and-inline-scripts) removals. Claude Code still checks the shell variable and positional parameter targets in those scripts, and the other critical-path checks keep running. Set it in the environment that launches Claude Code, since Claude Code ignores a copy delivered through a settings `env` block. Requires Claude Code v2.1.288 or later |
| `CLAUDE_CODE_DISABLE_IN_PROCESS_SHELL_READS` | Set to `1` to run [read-only Bash commands on Windows](/docs/en/tools-reference#read-only-commands-on-windows) in Git Bash rather than inside Claude Code. Requires Claude Code v2.1.333 or later |
| `CLAUDE_CODE_DISABLE_LEGACY_MODEL_REMAP` | Set to `1` to prevent automatic remapping of Opus 4 and Opus 4.1 to the current Opus version on the Anthropic API. The remap doesn't run on Amazon Bedrock, Google Cloud's Agent Platform, or Microsoft Foundry |
| `CLAUDE_CODE_DISABLE_LOOPED_CROSS_CERT_DROP` | Set to `1` to stop Claude Code from dropping [system store](/docs/en/network-config#ca-certificate-store) cross-certificates that certify each other in a loop, for a server whose private CA needs one of them. Requires Claude Code v2.1.316 or later |
| `CLAUDE_CODE_DISABLE_MCP_TASK_BACKGROUND` | Set to `1` so that Claude waits for the result of an [MCP task](/docs/en/mcp#make-claude-wait-for-the-result-of-an-mcp-task) in an interactive terminal session. While [automatic backgrounding](/docs/en/mcp#automatic-backgrounding-of-long-tool-calls) is on, it still moves the call to the background after two minutes by default. Requires Claude Code v2.1.304 or later |
| `CLAUDE_CODE_DISABLE_MODEL_ACCESS_FALLBACK` | Set to `1` to stop Claude Code from switching to a model that it picks when your provider [refuses the session's model](/docs/en/model-config#when-a-model-is-not-available-to-your-account). Claude Code still falls back during the [startup model checks](/docs/en/amazon-bedrock#startup-model-checks) on Amazon Bedrock and Google Cloud's Agent Platform. Requires Claude Code v2.1.285 or later |
| `CLAUDE_CODE_DISABLE_MOUNTED_DRIVE_RM_PROMPT` | Set to `1` to turn off the [mounted drive prompt](/docs/en/permission-modes#the-mounted-drive-prompt) for paths such as `/Volumes/USB`. [Set it in the environment that launches Claude Code](#set-variables-in-your-shell), because Claude Code [ignores it in a settings `env` block](/docs/en/settings-reference#variables-claude-code-ignores-in-env). Requires Claude Code v2.1.304 or later |
| `CLAUDE_CODE_DISABLE_MOUSE` | Set to `1` to disable mouse tracking in [fullscreen rendering](/docs/en/fullscreen). Keyboard scrolling with `PgUp` and `PgDn` still works. Use this to keep your terminal's native copy-on-select behavior |
| `CLAUDE_CODE_DISABLE_MOUSE_CLICKS` | Set to `1` to disable click, drag, and hover handling in [fullscreen rendering](/docs/en/fullscreen) while keeping mouse-wheel scrolling. Use this when you want wheel scroll to work inside Claude Code but don't want clicks to position the cursor, expand tool output, or open links. `CLAUDE_CODE_DISABLE_MOUSE` takes precedence when both are set. Requires Claude Code v2.1.195 or later |
| `CLAUDE_CODE_DISABLE_MTLS_RELOAD_ON_STALE_CONNECTION` | Set to `1` to stop Claude Code from re-reading the [mTLS client certificate and key](/docs/en/network-config#mtls-authentication) when an API request fails with a connection-level error, such as a connection reset or a TLS handshake error. With the reload disabled, Claude Code loads rotated files only when it next applies settings or at the next startup. Requires Claude Code v2.1.232 or later |
| `CLAUDE_CODE_DISABLE_NESTED_SESSION_ID` | Set to `1` in a [self-hosted runner's](/docs/en/self-hosted-environments) environment so that a `claude -p` run started inside a session uses that session's ID and transcript instead of its own. Requires Claude Code v2.1.317 or later |
| `CLAUDE_CODE_DISABLE_NONESSENTIAL_TRAFFIC` | Set to any non-empty value, such as `1`, to disable nonessential network traffic: auto-updates, telemetry, error reporting, the `/feedback` command, [Claude-drafted feedback](/docs/en/tools-reference#sendfeedback-tool-behavior), release notes, the [PR and MR status badge](/docs/en/interactive-mode#pr-review-status) checks, and availability checks such as the [fast mode](/docs/en/fast-mode#use-fast-mode-behind-proxies-and-llm-gateways) check. It also stops the [background runs of plugin `command` sources](/docs/en/plugins/loading#when-a-command-source-re-runs), which are local commands rather than network traffic, because they can trigger dependency installs. **Setting it to `0` or `false` still disables this traffic**, unlike most on/off variables; unset the variable to allow it again. Also disables feature-flag fetching, which makes [Remote Control](/docs/en/remote-control#requirements) and the other [features that need feature-flag fetching](#features-that-need-feature-flag-fetching) unavailable. Official plugin marketplace auto-install isn't covered; disable it with `CLAUDE_CODE_DISABLE_OFFICIAL_MARKETPLACE_AUTOINSTALL`. Doesn't affect [gateway model discovery](/docs/en/llm-gateway-connect#add-gateway-models-to-the-model-picker), which has its own opt-in |
| `CLAUDE_CODE_DISABLE_NONSTREAMING_FALLBACK` | Set to `1` to disable the non-streaming fallback when a streaming request fails mid-stream. Useful when a proxy or gateway causes the fallback to produce duplicate tool execution |
| `CLAUDE_CODE_DISABLE_NOTIFICATION_PRESENCE_CHECK` | Set to `1` to keep receiving the `PushNotification` tool's desktop notification while you are typing in or focused on the terminal. Anthropic's servers can still suppress the tool's [mobile push](/docs/en/remote-control#mobile-push-notifications) when they detect that you are active. Requires Claude Code v2.1.193 or later |
| `CLAUDE_CODE_DISABLE_OFFICIAL_MARKETPLACE_AUTOINSTALL` | Set to `1` to disable automatic registration of the official plugin marketplace. If an interactive session skipped the registration because the variable was set, Claude Code doesn't retry that step after you unset the variable. Run `claude plugin marketplace add anthropics/claude-plugins-official` to register the marketplace at any time |
| `CLAUDE_CODE_DISABLE_PERMISSION_PROMPT_NOTIFY_HOOKS` | Set to `1` to stop Claude Code from running your [`Notification` hooks for unanswered permission requests](/docs/en/hooks#notification) in sessions where Claude Code sends those requests to the Agent SDK's `canUseTool` callback, which is how Claude Desktop and the VS Code extension host Claude Code. Has no effect in terminal sessions. Requires Claude Code v2.1.233 or later |
| `CLAUDE_CODE_DISABLE_POLICY_SKILLS` | Set to `1` to skip loading skills from the system-wide managed skills directory. Useful for container or CI sessions that should not load operator-provisioned skills |
| `CLAUDE_CODE_DISABLE_POWERSHELL_CMD_RM_DENY` | Set to `1` to turn off the [PowerShell tool](/docs/en/tools-reference#powershell-tool) check that denies the `cmd` built-ins `rd`, `rmdir`, `del`, and `erase` on a [system path](/docs/en/permission-modes#remove-item-in-powershell), such as a drive root or your home directory. Claude Code ignores this variable in a settings file's `env` block. Requires Claude Code v2.1.283 or later |
| `CLAUDE_CODE_DISABLE_PROXY_SCHEME_REPAIR` | Set to `1` to make Claude Code stop at startup when `HTTPS_PROXY` or `https_proxy` holds a plain `host:port` value, even when Claude Code starts with no terminal. Claude Code ignores this variable in project and local settings. Requires Claude Code v2.1.327 or later |
| `CLAUDE_CODE_DISABLE_REFUSAL_FALLBACK` | Set to `1` to turn off the [automatic model switch when a safety classifier flags a request](/docs/en/model-config#automatic-model-fallback), the behavior the [`switchModelsOnFlag`](/docs/en/settings-reference#switchmodelsonflag) setting controls |
| `CLAUDE_CODE_DISABLE_REPLAYED_THINKING_PROBE` | Set to `1` to turn off the [two retries](/docs/en/llm-gateway-protocol#retry-unchanged-then-without-earlier-thinking) Claude Code can make after a `400` or `422` that it doesn't recognize. The first retry resends the request unchanged, and the second omits the thinking blocks from earlier turns. These retries don't happen on a direct connection to the Claude API. Requires Claude Code v2.1.334 or later |
| `CLAUDE_CODE_DISABLE_RESPONSE_COMPRESSION` | Set to `1` to request uncompressed model responses if your [proxy](/docs/en/network-config#proxy-configuration) leaves compressed ones unfinished. Not recommended for self-hosted runners or Remote Control. Ignored in project and local settings. Requires Claude Code v2.1.331 or later |
| `CLAUDE_CODE_DISABLE_SHELL_HEAD_START` | Set to `1` to turn off the head start that can run your shell startup files while Claude writes the session's first Bash command, before that command's permission prompt. On Windows, the variable also turns off PowerShell's early start. Requires Claude Code v2.1.327 or later |
| `CLAUDE_CODE_DISABLE_SHIP` | Set to `1` to turn off [`/ship` and `/steward`](/docs/en/ship-command#turn-off-%2Fship-and-%2Fsteward-for-your-organization). Requires Claude Code v2.1.331 or later |
| `CLAUDE_CODE_DISABLE_STREAM_DAMAGE_CHECK` | Set to `1` to turn off the check that [fails a streamed response](/docs/en/errors#the-response-above-may-be-incomplete) when a stream event's name is damaged or missing. With the check off, a tool call can run on incomplete input. Requires Claude Code v2.1.337 or later |
| `CLAUDE_CODE_DISABLE_STRUCTURED_OUTPUTS` | Set to `1` to stop Claude Code from sending the structured-output `output_config.format` field and the `anthropic-beta` value that pairs with it, for an [LLM gateway](/docs/en/llm-gateway-protocol#feature-pass-through) whose upstream rejects them. The other pre-release capabilities that [`CLAUDE_CODE_DISABLE_EXPERIMENTAL_BETAS`](/docs/en/llm-gateway-protocol#disable-pre-release-capabilities) turns off stay on. Requires Claude Code v2.1.288 or later |
| `CLAUDE_CODE_DISABLE_SUBSTITUTION_RM_PROMPT` | Set to `1` to turn off the [critical-path](/docs/en/permission-modes#critical-paths) check for a recursive `rm` whose target is entirely the output of a command substitution, such as `rm -rf "$(cat target.txt)"`. The other critical-path checks keep running. Set it in the environment that launches Claude Code, since Claude Code ignores a copy delivered through a settings `env` block. Requires Claude Code v2.1.281 or later |
| `CLAUDE_CODE_DISABLE_TERMINAL_TITLE` | Set to `1` to disable automatic terminal title updates based on conversation context. This also skips the background small/fast-model request that [generates a session title](/docs/en/sessions#name-your-sessions), and turns off [status reports to your terminal](/docs/en/terminal-config#see-session-status-in-your-terminal) |
| `CLAUDE_CODE_DISABLE_THINKING` | Set to `1` to omit the `thinking` parameter from the API requests for the main conversation's turns, subagent turns, and the compaction summary. This is a compatibility option for proxies and gateways that reject the parameter. On models that think by default, the model may still think. To explicitly disable [extended thinking](https://platform.claude.com/docs/en/build-with-claude/extended-thinking) on the Anthropic API, use `MAX_THINKING_TOKENS=0` instead. See [where you can't turn thinking off](/docs/en/model-config#where-you-cant-turn-thinking-off) |
| `CLAUDE_CODE_DISABLE_ULTRAREVIEW_TRUST_CHECK` | Set to `1` so [`claude ultrareview`](/docs/en/ultrareview#trust-the-folder-before-the-review-runs) doesn't exit with `Error: Workspace not trusted` when run without a terminal or with `CI=true`. `claude ultrareview` still asks you to trust the folder when it can prompt you. From v2.1.314, the variable also skips the trust check in `/ultrareview` and `/code-review ultra`. Set it in the launch environment, not a settings `env` block, and only where every review starts in a folder you trust. Requires Claude Code v2.1.309 or later |
| `CLAUDE_CODE_DISABLE_ULTRATHINK` | Set to `1` to turn off the [`ultrathink`](/docs/en/model-config#use-ultrathink-for-one-off-deep-reasoning) keyword. Requires Claude Code v2.1.316 or later |
| `CLAUDE_CODE_DISABLE_UNCHECKED_ACTIONS_ERROR` | Set to `1` to keep a `success` result's `is_error` field `false` when a `claude -p` or Agent SDK run finishes after [auto mode](/docs/en/permission-modes#eliminate-prompts-with-auto-mode) [couldn't check an action](/docs/en/agent-sdk/typescript#sdkpermissiondenial). With text or JSON output, `claude -p` can still exit with code 1 if auto mode's safety check doesn't run for the session. Claude Code reads the variable from the launch environment only. Requires Claude Code v2.1.337 or later |
| `CLAUDE_CODE_DISABLE_UNKNOWN_MODEL_WINDOW_ENFORCEMENT` | Set to `1` to skip proactive [auto-compaction](/docs/en/costs#reduce-token-usage) when Claude Code doesn't recognize the model ID, such as an [LLM gateway](/docs/en/llm-gateway) alias. Without this variable, Claude Code compacts at the context window it assumes for the ID. `CLAUDE_CODE_MAX_CONTEXT_TOKENS` can correct the assumed window instead; see [Correct the window for a gateway or custom model ID](/docs/en/model-config#correct-the-window-for-a-gateway-or-custom-model-id) for when each variable applies. Requires Claude Code v2.1.223 or later |
| `CLAUDE_CODE_DISABLE_VIRTUAL_SCROLL` | Set to `1` to disable virtual scrolling in [fullscreen rendering](/docs/en/fullscreen) and render every message in the transcript. Use this if scrolling in fullscreen mode shows blank regions where messages should appear |
| `CLAUDE_CODE_DISABLE_WEB_FETCH` | Set to `1` to turn off the [WebFetch](/docs/en/tools-reference#webfetch-tool-behavior) tool. The [WebSearch](/docs/en/tools-reference#websearch-tool-behavior) tool stays available. Requires Claude Code v2.1.285 or later |
| `CLAUDE_CODE_DISABLE_WINDOWS_SHELL_LAUNCHER` | Set to `1` to start [PowerShell tool](/docs/en/tools-reference#powershell-tool) commands on Windows directly instead of through the `cmd.exe` launcher. By default, the launcher lets a PowerShell command [running in the background](/docs/en/tools-reference#background-commands) [carry over to the session's next process](/docs/en/agent-view#the-supervisor-process), such as when you [background the session](/docs/en/agent-view#from-inside-a-session). If you set the variable, a backgrounded PowerShell command stops when the session's process exits. Bash commands aren't affected. Requires Claude Code v2.1.269 or later |
| `CLAUDE_CODE_DISABLE_WORKFLOWS` | Set to `1` to disable [workflows](/docs/en/workflows#turn-workflows-off). Equivalent to the [`disableWorkflows`](/docs/en/settings-reference#disableworkflows) setting |
| `CLAUDE_CODE_DROP_UNAVAILABLE_DEFERRED_TOOL` | Set to `1` to drop a [deferred tool call](/docs/en/hooks#resume-when-a-deferred-tool-is-unavailable) whose tool isn't available when you resume with `-p`. Without this variable, the call stays pending and a prompt you send doesn't reach Claude. Requires Claude Code v2.1.319 or later |
| `CLAUDE_CODE_EFFORT_LEVEL` | Set the effort level for supported models. Values: `low`, `medium`, `high`, `xhigh`, or `max`. Available levels depend on the model. Takes precedence over `--effort`, `/effort`, and the `modelSettings` and `effortLevel` settings. A [`maxEffortLevel`](/docs/en/settings-reference#maxeffortlevel) cap still applies. Set it to `auto` or `unset` to have Claude Code [send no effort level](/docs/en/model-config#send-no-effort-level), so that the API applies its own default for the model. See [Adjust effort level](/docs/en/model-config#adjust-effort-level) |
| `CLAUDE_CODE_EMIT_SESSION_STATE_EVENTS` | Set to `1` to add [`session_state_changed`](/docs/en/agent-sdk/typescript#sdksessionstatechangedmessage) messages, which carry the session's state, to the message stream. Requires either the [Agent SDK](/docs/en/agent-sdk/overview) or the `--print`, `--output-format stream-json`, and `--verbose` flags together |
| `CLAUDE_CODE_EMIT_STARTUP_TIMING` | Set to `1` to add a `startup_timing` object with per-phase startup durations to the first `init` message. Requires either the [Agent SDK](/docs/en/agent-sdk/overview) or the `--print`, `--output-format stream-json`, and `--verbose` flags together. Requires Claude Code v2.1.274 or later |
| `CLAUDE_CODE_ENABLE_AUTO_MODE` | Accepted for compatibility with older releases, but has no effect. Auto mode is available by default on every provider, including Amazon Bedrock, Google Cloud's Agent Platform, Microsoft Foundry, and signed-in [Claude apps gateway](/docs/en/claude-apps-gateway) sessions. In v2.1.158 through v2.1.206, you had to set this variable to `1` to make [auto mode](/docs/en/permission-modes#eliminate-prompts-with-auto-mode) available on those providers |
| `CLAUDE_CODE_ENABLE_AWAY_SUMMARY` | Override [session recap](/docs/en/interactive-mode#session-recap) availability. Set to `0` to force recaps off regardless of the `/config` toggle. Set to `1` to force recaps on when [`awaySummaryEnabled`](/docs/en/settings-reference#awaysummaryenabled) is `false`. Takes precedence over the setting and `/config` toggle |
| `CLAUDE_CODE_ENABLE_BACKGROUND_PLUGIN_REFRESH` | Set to `1` to refresh plugin state at turn boundaries in [non-interactive mode](/docs/en/headless) after a background install completes. Off by default because the refresh changes the system prompt mid-session, which invalidates [prompt caching](/docs/en/prompt-caching) for that turn |
| `CLAUDE_CODE_ENABLE_CFC` | Set to `1` to start a CLI session with [Chrome integration](/docs/en/chrome) on, or `0` to start with it off. Takes precedence over the [`claudeInChromeDefaultEnabled`](/docs/en/settings-reference#claudeinchromedefaultenabled) setting. The `--chrome` and `--no-chrome` flags take precedence over both. Claude Code [ignores `1` in project and local settings](/docs/en/chrome#project-settings-can’t-turn-on-chrome) |
| `CLAUDE_CODE_ENABLE_DEPRECATED_ADVISOR` | Set to `1` in your shell, user settings, or managed settings to keep using the deprecated [advisor tool](/docs/en/advisor) after it turns off. Ignored in [project and local settings](/docs/en/settings-reference#variables-claude-code-ignores-in-env). Requires Claude Code v2.1.353 or later |
| `CLAUDE_CODE_ENABLE_FEEDBACK_SURVEY_FOR_OTEL` | Set to `1` to route the "How is Claude doing?" session quality survey to your own [OpenTelemetry collector](/docs/en/monitoring-usage) when Anthropic-bound nonessential traffic is blocked. Survey ratings are emitted only as OTEL events to your configured collector. No survey data is sent to Anthropic in this mode. Applies when `CLAUDE_CODE_DISABLE_NONESSENTIAL_TRAFFIC`, `DISABLE_TELEMETRY`, or `DO_NOT_TRACK` is set, and has no effect otherwise. `CLAUDE_CODE_DISABLE_FEEDBACK_SURVEY` and the organization product feedback policy take precedence |
| `CLAUDE_CODE_ENABLE_FINE_GRAINED_TOOL_STREAMING` | Controls whether tool inputs stream as Claude generates them. Without streaming, long file writes can look stuck. On by default on the Anthropic API with v2.1.361 or later, and for some models on Amazon Bedrock and Google Cloud's Agent Platform. Set to `0` to opt out. Off by default when an `ANTHROPIC_*BASE_URL` variable points at a [gateway](/docs/en/llm-gateway) or proxy. Set to `1` to turn it on there for new conversations |
| `CLAUDE_CODE_ENABLE_GATEWAY_MODEL_DISCOVERY` | Set to `1` to populate the `/model` picker from your gateway's `/v1/models` endpoint when `ANTHROPIC_BASE_URL` points at an Anthropic-compatible gateway. [Off by default](/docs/en/llm-gateway-protocol#model-discovery). Discovered models are still filtered by an [`availableModels`](/docs/en/settings-reference#availablemodels) allowlist the session receives. Deliver the list through [MDM or a managed settings file](/docs/en/managed-settings#delivery-mechanisms). If you use server-managed settings, which [can take precedence](/docs/en/server-managed-settings#settings-precedence), set the list there too, after you check [where it applies](/docs/en/model-config#surface-coverage) |
| `CLAUDE_CODE_ENABLE_OPUS_4_7_FAST_MODE` | Removed in v2.1.142, when the [fast mode](/docs/en/fast-mode) default moved from Opus 4.6 to Opus 4.7 |
| `CLAUDE_CODE_ENABLE_PROMPT_SUGGESTION` | Set to `false` to turn off prompt suggestions, the grayed-out predictions that appear in your prompt input. Takes precedence over the [`promptSuggestionEnabled`](/docs/en/settings-reference#promptsuggestionenabled) setting, which is what the **Prompt suggestions** toggle in `/config` writes. Claude Code also [pauses suggestions while your account is close to or at its usage limit](/docs/en/interactive-mode#when-claude-code-skips-suggestions). Set to `true` to keep that pause from applying until you reach the limit. See [Prompt suggestions](/docs/en/interactive-mode#prompt-suggestions) |
| `CLAUDE_CODE_ENABLE_SHARE_BUNDLE` | Set to `1` to make [`/share`](/docs/en/commands#all-commands) save its report and the whole session transcript to a [local archive under `~/.claude/feedback-bundles/`](/docs/en/data-usage#telemetry-services) instead of sending the report to Anthropic. If your organization's policy turns off `/share`, you can't turn it back on with this variable. Requires Claude Code v2.1.299 or later |
| `CLAUDE_CODE_ENABLE_TASKS` | Selects which task-tracking tools Claude Code provides in [sessions that have them](/docs/en/tools-reference#task-tool-availability). By default, Claude Code provides the Task tools `TaskCreate`, `TaskUpdate`, `TaskGet`, and `TaskList`. Set to `0` to get the legacy `TodoWrite` tool instead. See [Task list](/docs/en/interactive-mode#task-list) |
| `CLAUDE_CODE_ENABLE_TELEMETRY` | Set to `1` to enable OpenTelemetry data collection for metrics and logging. Required before configuring OTel exporters. Set it in your shell, user settings, or managed settings. Ignored in [project and local settings](/docs/en/settings-reference#variables-claude-code-ignores-in-env). See [Monitoring](/docs/en/monitoring-usage) |
| `CLAUDE_CODE_ENABLE_TODO_TOOLS` | Set to `1` to get the task-tracking tools on every model. Without it, Claude Code provides them by default only on the models listed under [Task tool availability](/docs/en/tools-reference#task-tool-availability). `CLAUDE_CODE_ENABLE_TASKS` still selects the Task tools or `TodoWrite`. Requires Claude Code v2.1.233 or later |
| `CLAUDE_CODE_EVEN_MORE_DANGEROUSLY_SKIP_PERMISSIONS` | Set to `1` to [run dangerous `rm` commands with no prompt](/docs/en/permission-modes#turn-off-the-critical-path-removal-prompt-in-bypasspermissions-mode) in `bypassPermissions` mode, which removes a safety prompt for destructive deletes. See [when that prompt stays on](/docs/en/permission-modes#why-the-critical-path-removal-prompt-stays-on). [Set it in the environment that launches Claude Code](#set-variables-in-your-shell), because Claude Code [ignores it in a settings `env` block](/docs/en/settings-reference#variables-claude-code-ignores-in-env). Requires Claude Code v2.1.311 or later |
| `CLAUDE_CODE_EXIT_AFTER_STOP_DELAY` | Time in milliseconds to wait after the query loop becomes idle before automatically exiting. Useful for automated workflows and scripts using SDK mode |
| `CLAUDE_CODE_EXPERIMENTAL_AGENT_TEAMS` | Set to `1` to enable [agent teams](/docs/en/agent-teams). Agent teams are experimental and disabled by default |
| `CLAUDE_CODE_EXPERIMENTAL_CODE_MODE` | Set to `1` to start sessions in [Code Mode](/docs/en/code-mode), an experimental feature. Set to `0` to keep it off, or set it to `0` in managed settings to [block it for an organization](/docs/en/code-mode#block-code-mode-for-your-organization). Claude Code [doesn't honor the variable in every settings file](/docs/en/settings-reference#variables-claude-code-ignores-in-env). See the [version and account requirements](/docs/en/code-mode#requirements) |
| `CLAUDE_CODE_EXPERIMENTAL_MCP_EVENTS` | Set to `1` to turn on [MCP events](/docs/en/mcp#mcp-events). Ignored in [project and local settings](/docs/en/settings-reference#variables-claude-code-ignores-in-env). Requires Claude Code v2.1.345 or later |
| `CLAUDE_CODE_EXTRA_BODY` | JSON object to merge into the top level of model request bodies. Some requests outside the conversation, such as `/model` checks, don't include it. Useful for passing provider-specific parameters that Claude Code doesn't expose directly |
| `CLAUDE_CODE_FILE_READ_MAX_OUTPUT_TOKENS` | Override the default token limit for [file reads](/docs/en/tools-reference#large-files), which is at least 25,000 tokens. Useful when you need to read larger files in full. A read that Claude makes with the `allow_large` parameter can go past this limit when the context window has room |
| `CLAUDE_CODE_FORCE_SESSION_PERSISTENCE` | Set to `1` to save an interactive session and its prompt history as usual when you start it [inside another Claude Code session](/docs/en/sessions#where-the-session-picker-looks) |
| `CLAUDE_CODE_FORCE_STRIKETHROUGH` | Set to `1` to force strikethrough rendering for `~~text~~` in Claude's responses when your terminal supports it but is not auto-detected, such as over SSH without `TERM_PROGRAM` forwarded. Without this, undetected terminals show the literal `~~` markers instead of rendering the text as strikethrough |
| `CLAUDE_CODE_FORCE_SYNC_OUTPUT` | Set to `1` to force-enable DEC private mode 2026 [synchronized output](https://gist.github.com/christianparpart/d8a62cc1ab659194337d73e399004036) when your terminal supports it but is not auto-detected. Useful for emulators such as Emacs `eat` that implement BSU/ESU but do not reply to the capability probe. Has no effect under tmux. Unlike `CLAUDE_CODE_NO_FLICKER`, which switches to [fullscreen rendering](/docs/en/fullscreen), this doesn't change the renderer |
| `CLAUDE_CODE_FORCE_TERMINAL_IMAGES` | Set to `1` to draw [mod `Image` elements](/docs/en/plugins/mods/interface#build-a-tree-from-elements) as pictures when your terminal draws kitty graphics protocol images with Unicode placeholders and you still see an `Image`'s dimmed `alt` text. See [which terminals draw an `Image` and where not to set this variable](/docs/en/plugins/mods/gallery#image-and-client) |
| `CLAUDE_CODE_FORK_SUBAGENT` | Controls fork mode, which is on by default and lets Claude start [forks](/docs/en/sub-agents#fork-the-current-conversation) on its own. Set to `0` to turn fork mode off, for example to [let Claude wait for a subagent](/docs/en/sub-agents#let-claude-wait-for-a-subagent). For version details, see [Turn fork mode off](/docs/en/sub-agents#turn-fork-mode-on-or-off) |
| `CLAUDE_CODE_FORWARD_SUBAGENT_TEXT` | Set to `1` to emit [subagent](/docs/en/sub-agents) text and thinking blocks in `claude -p --output-format stream-json` output, the same behavior as the [`--forward-subagent-text`](/docs/en/cli-reference#cli-flags) flag. Use the variable when a harness invokes `claude` and can't pass the flag itself. Unlike the flag, which exits with an error outside non-interactive mode with stream-json output, the variable is ignored there so that nested invocations keep working when it's set process-wide. Requires Claude Code v2.1.211 or later |
| `CLAUDE_CODE_FULL_SIGN_IN_LINK` | Set to `1` to print the full login URL. Use it when a short login URL shows an error or your script reads values from the URL. Set it in your shell or user settings. Requires Claude Code v2.1.330 or later |
| `CLAUDE_CODE_GATEWAY_HINT_HEADERS` | Set to `1` to send the [gateway hint headers](/docs/en/llm-gateway-protocol#gateway-hint-headers), such as `x-claude-code-request-class` and `x-claude-code-compaction`, on a custom proxy or a third-party provider such as Amazon Bedrock or Claude Platform on AWS. Set to `0` to stop sending them on every connection, including a direct connection to the Anthropic API, where Claude Code sends them by default. Requires Claude Code v2.1.273 or later |
| `CLAUDE_CODE_GATEWAY_MODEL_DISCOVERY_TIMEOUT_MS` | Timeout in milliseconds for the [gateway model discovery](/docs/en/llm-gateway-protocol#model-discovery) request that `CLAUDE_CODE_ENABLE_GATEWAY_MODEL_DISCOVERY` turns on (default: `3000`). Raise it when your gateway needs longer than three seconds to answer `/v1/models` at startup. Takes plain digits only; `0`, negative values, and other spellings keep the default. Requires Claude Code v2.1.269 or later |
| `CLAUDE_CODE_GIT_BASH_PATH` | Windows only: path to the Git Bash executable (`bash.exe`). Use when Git Bash is installed but not in your PATH. If the path doesn't exist or the file isn't named `bash.exe`, `sh.exe`, `bash`, or `sh`, Claude Code ignores the variable and auto-detects Git Bash as if it were unset, logging a warning visible with `--debug`. Before v2.1.219, Claude Code exited at startup when the path didn't exist, and used any existing file as the shell without checking that it was bash or sh. See [Windows setup](/docs/en/setup#set-up-on-windows) |
| `CLAUDE_CODE_GLOB_HIDDEN` | Set to `false` to exclude dotfiles from results when Claude invokes the [Glob tool](/docs/en/tools-reference#glob-tool-behavior). Dotfiles are included by default. Does not affect `@` file autocomplete, `ls`, Grep, or Read |
| `CLAUDE_CODE_GLOB_NO_IGNORE` | Set to `false` to make the [Glob tool](/docs/en/tools-reference#glob-tool-behavior) respect `.gitignore` patterns. By default, Glob returns all matching files, including gitignored ones. Does not affect `@` file autocomplete, which has its own [`respectGitignore` setting](/docs/en/settings-reference#respectgitignore) |
| `CLAUDE_CODE_GLOB_TIMEOUT_SECONDS` | Timeout in seconds for [Glob](/docs/en/tools-reference#glob-tool-behavior) and Grep tool searches. Defaults to 20 seconds on most platforms and 60 seconds on WSL |
| `CLAUDE_CODE_GOAL_CHECKIN_MINUTES` | How many minutes background work can keep an active goal waiting before Claude Code [asks Claude to check on it](/docs/en/goal#background-work-defers-evaluation) (default: `30`). Set to `0` to turn check-ins off. Accepts whole minutes in plain digits, up to `10080` (one week). Claude Code treats any other value as unset and uses the default. Requires Claude Code v2.1.234 or later |
| `CLAUDE_CODE_GOOGLE_CREDENTIAL_HOSTS` | Comma-separated hosts besides Google's that Claude Code accepts in your [Google Cloud credential file](/docs/en/google-vertex-ai#3-configure-gcp-credentials), each as `host` or `host:port`. Add a host only when it's your company's token service. Set it in the environment that starts Claude Code or in [endpoint-managed settings](/docs/en/managed-settings#delivery-mechanisms). Requires Claude Code v2.1.341 or later |
| `CLAUDE_CODE_GZIP_REQUEST_BODIES` | Set to `0` to turn off gzip compression of Claude API, telemetry, and [artifact](/docs/en/artifacts) publish request bodies sent to `api.anthropic.com`. By default, Claude Code compresses large request bodies on direct connections and skips compression when you send requests through a proxy, configure a client certificate, or set `NODE_EXTRA_CA_CERTS`. Use `0` if a [TLS-inspecting proxy](/docs/en/network-config#ca-certificate-store) that Claude Code can't detect mishandles compressed requests |
| `CLAUDE_CODE_HIDE_CWD` | Set to `1` to hide the working directory in the startup logo. Useful for screenshares or recordings where the path exposes your OS username |
| `CLAUDE_CODE_IDE_HOST_OVERRIDE` | Override the host address used to connect to the IDE extension. By default, Claude Code auto-detects the correct address, including WSL-to-Windows routing |
| `CLAUDE_CODE_IDE_SKIP_AUTO_INSTALL` | Set to `1` to stop `/ide` from installing the IDE extension. Equivalent to setting [`autoInstallIdeExtension`](/docs/en/settings-reference#autoinstallideextension) to `false`. Claude Code versions before v2.1.318 also install or update the extension when you start `claude` in a VS Code, Cursor, or Devin Desktop terminal. This variable stops that too |
| `CLAUDE_CODE_IDE_SKIP_VALID_CHECK` | Set to `1` to skip validation of IDE lockfile entries during connection. Use when auto-connect fails to find your IDE even though it's running |
| `CLAUDE_CODE_IDLE_COMPACT_MIN_TOKENS` | Context size, in tokens, at which [idle compaction](/docs/en/settings-reference#idlecompaction) applies to a conversation (default: `200000`). Accepts a positive whole number, and anything else is ignored. Values below `100000` are raised to `100000`, the lowest threshold. Idle compaction is on by default for conversations that meet its conditions. To turn it off, set `idleCompaction` to `false`. Requires Claude Code v2.1.290 or later |
| `CLAUDE_CODE_IMAGE_THUMBNAILS` | Set to `0` to hide image thumbnails in [fullscreen rendering](/docs/en/fullscreen) in Ghostty and Kitty, or `1` to show them. Requires Claude Code v2.1.346 or later |
| `CLAUDE_CODE_INSTALL_SKIP_PATH` | Set to `1` to stop the [installer](/docs/en/setup#install-claude-code) and `claude install` from adding `~/.local/share/claude/bin` to `PATH` in your shell startup files, or to your user `PATH` on Windows. [Set it in your shell](#set-variables-in-your-shell) before you install. Requires Claude Code v2.1.361 or later |
| `CLAUDE_CODE_LOOP_KEEPALIVE` | Set to `1` to run one extra iteration of an interactive [self-paced `/loop`](/docs/en/scheduled-tasks#stop-a-loop) when any iteration after the first ends with nothing scheduled |
| `CLAUDE_CODE_MAX_CONCURRENT_SUBAGENTS` | How many [subagents](/docs/en/sub-agents#concurrent-subagent-limit) can be running in one session before the Agent tool refuses to spawn another. On your machine, the default is 64, or 32 if the machine has 4 GB of memory or less. Before v2.1.349, the default could be as low as 20. Accepts a positive whole number in plain digits and ignores anything else. Requires Claude Code v2.1.217 or later |
| `CLAUDE_CODE_MAX_CONTEXT_TOKENS` | Override the context window size Claude Code assumes for the active model. How it applies depends on how Claude Code resolves the model ID; see [Correct the window for a gateway or custom model ID](/docs/en/model-config#correct-the-window-for-a-gateway-or-custom-model-id) |
| `CLAUDE_CODE_MAX_MCP_DESCRIPTION_LENGTH` | Maximum length in characters of MCP tool descriptions and MCP server instructions that Claude Code sends to the model. The value you set replaces both [default limits](/docs/en/mcp#for-mcp-server-authors): 16384 characters for the description of a tool that Claude loads through tool search, and 4096 characters otherwise. Accepts a positive whole number in plain digits. Anything else is ignored and the defaults apply. Requires Claude Code v2.1.280 or later |
| `CLAUDE_CODE_MAX_OUTPUT_TOKENS` | Set the maximum number of output tokens for most requests. Defaults and caps vary by model; see [max output tokens](https://platform.claude.com/docs/en/about-claude/models/overview#latest-models-comparison). Claude Code lowers a value above a model's cap to the cap. For a model ID Claude Code [can't resolve to a model it knows](/docs/en/model-config#correct-the-window-for-a-gateway-or-custom-model-id), the default is 32000 and the cap is 128000 |
| `CLAUDE_CODE_MAX_RETRIES` | Override the number of times to retry failed API requests (default: 10). Retrying can stop earlier on `529` overloaded errors. For example, with an API key on an Opus model, it stops at the third `529` and shows [Repeated 529 Overloaded errors](/docs/en/errors#api-error-repeated-529-overloaded-errors). If you set a [fallback model](/docs/en/settings-reference#fallbackmodel), Claude Code switches to that model rather than showing the error. Capped at 15 as of v2.1.186; as of v2.1.199, `CLAUDE_CODE_RETRY_WATCHDOG` raises the default and removes the cap. For unattended sessions that need to wait through longer outages, set `CLAUDE_CODE_RETRY_WATCHDOG` instead |
| `CLAUDE_CODE_MAX_SUBAGENTS_PER_SESSION` | Removed in v2.1.224 and now a no-op. Previously capped the total number of [subagents](/docs/en/sub-agents) Claude could spawn with the Agent tool in one session (default: 200); spawning past the cap failed with `Subagent spawn limit reached`. The [concurrent subagent limit](/docs/en/sub-agents#concurrent-subagent-limit) and the [depth limit](/docs/en/sub-agents#let-subagents-spawn-their-own-subagents) still apply |
| `CLAUDE_CODE_MAX_SUBAGENT_SPAWN_DEPTH` | Number of [subagent layers](/docs/en/sub-agents#let-subagents-spawn-their-own-subagents) allowed below the main conversation (default: 3). At the default, subagents can spawn their own subagents, but a subagent at the third layer can't spawn further. Set to `1` to turn nesting off. In v2.1.217 through v2.1.218, the default was 1, so a subagent couldn't spawn its own unless you raised the limit; v2.1.219 raised the default to 3. Accepts a positive whole number in plain digits; anything else is ignored, so the limit can be adjusted but not removed. Requires Claude Code v2.1.217 or later |
| `CLAUDE_CODE_MAX_TOOL_USE_CONCURRENCY` | Maximum number of tool calls from one of Claude's replies that run at the same time. When unset, there is no cap. Requires Claude Code v2.1.348 or later |
| `CLAUDE_CODE_MAX_TURNS` | Cap the number of agentic turns when no explicit limit is passed. Equivalent to passing [`--max-turns`](/docs/en/cli-reference#cli-flags), which takes precedence when both are set. A value that is not a positive integer is rejected at startup with an error rather than treated as no cap |
| `CLAUDE_CODE_MAX_WEB_SEARCHES_PER_SESSION` | Cap on [WebSearch](/docs/en/tools-reference#session-search-limit) calls (default: 200). When Claude reaches the cap, further WebSearch calls return a notice telling it to continue with the information it already gathered and say so in its answer. Accepts a positive whole number with no upper bound. Anything else is ignored and the default applies, so the cap can be raised but not turned off. Requires Claude Code v2.1.212 or later |
| `CLAUDE_CODE_MCP_ALLOWLIST_ENV` | Set to `1` to spawn stdio MCP servers with only a safe baseline environment plus the server's configured `env`, instead of inheriting your shell environment |
| `CLAUDE_CODE_MCP_AUTO_BACKGROUND_MS` | Elapsed time in milliseconds before a still-running MCP tool call [moves to a background task](/docs/en/mcp#automatic-backgrounding-of-long-tool-calls) (default: 120000, or 2 minutes). Set to `0` to turn automatic backgrounding off. In an interactive terminal session, `0` also makes Claude wait for [MCP tasks](/docs/en/mcp#make-claude-wait-for-the-result-of-an-mcp-task). Requires Claude Code v2.1.212 or later |
| `CLAUDE_CODE_MCP_STARTUP_WAIT_MS` | How long in milliseconds the first turn of a [non-interactive](/docs/en/headless) session waits for MCP servers that are still connecting, in place of the default [first-turn wait](/docs/en/agent-sdk/mcp#connection-timing). In a [self-hosted environment](/docs/en/self-hosted-environments-configuration#connection-timing), it changes only how long the wait lasts. Some servers keep a wait of their own regardless of the value; [Connection timing](/docs/en/agent-sdk/mcp#connection-timing) lists them. Set to `0` to skip the wait for all other servers. Requires Claude Code v2.1.274 or later |
| `CLAUDE_CODE_MCP_TOOL_DISCOVERY` | Set to `1` to tell most MCP servers when [tool search](/docs/en/mcp#scale-with-mcp-tool-search) or [Code Mode](/docs/en/code-mode) is on, with `com.anthropic/tool-search` and `com.anthropic/code-mode` keys in the `_meta` of `tools/list` requests. Set to `0` to omit the keys, which Claude Code can send by default. Ignored in [project and local settings](/docs/en/settings-reference#variables-claude-code-ignores-in-env). Requires Claude Code v2.1.333 or later |
| `CLAUDE_CODE_MCP_TOOL_IDLE_TIMEOUT` | Idle timeout in milliseconds for MCP tool calls. When a stdio, HTTP, SSE, WebSocket, or [claude.ai connector](/docs/en/mcp#use-mcp-servers-from-claude-ai) MCP server sends no response and no progress notification for this long, the tool call aborts with an error instead of waiting for the overall `MCP_TOOL_TIMEOUT`. Overrides the per-transport defaults of 300000 (5 minutes) for network servers and 1800000 (30 minutes) for stdio servers. Set to `0` to disable the idle check. Other values below 1000 are raised to 1000 (one second), and the value is capped at the effective `MCP_TOOL_TIMEOUT`. A per-server `timeout` of at least 1000 in `.mcp.json` raises that server's idle window to at least the `timeout` value. Doesn't apply to IDE servers or SDK in-process servers. Requires Claude Code v2.1.187 or later. Before v2.1.203, stdio servers were exempt from the idle timeout |
| `CLAUDE_CODE_MESSAGING_SOCKET` | Set by Claude Code, not by you: in sessions that bind an [inbox socket](/docs/en/cross-session-messaging#the-sessions-inbox-socket), Claude Code exports that socket's path to hooks and Bash commands when it binds the socket. In a session that starts with messaging on, Claude Code binds the socket before any hook runs. Other sessions on the machine deliver messages to this path. Each session exports its own socket rather than one inherited from a parent, and messages arriving on it go through the session's [inbound controls](/docs/en/cross-session-messaging#control-inbound-messages). Settings `env` blocks can't set it. Requires Claude Code v2.1.224 or later |
| `CLAUDE_CODE_MESSAGING_TOKEN` | In sessions that bind an [inbox socket](/docs/en/cross-session-messaging#the-sessions-inbox-socket), Claude Code exports this token to hooks and Bash commands. A script can send the token when it [posts to the socket](/docs/en/cross-session-messaging#post-to-the-inbox-socket-from-a-script). If you share the token by accident, you can [revoke it](/docs/en/cross-session-messaging#revoke-a-messaging-token-you-shared-by-accident). Settings `env` blocks can't set it. Requires Claude Code v2.1.228 or later |
| `CLAUDE_CODE_NATIVE_CURSOR` | Set to `1` to show the terminal's own cursor at the input caret instead of a drawn block. The cursor respects the terminal's blink, shape, and focus settings. Setting `0` is the same as leaving the variable unset, so it doesn't bring the drawn block back in a session where the terminal's own cursor is already on |
| `CLAUDE_CODE_NEW_INIT` | Set to `1` to make `/init` run an interactive setup flow. The flow asks which files to generate, including CLAUDE.md, skills, and hooks, before exploring the codebase and writing them |
| `CLAUDE_CODE_NEW_PAINTER` | Set to `0` to use the earlier painting code in the rewritten renderer that `CLAUDE_CODE_NEW_RENDERER` turns on, or `1` to use the rewritten painting code. Requires Claude Code v2.1.341 or later |
| `CLAUDE_CODE_NEW_RENDERER` | Set to `0` to opt out of the rewritten terminal renderer that is rolling out, for example to check whether it causes a display problem. Set to `1` to opt in. Requires Claude Code v2.1.326 or later |
| `CLAUDE_CODE_NEW_VIRTUAL_LIST` | Set to `0` to scroll the conversation in [fullscreen rendering](/docs/en/fullscreen) with the earlier code, or `1` to use the rewritten code. Requires Claude Code v2.1.341 or later |
| `CLAUDE_CODE_NONBLOCKING_STDOUT` | Set to `1` to write terminal output through a second non-blocking file descriptor, so a terminal that stops reading, such as a paused tmux control-mode pane or a stalled SSH connection, can't freeze Claude Code mid-session. Applies on macOS, Linux, and WSL when stdout is a terminal. Requires Claude Code v2.1.261 or later |
| `CLAUDE_CODE_NONSTREAMING_TIMEOUT_RETRIES` | Limit how many times Claude Code re-sends a [non-streaming request](/docs/en/errors#streaming-response-ended-before-any-complete-data-was-received) that times out. With `0`, the request fails on the first timeout. See [Tune retry behavior](/docs/en/errors#tune-retry-behavior) for the timeout. Requires Claude Code v2.1.285 or later |
| `CLAUDE_CODE_NO_FLICKER` | Set to `1` to enable [fullscreen rendering](/docs/en/fullscreen), a research preview that reduces flicker and keeps memory flat in long conversations. Overrides the [`tui`](/docs/en/settings-reference#tui) setting; you can also switch with `/tui fullscreen` |
| `CLAUDE_CODE_OAUTH_REFRESH_TOKEN` | OAuth refresh token for claude.ai authentication. When set, `claude auth login` exchanges this token directly instead of opening a browser. Requires `CLAUDE_CODE_OAUTH_SCOPES`. A refresh token works once, because the exchange replaces it. Ignored in [project and local settings](/docs/en/settings-reference#variables-claude-code-ignores-in-env) |
| `CLAUDE_CODE_OAUTH_SCOPES` | Space-separated OAuth scopes the refresh token was issued with, such as `"user:profile user:inference user:sessions:claude_code"`. Required when `CLAUDE_CODE_OAUTH_REFRESH_TOKEN` is set. Ignored in [project and local settings](/docs/en/settings-reference#variables-claude-code-ignores-in-env) |
| `CLAUDE_CODE_OAUTH_TOKEN` | OAuth access token for claude.ai authentication. Alternative to `/login` for SDK and automated environments. Ignored in [project and local settings](/docs/en/settings-reference#variables-claude-code-ignores-in-env). Takes precedence over keychain-stored credentials. Generate one with [`claude setup-token`](/docs/en/authentication#generate-a-long-lived-token). Unless you run [`/login`](/docs/en/authentication#authentication-precedence), Claude Code uses the token you set for the whole session. To replace an expired token, generate a new one and restart. To run `claude -p` from a subprocess, see [What the subprocess environment scrub removes](#what-the-subprocess-environment-scrub-removes) |
| `CLAUDE_CODE_OPUS_4_6_FAST_MODE_OVERRIDE` | Removed in v2.1.160 and now a no-op. Previously pinned [fast mode](/docs/en/fast-mode) to Claude Opus 4.6 instead of the current default. Opus 4.6 no longer supports fast mode |
| `CLAUDE_CODE_OTEL_CONTENT_MAX_LENGTH` | Maximum length, in UTF-16 code units and including the truncation marker, of content-bearing OpenTelemetry attributes (model responses, tool content, system prompts, raw API bodies). Default: 61440, or 60 KB. Raise it only if your telemetry backend accepts attribute values larger than 64 KB, or lower it to cut telemetry volume. Requires Claude Code v2.1.214 or later. See [Monitoring](/docs/en/monitoring-usage) |
| `CLAUDE_CODE_OTEL_DIAG_STDERR` | Set to `1` to write OpenTelemetry exporter diagnostic errors, such as a Prometheus port collision, to stderr in a `-p` or Agent SDK session. By default these errors only appear with `--debug`. Requires Claude Code v2.1.179 or later. See [Monitoring](/docs/en/monitoring-usage) |
| `CLAUDE_CODE_OTEL_FLUSH_TIMEOUT_MS` | Timeout in milliseconds for flushing pending OpenTelemetry spans (default: 5000). See [Monitoring](/docs/en/monitoring-usage) |
| `CLAUDE_CODE_OTEL_HEADERS_HELPER_DEBOUNCE_MS` | Interval in milliseconds for refreshing dynamic OpenTelemetry headers (default: 1740000, or 29 minutes). See [Dynamic headers](/docs/en/monitoring-usage#dynamic-headers) |
| `CLAUDE_CODE_OTEL_SHUTDOWN_TIMEOUT_MS` | Timeout in milliseconds for the OpenTelemetry exporter to finish on shutdown (default: 2000). See [Monitoring](/docs/en/monitoring-usage) |
| `CLAUDE_CODE_OVERLOADED_RETRY_BASE_DELAY_MS` | Starting delay in milliseconds for the backoff between retries of a request that the API rejects with a `529` overloaded error (default: 500). Raise it to spread the retries over a longer window when the API is at capacity. Accepts whole milliseconds from 500 to 32000 in plain digits; Claude Code treats any other value as unset. See [when it has no effect](/docs/en/errors#tune-retry-behavior). Requires Claude Code v2.1.292 or later |
| `CLAUDE_CODE_OVERLOADED_RETRY_MAX_DELAY_MS` | Ceiling in milliseconds on the backoff between retries of a request that the API rejects with a `529` overloaded error (default: 32000). Raise it so that later retries keep spreading further apart. Accepts whole milliseconds from 32000 to 300000 in plain digits; Claude Code treats any other value as unset. Values above 64000 require v2.1.323 or later. See [when it has no effect](/docs/en/errors#tune-retry-behavior). Requires Claude Code v2.1.296 or later |
| `CLAUDE_CODE_PACKAGE_MANAGER_AUTO_UPDATE` | Set to `1` to let Claude Code run your package manager's upgrade command in the background when a new version is available. Applies to Homebrew and WinGet installations. Other package managers continue to show the upgrade command without running it. See [Auto updates](/docs/en/setup#auto-updates) |
| `CLAUDE_CODE_PERFORCE_MODE` | Set to `1` to enable Perforce-aware write protection. When set, Edit, Write, and NotebookEdit fail with a `p4 edit <file>` hint if the target file lacks the owner-write bit, which Perforce clears on synced files until `p4 edit` opens them. This prevents Claude Code from bypassing Perforce change tracking |
| `CLAUDE_CODE_PLUGIN_CACHE_DIR` | Override the plugins root directory. Despite the name, this sets the parent directory, not the cache itself: marketplaces and the plugin cache live in subdirectories under this path. Defaults to `~/.claude/plugins` |
| `CLAUDE_CODE_PLUGIN_DIRS` | Plugin directories to load for the session, each loaded the way a [`--plugin-dir`](/docs/en/plugins/cli-reference#flags-that-load-a-plugin-for-one-session) flag loads it. Separate multiple paths with `:` on Unix or `;` on Windows. Give each path as an absolute path or start it with `~`, because Claude Code skips relative paths. Requires Claude Code v2.1.280 or later. See [Load a plugin for one session](/docs/en/plugins/create#load-a-directory-or-archive-for-one-session) |
| `CLAUDE_CODE_PLUGIN_DIR_WATCH` | Controls whether a [mod](/docs/en/plugins/mods/overview) reloads when its code changes. By default, mods in [skills directories](/docs/en/plugins/org#keep-skills-directory-plugins-loading) reload in any session that takes more than one prompt, including [non-interactive](/docs/en/headless) sessions. Mods in `--plugin-dir` directories reload only in interactive terminal sessions. Set to `1` to make `--plugin-dir` mods reload the way skills-directory mods do, or `0` to turn reloading off everywhere. Requires Claude Code v2.1.287 or later |
| `CLAUDE_CODE_PLUGIN_GIT_TIMEOUT_MS` | Timeout in milliseconds for cloning or refreshing a plugin marketplace (default: 120000). Increase this value for large repositories or slow network connections. See [Git clone timed out](/docs/en/plugins/troubleshooting#git-clone-timed-out-after-120s) |
| `CLAUDE_CODE_PLUGIN_KEEP_MARKETPLACE_ON_FAILURE` | Set to `1` to skip the re-clone attempt and keep using the existing marketplace checkout when a marketplace refresh can't reach or authenticate to the remote. Useful in offline or airgapped environments where re-cloning would fail the same way. See [Marketplace updates fail in offline environments](/docs/en/plugins/troubleshooting#marketplace-updates-keep-failing-offline) |
| `CLAUDE_CODE_PLUGIN_PREFER_HTTPS` | Set to `1` to clone GitHub `owner/repo` shorthand sources over HTTPS instead of SSH. Applies to plugin install and update, and to `/plugin marketplace add` and `update`. Useful in CI runners, containers, or any environment without a configured SSH key for `github.com` |
| `CLAUDE_CODE_PLUGIN_SEED_DIR` | Path to one or more read-only plugin seed directories, separated by `:` on Unix or `;` on Windows. Use this to bundle a pre-populated plugins directory into a container image. Claude Code registers marketplaces from these directories at startup and uses pre-cached plugins without re-cloning. See [Pre-populate plugins for containers](/docs/en/plugins/org#seed-containers-and-ci) |
| `CLAUDE_CODE_POWERSHELL_RESPECT_EXECUTION_POLICY` | Set to `1` to make Claude Code respect the machine's effective execution policy instead of passing `-ExecutionPolicy Bypass` when it spawns PowerShell for tool calls, hooks, and status line commands. By default, Claude Code bypasses the execution policy at process scope so `.ps1` scripts and module imports work on Windows installs whose default policy is Restricted. Regardless of this variable, a process-scope bypass never overrides the Group Policy `MachinePolicy` or `UserPolicy` scopes |
| `CLAUDE_CODE_PRINT_BG_WAIT_CEILING_MS` | Ceiling in milliseconds on idle waiting for background work, such as subagents and workflows, after the final turn in [non-interactive mode](/docs/en/headless#background-tasks-at-exit) with the `-p` flag. Idle waiting starts over each time Claude takes a turn to handle a background result. Default: `600000`, or 10 minutes. See [which work outlasts the ceiling or stops early](/docs/en/headless#background-tasks-at-exit). Set to `0` to wait indefinitely. Requires Claude Code v2.1.182 or later |
| `CLAUDE_CODE_PROCESS_WRAPPER` | Launch the processes Claude Code starts from its own binary, such as the background service that hosts [agent view](/docs/en/agent-view) sessions, through a corporate launcher given as an argv prefix like `/opt/corp/launcher`. Set it in the `env` block of user or [managed settings](/docs/en/managed-settings), not as a shell export, so the detached background service inherits it; project and local settings can't set it. Equivalent to the [`processWrapper` setting](/docs/en/settings-reference#processwrapper), which requires Claude Code v2.1.210 or later; this variable takes precedence when both are set. The VS Code extension configures its own launcher separately through its `claudeProcessWrapper` setting. Ignored on Windows. See [Run Claude Code behind a corporate launcher](/docs/en/corporate-launcher) for the value format, what the launcher covers, and the contract the launcher must satisfy. Requires Claude Code v2.1.208 or later |
| `CLAUDE_CODE_PROJECT_DIR_NAME` | Set together with `CLAUDE_CONFIG_DIR` to name the directory under `projects/` where Claude Code stores that session's transcripts and auto memory, in place of a name derived from the working directory path. For example, starting Claude Code with `CLAUDE_CONFIG_DIR=/srv/tenant-a CLAUDE_CODE_PROJECT_DIR_NAME=work claude` stores them under `/srv/tenant-a/projects/work/`. Claude Code ignores this variable when `CLAUDE_CONFIG_DIR` is unset, and reads it only from the environment you start `claude` from, never from a [settings file `env` block](#in-settings-files). See [Name the project directory yourself](/docs/en/sessions#name-the-project-directory-yourself). Requires Claude Code v2.1.234 or later |
| `CLAUDE_CODE_PROMPT_CACHE_TTL` | Set to `5m` or `1h`, the only values Claude Code accepts, to choose the [prompt cache TTL](/docs/en/prompt-caching#cache-lifetime) for the main conversation: your interactive, `-p`, and SDK turns, plus the helpers that run inline with them. Takes precedence over the `promptCacheTtl` setting and over `ENABLE_PROMPT_CACHING_1H`, but `FORCE_PROMPT_CACHING_5M` overrides it. The API bills 1-hour cache writes at a higher rate. Requires Claude Code v2.1.242 or later |
| `CLAUDE_CODE_PROPAGATE_TRACEPARENT` | Set to `1` to propagate W3C trace context when `ANTHROPIC_BASE_URL` points at a custom proxy. While tracing is active, Claude Code then adds the `traceparent` header to model requests from your conversation and subagents and to `http` and `sse` MCP requests. Under the same conditions, it sets the `TRACEPARENT` environment variable for some local commands, such as Bash, PowerShell, and hook commands. See [Traces (beta)](/docs/en/monitoring-usage#traces-beta) |
| `CLAUDE_CODE_PROVIDER_MANAGED_BY_HOST` | Set by host platforms that embed Claude Code and manage model provider routing on its behalf. When set, Claude Code ignores provider-selection, endpoint, and authentication variables such as `CLAUDE_CODE_USE_BEDROCK`, `ANTHROPIC_BASE_URL`, and `ANTHROPIC_API_KEY` in settings files, so user settings can't override the host's routing. It also ignores model-selection keys such as `model`, `fallbackModel`, and `modelOverrides` in [managed settings](/docs/en/managed-settings), whichever managed source delivers them, so the host's model configuration takes precedence over an out-of-date managed model pin. The same goes for model-selection variables such as `ANTHROPIC_MODEL` and the `ANTHROPIC_DEFAULT_*_MODEL` family in a managed `env` block; an [`availableModels`](/docs/en/model-config#restrict-model-selection) allowlist in managed settings still applies unless the host supplies its own. Finally, Claude Code skips the automatic telemetry opt-out it otherwise applies on third-party providers such as Amazon Bedrock, Claude Platform on AWS, Google Cloud's Agent Platform, and Microsoft Foundry, so telemetry follows the standard `DISABLE_TELEMETRY` opt-out. See [Default behaviors by API provider](/docs/en/data-usage#default-behaviors-by-api-provider) |
| `CLAUDE_CODE_PROXY_RESOLVES_HOSTS` | Set to `1` to let the proxy perform DNS resolution instead of the caller, for environments where the proxy should resolve hostnames. When `CLAUDE_CODE_PROVIDER_MANAGED_BY_HOST` is set, set this variable in the environment of the process that starts Claude Code |
| `CLAUDE_CODE_REMOTE` | Set automatically to `true` when Claude Code is running as a [cloud session](/docs/en/claude-code-on-the-web). Read this from a hook or setup script to detect whether you are in a cloud session |
| `CLAUDE_CODE_REMOTE_SESSION_ID` | Set automatically in [cloud sessions](/docs/en/claude-code-on-the-web) to the current session's ID. Read this to construct a link back to the session transcript. See [Link output back to the session](/docs/en/cloud-environments#link-output-back-to-the-session) |
| `CLAUDE_CODE_RESTORE_CONFIG_FROM_BACKUP` | Set to `1` to have `claude -p` restore a [damaged `~/.claude.json`](/docs/en/errors#configuration-error-in-claude-json) from a backup and keep running. Changes made since that backup are lost. Claude Code ignores this variable in a settings file's `env` block. Requires Claude Code v2.1.348 or later |
| `CLAUDE_CODE_RESTRICTED` | Set to `1` to start the session in restricted mode, the same as passing [`--restricted`](/docs/en/cli-reference#cli-flags). Claude Code ignores this variable in a settings file's `env` block. Requires Claude Code v2.1.248 or later |
| `CLAUDE_CODE_RESUME_HINT_COMMAND` | In a wrapper script that starts Claude Code, set this to the name you type to run the wrapper, such as `mytool`. A local session then prints `mytool --resume <session-id>` at exit in place of `claude --resume <session-id>`. Claude Code ignores a name that doesn't match `^\w[\w-]*$`. It also ignores the variable in a settings file's `env` block. Requires Claude Code v2.1.323 or later |
| `CLAUDE_CODE_RESUME_INTERRUPTED_TURN` | Set to `1` to automatically resume if the previous session ended mid-turn. Used in SDK mode so the model continues without requiring the SDK to re-send the prompt. To turn this off in SDK mode, unset the variable or set it to `0`. For the VS Code chat panel, see [Continue conversations after a reload](/docs/en/vs-code-guide#continue-conversations-after-a-reload) |
| `CLAUDE_CODE_RESUME_INTERRUPTED_TURN_MAX_AGE_MS` | Maximum age in milliseconds of the last transcript message for `CLAUDE_CODE_RESUME_INTERRUPTED_TURN` to continue a turn on resume. Set it when scripts restart long-running agents, so Claude doesn't act on a stale prompt. When unset or `0`, most turns have no age limit, but a turn that ended in an API error has a six-hour limit. A negative or non-numeric value applies a one-hour limit. Requires Claude Code v2.1.211 or later |
| `CLAUDE_CODE_RESUME_PROMPT` | Override the continuation message Claude Code sends to Claude when `CLAUDE_CODE_RESUME_INTERRUPTED_TURN` continues an interrupted turn instead of resending its prompt, or when you resume a [deferred tool call](/docs/en/hooks#defer-a-tool-call-for-later) with `-p`. Defaults to `Continue from where you left off.`. An empty string uses the default |
| `CLAUDE_CODE_RESUME_SHOWS_CUT_OFF_CALLS` | Set to `1` to keep interrupted tool calls, marked as cut off, in a turn that `CLAUDE_CODE_RESUME_INTERRUPTED_TURN` continues. When unset, those calls can be dropped before the turn continues. With `1`, some calls can still be dropped, such as calls to subagents, skills, workflows, and tools that wait on a person. For the VS Code chat panel, see [Continue conversations after a reload](/docs/en/vs-code-guide#continue-conversations-after-a-reload). Requires Claude Code v2.1.309 or later |
| `CLAUDE_CODE_RETRY_WATCHDOG` | Set to `1` for unattended sessions. Keeps retrying `429` and `529` capacity errors past `CLAUDE_CODE_MAX_RETRIES`. Spend limits and exhausted usage credits [can end the retries](/docs/en/errors#when-the-retry-watchdog-stops-retrying). See [retry limits](/docs/en/errors#tune-retry-behavior) and [fast mode](/docs/en/fast-mode#handle-rate-limits). Requires Claude Code v2.1.186 or later |
| `CLAUDE_CODE_RETRY_WATCHDOG_MAX_WAIT_MS` | Maximum time in milliseconds that each API request spends waiting out `429` and `529` capacity errors when `CLAUDE_CODE_RETRY_WATCHDOG` is set. Once that time is spent, the next such error ends the request. Accepts a positive whole number in plain digits, such as `1800000` for 30 minutes. When unset, the wait has no limit. Requires Claude Code v2.1.295 or later |
| `CLAUDE_CODE_RETRY_WATCHDOG_USAGE_LIMIT_RECHECK_MS` | Minimum interval in milliseconds between checks of whether a [usage limit](/docs/en/errors#youve-hit-your-session-limit) has already been lifted, made while a request waits for that limit to reset with `CLAUDE_CODE_RETRY_WATCHDOG` set. When a check finds the limit lifted, the request goes out at once. Accepts a whole number in plain digits from `60000` (one minute) to `10800000` (three hours). Checks are made only for a claude.ai subscription's session or weekly limit while usage credits aren't in use, and not while `CLAUDE_CODE_DISABLE_NONESSENTIAL_TRAFFIC` is set. When this variable is unset or its value is outside that range, no checks are made. Requires Claude Code v2.1.305 or later |
| `CLAUDE_CODE_SAFE_MODE` | Set to `1` to start in safe mode and troubleshoot a broken configuration. With `--bg`, pass [`--safe-mode`](/docs/en/cli-reference#cli-flags) instead. [Some managed configuration stays on](/docs/en/debug-your-config#test-against-a-clean-configuration) |
| `CLAUDE_CODE_SCRIPT_CAPS` | JSON object limiting how many times specific scripts may be invoked per session when `CLAUDE_CODE_SUBPROCESS_ENV_SCRUB` is set. Keys are substrings matched against the command text; values are integer call limits. For example, `{"deploy.sh": 2}` allows `deploy.sh` to be called at most twice. Because matching is substring-based, shell-expansion tricks like `./scripts/deploy.sh $(evil)` still count against the cap. Runtime fan-out via `xargs` or `find -exec` is not detected, so treat this as a defense-in-depth control |
| `CLAUDE_CODE_SCROLL_SPEED` | Set the mouse wheel scroll multiplier in [fullscreen rendering](/docs/en/fullscreen#mouse-wheel-scrolling). Accepts any positive value up to 20, including fractional values below 1 such as `0.5` to slow accelerated trackpad and wheel scrolling in terminals that already amplify wheel events. Set to `3` to match `vim` if your terminal sends one wheel event per notch without amplification. Ignored in the JetBrains IDE terminal, where Claude Code uses its own scroll handling |
| `CLAUDE_CODE_SEND_FEEDBACK` | Removed on December 7, 2026, together with the [Claude-drafted feedback](/docs/en/tools-reference#sendfeedback-tool-behavior) it controlled |
| `CLAUDE_CODE_SESSIONEND_HOOKS_TIMEOUT_MS` | Override the time budget in milliseconds for [SessionEnd](/docs/en/hooks#sessionend) hooks. The value is also the timeout for each hook that sets no `timeout` of its own. Applies to session exit, `/clear`, and switching sessions via interactive `/resume`. By default the budget is 1.5 seconds, automatically raised to the highest per-hook `timeout` configured in settings files, up to 60 seconds. Timeouts on plugin-provided hooks do not raise the budget |
| `CLAUDE_CODE_SESSION_ID` | Set automatically to the current session ID in Bash and PowerShell tool subprocesses, [hook command](/docs/en/hooks) subprocesses, and stdio [MCP server](/docs/en/mcp) subprocesses. For Bash, PowerShell, and hooks, the value matches the `session_id` field in the hook JSON input and is updated on `/clear`. An MCP server subprocess retains the ID it was spawned with. On `--resume <session-id>`, the MCP server receives the resumed ID, matching hooks and Bash. On `--continue`, or on `--resume` without an explicit ID, it may receive the initial startup ID instead. Use this variable to correlate scripts and external tools with the Claude Code session that launched them |
| `CLAUDE_CODE_SHELL` | Set the shell Claude Code uses to run Bash tool commands. Accepts a path to a `bash` or `zsh` binary, for example `/opt/homebrew/bin/bash`. Other shells such as `fish` are not supported. If the value is not a working `bash` or `zsh` path, Claude Code ignores it and falls back to auto-detection. Auto-detection uses your `$SHELL` when it points to `bash` or `zsh`; otherwise, it searches your `PATH` and standard install locations for a working `zsh`, then `bash`, and picks the first it finds |
| `CLAUDE_CODE_SHELL_PREFIX` | Command prefix that wraps shell commands Claude Code spawns: Bash tool calls, [hook](/docs/en/hooks) commands, [status line](/docs/en/statusline) commands, and stdio [MCP server](/docs/en/mcp) startup commands. PowerShell hooks and exec-form hooks run without the prefix. Useful for logging or auditing. Setting a bare executable path such as `/path/to/logger.sh` runs each command as `/path/to/logger.sh '<command>'`. The wrapper receives the command line as a single shell-quoted argument in `$1`, so the wrapper must re-evaluate `$1` with a shell, for example `exec bash -c "$1"`. Treating `$1` as a bare executable path breaks stdio MCP servers that pass arguments such as `npx -y <package>`. For Bash tool calls, `$1` contains the full shell invocation Claude Code assembles, including environment setup, not only the command Claude ran |
| `CLAUDE_CODE_SHOW_HIDDEN_CHARACTERS` | Set to `1` to show invisible characters in Claude's replies and command output as codes such as `<U+200B>`, or `0` to leave them invisible. Requires Claude Code v2.1.326 or later |
| `CLAUDE_CODE_SIMPLE` | Set to `1` to run with a minimal system prompt and the Bash, file read, and file edit tools. MCP tools from `--mcp-config` are still available. For the Anthropic API, set `ANTHROPIC_API_KEY` in the environment or supply an `apiKeyHelper` in `--settings`. Equivalent to passing [`--bare`](/docs/en/headless#start-faster-with-bare-mode) |
| `CLAUDE_CODE_SIMPLE_SYSTEM_PROMPT` | Choose between Claude Code's full system prompt and a shorter one with abbreviated tool descriptions. When unset, Haiku 4.5, Sonnet 5, Opus 4.7, and earlier models in those families use the full prompt by default, and newer models use the shorter one. Set to `1` to use the shorter prompt on any model. Set to `0`, `false`, `no`, or `off` to use the full prompt on any model, even where an experiment or server configuration would otherwise select the shorter one. Either prompt keeps the full tool set, hooks, MCP servers, and CLAUDE.md discovery |
| `CLAUDE_CODE_SKIP_ANTHROPIC_AWS_AUTH` | Skip client-side authentication for [Claude Platform on AWS](/docs/en/claude-platform-on-aws), for gateways that sign requests themselves |
| `CLAUDE_CODE_SKIP_ANTHROPIC_GOOGLE_CLOUD_AUTH` | Skip Google Cloud authentication for [Claude Models on Google Cloud (Anthropic managed)](/docs/en/claude-models-on-google-cloud-anthropic-managed), for gateways that attach the credentials themselves |
| `CLAUDE_CODE_SKIP_AWS_CRED_CACHE` | Set to `1` to turn off the in-process cache of credentials resolved from the AWS default credential provider chain, so Claude Code resolves the chain on every API request. With the cache off, an SSO-backed profile requests credentials from IAM Identity Center on every request. See [credential caching and resolution timeout](/docs/en/amazon-bedrock#credential-caching-and-resolution-timeout) |
| `CLAUDE_CODE_SKIP_BEDROCK_AUTH` | Skip AWS authentication for Amazon Bedrock (for example, when using an LLM gateway) |
| `CLAUDE_CODE_SKIP_FAST_MODE_NETWORK_ERRORS` | Set to `1` to treat a failed [fast mode](/docs/en/fast-mode#use-fast-mode-behind-proxies-and-llm-gateways) availability check as available, for networks that block the check's direct request to `api.anthropic.com`. Claude Code still honors a "disabled by your organization" response |
| `CLAUDE_CODE_SKIP_FAST_MODE_ORG_CHECK` | Set to `1` to skip the client-side [fast mode](/docs/en/fast-mode#use-fast-mode-behind-proxies-and-llm-gateways) availability check, for proxies that intercept the check's request rather than refuse it |
| `CLAUDE_CODE_SKIP_FOUNDRY_AUTH` | Skip Azure authentication for Microsoft Foundry, for a proxy or gateway that injects its own `Authorization` header. Claude Code sends requests without an Azure credential and preserves the `Authorization` header you supply, for example through `ANTHROPIC_CUSTOM_HEADERS`. Ignored when `ANTHROPIC_FOUNDRY_API_KEY` or `ANTHROPIC_FOUNDRY_AUTH_TOKEN` is set |
| `CLAUDE_CODE_SKIP_MANTLE_AUTH` | Skip AWS authentication for Amazon Bedrock Mantle (for example, when using an LLM gateway) |
| `CLAUDE_CODE_SKIP_MODEL_ACCESS_MEMORY` | Set to `1` to stop the [startup model checks](/docs/en/amazon-bedrock#startup-model-checks) on [Amazon Bedrock](/docs/en/amazon-bedrock) and [Google Cloud's Agent Platform](/docs/en/google-vertex-ai) from remembering which models your account can't invoke. By default, the checks keep that result on this machine for up to a day. Requires Claude Code v2.1.285 or later |
| `CLAUDE_CODE_SKIP_PROMPT_HISTORY` | Set to `1` to skip writing prompt history and session transcripts to disk in an interactive, `-p`, or Agent SDK session. Useful for ephemeral scripted sessions |
| `CLAUDE_CODE_SKIP_VERTEX_AUTH` | Skip Google authentication for Google Cloud's Agent Platform (for example, when using an LLM gateway) |
| `CLAUDE_CODE_STARTUP_FAILURE_RESULTS` | Set to `1` to have a session started with `--output-format stream-json` write a [result message naming why Claude Code refused to start](/docs/en/agent-sdk/typescript#startup_failure_reason) for startup failures that otherwise end with stderr alone. Requires Claude Code v2.1.274 or later |
| `CLAUDE_CODE_STOP_HOOK_BLOCK_CAP` | Maximum number of consecutive times a [Stop](/docs/en/hooks#stop) or [SubagentStop](/docs/en/hooks#subagentstop) hook may block the turn from ending before Claude Code overrides it and ends the turn anyway (default: 8). Set to `0` to disable the cap. Raise this if your hook legitimately needs more iterations to resolve |
| `CLAUDE_CODE_STRICT_INLINE_SHELL_RM_PROMPT` | Set to `1` to flag more of the [`-c` scripts](/docs/en/permission-modes#removals-inside-nested-commands-and-inline-scripts) that Claude Code can't check, including ones that name neither `rm` nor `rmdir`. Set it in the environment that launches Claude Code, not a settings `env` block. Has no effect when `CLAUDE_CODE_DISABLE_INLINE_SHELL_RM_PROMPT` is `1`. Requires Claude Code v2.1.299 or later |
| `CLAUDE_CODE_SUBAGENT_EFFORT` | The default [effort level](/docs/en/model-config#adjust-effort-level) for [subagents](/docs/en/sub-agents#choose-an-effort-level) and [workflow](/docs/en/workflows) agents: `low`, `medium`, `high`, `xhigh`, or `max`. It doesn't apply to forks, forked skills, or teammates. Requires Claude Code v2.1.315 or later |
| `CLAUDE_CODE_SUBAGENT_HISTORY` | Set to `0` to hide the **Earlier in this session** row in `/tasks`. That row lists [subagents that have ended](/docs/en/sub-agents#finished-subagents-in-the-panel-and-task-list) |
| `CLAUDE_CODE_SUBAGENT_MODEL` | The default model for [subagents](/docs/en/sub-agents#choose-a-model), [agent team](/docs/en/agent-teams#specify-teammates-and-models) teammates, and [workflow](/docs/en/workflows) agents that aren't assigned a model another way. Accepts an alias such as `haiku` or a full model name. Two sources take precedence over it: a model Claude passes when it spawns the agent, and a `model` field in the agent's definition, including `inherit`. To change that, set [`CLAUDE_CODE_SUBAGENT_MODEL_FORCE`](/docs/en/sub-agents#run-every-subagent-on-one-model). See [Choose a model](/docs/en/sub-agents#choose-a-model) for the full order. Setting it to `inherit` is the same as leaving it unset. Before v2.1.251, this variable overrode both the per-invocation model and the definition's `model` field |
| `CLAUDE_CODE_SUBAGENT_MODEL_FORCE` | Set to `1` to force one model onto subagents, teammates, and workflow agents. See [Run every subagent on one model](/docs/en/sub-agents#run-every-subagent-on-one-model) for which model is used. Requires Claude Code v2.1.257 or later |
| `CLAUDE_CODE_SUBAGENT_PROMPT_CACHE_TTL` | Set to `5m` or `1h`, the only values Claude Code accepts, to choose the [prompt cache TTL](/docs/en/prompt-caching#cache-lifetime) for requests outside the main conversation, such as [subagents](/docs/en/sub-agents), workflows, and background work. Takes precedence over the `subagentPromptCacheTtl` setting and over `ENABLE_PROMPT_CACHING_1H`; `FORCE_PROMPT_CACHING_5M` overrides it. The API bills 1-hour cache writes at a higher rate. Requires Claude Code v2.1.242 or later |
| `CLAUDE_CODE_SUBPROCESS_ENV_SCRUB` | Set to `1` to strip credentials from the environments of the subprocesses Claude Code starts, such as Bash commands, hooks, and stdio MCP servers. The scrub recognizes a credential by its variable name or its value, and it leaves GitHub tokens and proxy settings in place. See [What the subprocess environment scrub removes](#what-the-subprocess-environment-scrub-removes). `claude-code-action` sets this automatically when `allowed_non_write_users` is configured |
| `CLAUDE_CODE_SYNC_PLUGIN_INSTALL` | Set to `1` in non-interactive mode with the `-p` flag to wait for plugin installation to complete before the first query. Without this, plugins install in the background and may not be available on the first turn |
| `CLAUDE_CODE_SYNC_PLUGIN_INSTALL_TIMEOUT_MS` | Timeout in milliseconds for the stage of synchronous plugin installation that includes adding marketplaces. When exceeded, Claude Code moves on to loading plugins from the marketplaces added so far. When unset, Claude Code waits until that stage completes |
| `CLAUDE_CODE_SYNC_SKILLS` | Set to `1` to make Claude Code download the skills enabled for your claude.ai account. A `-p` run on a machine that hasn't synced skills before also waits up to `CLAUDE_CODE_SYNC_SKILLS_WAIT_TIMEOUT_MS` for the skill list. Requires claude.ai authentication. Terminal sessions where you sign in with your claude.ai account [sync these skills](/docs/en/skills#where-synced-skills-load) without this variable. In an interactive session, the variable requires v2.1.323 or later |
| `CLAUDE_CODE_SYNC_SKILLS_INSTALL_TIMEOUT_MS` | Timeout in milliseconds for the skills resync that runs mid-session when an app built on the [Agent SDK](/docs/en/agent-sdk/typescript#query-object) reloads skills (default: 30000). When exceeded, the reload continues with whichever skills have arrived, and the remaining downloads finish in the background |
| `CLAUDE_CODE_SYNC_SKILLS_WAIT_TIMEOUT_MS` | Timeout in milliseconds for the skill list wait that `CLAUDE_CODE_SYNC_SKILLS` describes (default: 5000). When exceeded, the first query runs with whichever skills have arrived |
| `CLAUDE_CODE_SYNTAX_HIGHLIGHT` | Set to `false` to disable syntax highlighting in diffs, code blocks, and file previews. Before v2.1.339, the variable covered diffs only |
| `CLAUDE_CODE_TASK_LIST_ID` | Share a task list across sessions. Set the same ID in multiple Claude Code instances to coordinate on a shared task list, in [sessions that have the Task tools](/docs/en/tools-reference#task-tool-availability). See [Task list](/docs/en/interactive-mode#task-list) |
| `CLAUDE_CODE_TMPDIR` | Override the temp directory used for internal temp files. Claude Code appends `/claude-{uid}/` to this path on Unix, or `/claude/` on Windows. Default: `/tmp` on macOS, `os.tmpdir()` on Linux and Windows. On macOS and Linux, [sandboxed](/docs/en/sandboxing) Bash subprocesses receive a short fallback `$TMPDIR` under the system default when your override is a long path, since some tools fail when temp paths get too long. Unsandboxed Bash commands inherit your shell's `$TMPDIR` when it is set. On native Windows, when your shell doesn't set `$TMPDIR`, a Bash command that references `$TMPDIR` receives your override, or `%TEMP%` when you haven't set one. Claude Code's own temp files always use your override. Set it in your shell, user settings, or managed settings. Ignored in [project and local settings](/docs/en/settings-reference#variables-claude-code-ignores-in-env) |
| `CLAUDE_CODE_TMUX_TRUECOLOR` | Set to any non-empty value, such as `1`, to allow 24-bit truecolor output inside tmux. **Setting it to `0` or `false` still allows truecolor**, unlike most on/off variables; unset the variable to restore the 256-color clamp. By default, Claude Code clamps to 256 colors when `$TMUX` is set because tmux does not pass through truecolor escape sequences unless configured to. Set this after adding `set -ga terminal-overrides ',*:Tc'` to your `~/.tmux.conf`. See [Terminal configuration](/docs/en/terminal-config) for other tmux settings |
| `CLAUDE_CODE_TOOL_MEMORY_CGROUP_EXCLUDE` | On Linux and WSL, set to a comma-separated list of the kinds of processes Claude Code [excludes from the tool memory cap](/docs/en/tools-reference#memory-limit-on-linux-and-wsl), such as `mcp` or `lsp`. Set to `none` to cap every kind, or to `all-new` to cap only Bash, PowerShell, and Monitor tool commands. Claude Code keeps Bash, PowerShell, and Monitor tool commands under the cap regardless of what you list. Requires Claude Code v2.1.246 or later |
| `CLAUDE_CODE_TOOL_MEMORY_LIMIT` | On Linux and WSL, set to a size such as `4G` to [cap the memory that Bash and PowerShell tool commands can use](/docs/en/tools-reference#memory-limit-on-linux-and-wsl). On v2.1.246 or later, the cap also covers Monitor tool commands. Write the size in plain digits, either alone for a number of bytes or with a `K`, `M`, `G`, or `T` suffix. Set to `0` or `off` to turn the cap off. Once the first process Claude Code starts has turned the cap on or off, a changed value takes effect the next time you launch `claude`. Requires Claude Code v2.1.233 or later |
| `CLAUDE_CODE_TRANSCRIPT_LOCAL_GC` | Set to `1` to limit how large the [transcript file](/docs/en/sessions#where-transcripts-are-stored) of a long `-p` or Agent SDK session grows. After each compaction, once the file is larger than 5 MB, Claude Code removes the history from before that compaction. On v2.1.296 or later, the file stays as it is when removing that history would shrink it by less than 10%. Resuming the session restores the same conversation whether or not the file was trimmed. Set it in the environment you start Claude Code from, since a settings `env` block can't turn it on. Requires Claude Code v2.1.287 or later |
| `CLAUDE_CODE_USER_DIALOG_TIMEOUT_MS` | Deadline in milliseconds for the dialogs that [`dialogExpiry`](/docs/en/settings-reference#dialogexpiry) covers. Overrides that setting. `0` or a negative value disables the deadline. Ignored in [project and local settings](/docs/en/settings-reference#variables-claude-code-ignores-in-env) |
| `CLAUDE_CODE_USE_ANTHROPIC_AWS` | Use [Claude Platform on AWS](/docs/en/claude-platform-on-aws) |
| `CLAUDE_CODE_USE_ANTHROPIC_GOOGLE_CLOUD` | Use [Claude Models on Google Cloud (Anthropic managed)](/docs/en/claude-models-on-google-cloud-anthropic-managed) |
| `CLAUDE_CODE_USE_BEDROCK` | Use [Amazon Bedrock](/docs/en/amazon-bedrock) |
| `CLAUDE_CODE_USE_FOUNDRY` | Use [Microsoft Foundry](/docs/en/microsoft-foundry) |
| `CLAUDE_CODE_USE_MANTLE` | Use the Amazon Bedrock [Mantle endpoint](/docs/en/amazon-bedrock#use-the-mantle-endpoint) |
| `CLAUDE_CODE_USE_POWERSHELL_TOOL` | On Linux, macOS, and WSL, set to `1` to enable the [PowerShell tool](/docs/en/tools-reference#powershell-tool), which requires `pwsh` on your `PATH`. On Windows without Git Bash, the tool is enabled automatically. On Windows with Git Bash, it's on by default for claude.ai and Console accounts; set to `0` to turn it off. With Git Bash, set to `1` to enable it in Amazon Bedrock, Google Cloud's Agent Platform, and Microsoft Foundry sessions |
| `CLAUDE_CODE_USE_VERTEX` | Use [Google Cloud's Agent Platform](/docs/en/google-vertex-ai) |
| `CLAUDE_CODE_WARN_DISK_FREE_GIB` | Set to a whole number of GiB, such as `10`, to have Claude Code warn Claude when free space on the working directory's filesystem falls below that amount. The warning is a system reminder saying how much is free. The reminder is off when the variable is unset, `0`, or not plain digits. Set it in the environment that launches Claude Code, since Claude Code ignores a copy delivered through a settings `env` block. Requires Claude Code v2.1.304 or later |
| `CLAUDE_CODE_WARN_MEMORY_FREE_GIB` | On Linux and WSL, set to a whole number of GiB, such as `4`, to have Claude Code warn Claude when available memory falls below that amount. The warning is a system reminder saying how much is available. The reminder is off when the variable is unset, `0`, or not plain digits. Set it in the environment that launches Claude Code, since Claude Code ignores a copy delivered through a settings `env` block. Requires Claude Code v2.1.304 or later |
| `CLAUDE_CODE_WEBFETCH_CACHE_TTL_MS` | Set to the number of milliseconds [WebFetch](/docs/en/tools-reference#webfetch-tool-behavior) keeps each fetched page cached. The default is `900000`, which is 15 minutes. Takes plain digits only; `0`, a decimal, or any other spelling keeps the default. Claude Code reads the value once per launch, so a change in a settings `env` block applies when you next launch `claude` |
| `CLAUDE_CODE_WEBFETCH_DEADLINE_MS` | Upper bound in milliseconds on how long [WebFetch](/docs/en/tools-reference#webfetch-tool-behavior) waits for a page to download, including any redirects it follows. A download that hasn't completed by then fails with a deadline error. The default is `300000`, which is five minutes. Set to `0` to remove the limit. Takes plain digits only; a decimal or any other spelling keeps the default. Requires Claude Code v2.1.268 or later |
| `CLAUDE_CODE_WEBFETCH_SILENCE_MS` | Maximum milliseconds that [WebFetch](/docs/en/tools-reference#webfetch-tool-behavior) waits with no data before failing with a message such as `No data for 30s`. Default `30000` on v2.1.336 or later. Set to `0` to turn this limit off. With `0` or a value above `60000`, a fetch can still time out after 60 seconds with no data. Setting a value removes a 10-second connection limit on v2.1.359 or later. Requires Claude Code v2.1.333 or later |
| `CLAUDE_CODE_WEB_SEARCH_MODEL` | Model that runs [WebSearch](/docs/en/tools-reference#websearch-tool-behavior) searches and summarizes the results in local sessions: an alias such as `sonnet`, a full model ID, or `inherit` for the model that requested the search. Claude Code ignores a model that [`availableModels`](/docs/en/model-config#restrict-model-selection) blocks. Requires Claude Code v2.1.349 or later |
| `CLAUDE_CODE_WEB_SEARCH_REFILLS_PER_HOUR` | Rate at which a session's [WebSearch limit](/docs/en/tools-reference#session-search-limit) refills, in calls per hour. The default is `100` in an interactive terminal session. In a [non-interactive](/docs/en/headless) session the default is `0`, which turns refill off. Takes plain digits only; any other spelling reads as unset. Requires Claude Code v2.1.290 or later |
| `CLAUDE_CODE_WORKER_CHECKIN_SCHEDULE` | When `CLAUDE_AUTO_BACKGROUND_TASKS` is set to `1`, how long Claude Code waits before each reminder to Claude to check on [background subagents](/docs/en/sub-agents#run-subagents-in-foreground-or-background) that are still running. Takes one or more comma-separated waits in whole seconds from `1` to `86400`, such as `600` or `600,1800,3600`. Each value is the wait before the next reminder, and the last value repeats. Takes plain digits only; any other value or spelling reads as unset. When unset, there are no reminders. Requires Claude Code v2.1.283 or later |
| `CLAUDE_CODE_WORKFLOW_MAX_CONCURRENT_AGENTS` | How many agents a single [workflow](/docs/en/workflows) run executes at once, from `1` to `256`. By default, a run executes up to 16 agents at once, fewer when Claude Code has fewer CPUs available; queued `agent()` calls wait for a free slot. Each running agent's transcript stays in Claude Code's memory, so higher values raise memory use. Takes plain digits only; out-of-range values and other spellings keep the default. Requires Claude Code v2.1.269 or later |
| `CLAUDE_CODE_WORKFLOW_PREFIX_STAGGER_MS` | Upper bound in milliseconds on how long a [workflow](/docs/en/workflows) agent waits for a same-prefix sibling's first response to begin before sending its own first request. When a fan-out starts several agents that share a [prompt-cache prefix](/docs/en/workflows#prompt-caching-in-a-fan-out), Claude Code holds all but the first agent for up to this long so the rest read the cached prefix instead of each processing it uncached. Default `5000`. Set to `0` to disable the wait. When `DISABLE_PROMPT_CACHING` is set, agents never wait. Requires Claude Code v2.1.229 or later |
| `CLAUDE_CODE_YOU_SHOULD_KNOW_DEBUG` | Set to `1` to show, above the prompt, a line for each of the last three checks the [You should know mod](/docs/en/interactive-mode#you-should-know-suggestions) made in this session. Use it to confirm the mod is checking when no notes appear. Requires Claude Code v2.1.287 or later |
| `CLAUDE_CONFIG_DIR` | Override the configuration directory (default: `~/.claude`). All settings, session history, and plugins are stored under this path. For credentials, see [where Claude Code stores credentials](/docs/en/authentication#credential-management). Useful for running multiple accounts side by side: for example, `alias claude-work='CLAUDE_CONFIG_DIR=~/.claude-work claude'`. Set it in your shell, user settings, or managed settings. In a settings file, write the [absolute path](#in-settings-files). Ignored in [project and local settings](/docs/en/settings-reference#variables-claude-code-ignores-in-env) |
| `CLAUDE_EFFORT` | Set automatically in Bash tool subprocesses and hook commands to the [effort level](/docs/en/model-config#adjust-effort-level) setting when the subprocess starts: `low`, `medium`, `high`, `xhigh`, or `max`. Matches the `effort.level` field passed to [hooks](/docs/en/hooks). Only set when the current model supports the effort parameter |
| `CLAUDE_ENABLE_BYTE_WATCHDOG` | Set to `1` to force-enable the byte-level streaming idle watchdog, or set to `0` to force-disable it. `0` also turns off the [first-byte deadline](/docs/en/network-config#streaming-idle-watchdogs) on the connections where that deadline runs. When unset, the watchdog is enabled by default for direct Anthropic API and [Claude Platform on AWS](/docs/en/claude-platform-on-aws) connections, and for streaming responses on [gateway](/docs/en/gateways) connections reached through `ANTHROPIC_BASE_URL` or `ANTHROPIC_AWS_BASE_URL` |
| `CLAUDE_ENABLE_BYTE_WATCHDOG_BEDROCK` | Set to `1` to enable the byte-level streaming idle watchdog on Amazon Bedrock `vnd.amazon.eventstream` responses, which also enables the [first-byte deadline](/docs/en/network-config#streaming-idle-watchdogs) on Bedrock streaming requests. Off by default. Configure the timeout with `CLAUDE_STREAM_IDLE_TIMEOUT_MS` |
| `CLAUDE_ENABLE_STREAM_WATCHDOG` | Set to `0` to force-disable the event-level streaming idle watchdog, or set to `1` to force-enable it. When unset, the watchdog is on by default for all providers. Configure the timeout with `CLAUDE_STREAM_IDLE_TIMEOUT_MS`; for the other stall timers that run alongside this one, see [Streaming idle watchdogs](/docs/en/network-config#streaming-idle-watchdogs) |
| `CLAUDE_ENV_FILE` | Path to a shell script whose contents Claude Code runs before each Bash command in the same shell process, so exports in the file are visible to the command. Use to persist virtualenv or conda activation across commands. PowerShell commands receive its variables too, in v2.1.296 or later, under the conditions in [Persisted variables in PowerShell commands](/docs/en/hooks#persisted-variables-in-powershell-commands). Also populated dynamically by [SessionStart](/docs/en/hooks#persist-environment-variables), [Setup](/docs/en/hooks#setup), [CwdChanged](/docs/en/hooks#cwdchanged), and [FileChanged](/docs/en/hooks#filechanged) hooks |
| `CLAUDE_GATEWAY_KEY_EXCHANGES` | On a [Claude apps gateway](/docs/en/claude-apps-gateway) host, a colon-separated list of TLS key exchanges the gateway offers when it connects out, preferred first, such as `X25519MLKEM768:P-384:P-256:X25519`. A server that accepts none of them refuses the connection, and an unknown name stops the gateway from starting. Postgres connections use the list only with `sslmode=verify-ca` or `sslmode=verify-full`. Requires Claude Code v2.1.348 or later |
| `CLAUDE_JOB_DIR` | Set by Claude Code in each [background session](/docs/en/agent-view) to that session's `~/.claude/jobs/<id>` directory. Shell commands that the session runs inherit it. Write scratch files to [`$CLAUDE_JOB_DIR/tmp`](/docs/en/agent-view#where-state-is-stored). Claude's `Write` and `Edit` calls there don't prompt for permission, and the directory is removed when the session is deleted |
| `CLAUDE_PID` | Claude Code sets this to its own process ID in the subprocesses it spawns: Bash and PowerShell tool commands and hook commands. On Linux, the Bash tool's shell integration uses it to refuse a `pkill` pattern that would match the Claude Code process itself; see [the error reference](/docs/en/errors#pkill-pattern-matches-the-claude-code-process). Read it from your own scripts to identify or signal the parent Claude Code process deliberately. Requires Claude Code v2.1.214 or later |
| `CLAUDE_REMOTE_CONTROL_SESSION_NAME_PREFIX` | Prefix for auto-generated [Remote Control](/docs/en/remote-control) session names when no explicit name is provided. Defaults to your machine's hostname, producing names like `myhost-graceful-unicorn`. The `--remote-control-session-name-prefix` CLI flag sets the same value for a single invocation |
| `CLAUDE_STREAM_FIRST_BYTE_TIMEOUT_MS` | Deadline in milliseconds for the first response byte of a streaming request, on the connections where the [first-byte deadline](/docs/en/network-config#streaming-idle-watchdogs) runs. For how Claude Code clamps and extends your value, see [No response from API](/docs/en/errors#no-response-from-api) |
| `CLAUDE_STREAM_IDLE_TIMEOUT_MS` | Timeout in milliseconds before the event- and byte-level streaming idle watchdogs close a stalled connection. When you set this variable explicitly, the minimum is `300000` (5 minutes); lower values are silently raised to that minimum to absorb extended thinking pauses and proxy buffering. The byte-level watchdog also caps the value at 30 minutes. `CLAUDE_BYTE_STREAM_IDLE_TIMEOUT_MS` takes precedence over this variable for the byte-level watchdog. For each watchdog's default when the variable is unset, see [Streaming idle watchdogs](/docs/en/network-config#streaming-idle-watchdogs) |
| `CLAUDE_SUBAGENT_BG_SHELL_MAX_MS` | Removed in v2.1.260 and now a no-op. Previously capped how long a [background shell command](/docs/en/interactive-mode#background-bash-commands) that a [subagent](/docs/en/sub-agents) started could run, in milliseconds, with a 60-minute default. See [the background command lifetime rules](/docs/en/tools-reference#background-commands) |
| `DEBUG` | Set to `1` to enable debug mode, equivalent to launching with [`--debug`](/docs/en/cli-reference#cli-flags). Debug logs are written to `~/.claude/debug/<session-id>.txt`, or to the path set by `CLAUDE_CODE_DEBUG_LOGS_DIR`. Only the truthy values `1`, `true`, `yes`, and `on` enable debug mode, so namespace patterns like `DEBUG=express:*` set for other tools do not trigger it |
| `DISABLE_AUTOUPDATER` | Set to `1` to disable automatic background updates. Manual `claude update` still works. Use `DISABLE_UPDATES` to block both |
| `DISABLE_AUTO_COMPACT` | Set to `1` to disable automatic compaction, along with [idle compaction](/docs/en/settings-reference#idlecompaction). The manual `/compact` command remains available. Use when you want explicit control over when compaction occurs. Overrides the [`autoCompactEnabled`](/docs/en/settings-reference#autocompactenabled) setting |
| `DISABLE_COMPACT` | Set to `1` to disable all compaction, including `/compact` and the [rewind menu's summarize options](/docs/en/checkpointing#rewind-and-summarize) |
| `DISABLE_COST_WARNINGS` | Set to `1` to disable cost warning messages |
| `DISABLE_DOCTOR_COMMAND` | Set to `1` to hide the [`/doctor`](/docs/en/commands#all-commands) setup checkup skill and its `/checkup` alias. Useful for managed deployments where users shouldn't run setup diagnostics from a session. The `claude doctor` terminal command still runs |
| `DISABLE_ERROR_REPORTING` | Set to any non-empty value, such as `1`, to opt out of error reporting. **Setting it to `0` or `false` still opts out**, unlike most on/off variables; unset the variable to turn error reporting back on |
| `DISABLE_EXTRA_USAGE_COMMAND` | Set to `1` to hide the `/usage-credits` command that lets users purchase additional usage beyond rate limits |
| `DISABLE_FEEDBACK_COMMAND` | Set to `1` to disable the `/feedback` command and [Claude-drafted feedback](/docs/en/tools-reference#sendfeedback-tool-behavior). Also disables `/bug` and `/share`, which report through the same path; before v2.1.212 they were aliases of `/feedback`, so the command was disabled under every name. The older name `DISABLE_BUG_COMMAND` is also accepted |
| `DISABLE_GROWTHBOOK` | Set to `1` to turn off [feature-flag fetching](#features-that-need-feature-flag-fetching). Requires Claude Code v2.1.124 or later. Superseded by `CLAUDE_CODE_DISABLE_FEATURE_FLAGS`, which requires v2.1.319 or later: use that name unless a machine on v2.1.318 or earlier reads the configuration. This name still works |
| `DISABLE_INSTALLATION_CHECKS` | Set to `1` to disable installation warnings. Use only when manually managing the installation location, as this can mask issues with standard installations |
| `DISABLE_INSTALL_GITHUB_APP_COMMAND` | Set to `1` to hide the `/install-github-app` command. Already hidden when using third-party providers (Amazon Bedrock, Google Cloud's Agent Platform, or Microsoft Foundry) |
| `DISABLE_INTERLEAVED_THINKING` | Set to `1` to prevent sending the interleaved-thinking beta header. Useful when your LLM gateway or provider does not support [interleaved thinking](https://platform.claude.com/docs/en/build-with-claude/thinking/interleaved) |
| `DISABLE_LOGIN_COMMAND` | Set to `1` to hide the `/login` command. Useful when authentication is handled externally via API keys or `apiKeyHelper` |
| `DISABLE_LOGOUT_COMMAND` | Set to `1` to hide the `/logout` command |
| `DISABLE_PROMPT_CACHING` | Set to `1` to disable [prompt caching](/docs/en/prompt-caching#disable-prompt-caching) for all models (takes precedence over per-model settings) |
| `DISABLE_PROMPT_CACHING_FABLE` | Set to `1` to disable prompt caching for Fable models |
| `DISABLE_PROMPT_CACHING_HAIKU` | Set to `1` to disable prompt caching for the [default Haiku model](/docs/en/prompt-caching#disable-prompt-caching), wherever it runs |
| `DISABLE_PROMPT_CACHING_OPUS` | Set to `1` to disable prompt caching for the [default Opus model](/docs/en/prompt-caching#disable-prompt-caching) |
| `DISABLE_PROMPT_CACHING_SONNET` | Set to `1` to disable prompt caching for the [default Sonnet model](/docs/en/prompt-caching#disable-prompt-caching) |
| `DISABLE_TELEMETRY` | Set to any non-empty value, such as `1`, to opt out of telemetry. **Setting it to `0` or `false` still opts out**, unlike most on/off variables; unset the variable to turn telemetry back on. Telemetry events don't include user data like code, file paths, or Bash commands. Also disables [feature-flag fetching](#features-that-need-feature-flag-fetching). See [Turn telemetry off for your organization](/docs/en/managed-settings#turn-telemetry-off-for-your-organization) |
| `DISABLE_UPDATES` | Set to `1` to block all updates, including manual `claude update` and `claude install`. Stricter than `DISABLE_AUTOUPDATER`. Use when you distribute Claude Code through your own channels and users should not self-update |
| `DISABLE_UPGRADE_COMMAND` | Set to `1` to hide the `/upgrade` command |
| `DO_NOT_TRACK` | Set to `1` to opt out of telemetry, with the same effect as `DISABLE_TELEMETRY`, including on [feature-flag fetching](#features-that-need-feature-flag-fetching). Claude Code honors this variable as the cross-tool convention recognized by many developer CLIs and reads it as a standard boolean, so `0` leaves telemetry on |
| `ENABLE_BETA_TRACING_DETAILED` | Set to `1`, and set `BETA_TRACING_ENDPOINT` to your OTLP/HTTP collector endpoint, to turn on [detailed beta tracing](/docs/en/monitoring-usage#traces-beta), which adds content-bearing span attributes and the `claude_code.hook` span. Interactive CLI sessions also require your organization to be allowlisted for the beta. Both variables are ignored in [project and local settings](/docs/en/settings-reference#variables-claude-code-ignores-in-env) |
| `ENABLE_CLAUDEAI_MCP_SERVERS` | Set to `false` to stop Claude Code from fetching [claude.ai MCP servers](/docs/en/mcp#use-mcp-servers-from-claude-ai). Enabled by default for logged-in users. To turn them off from a settings file, use the [`disableClaudeAiConnectors`](/docs/en/settings-reference#disableclaudeaiconnectors) setting instead |
| `ENABLE_PROMPT_CACHING_1H` | Set to `1` to request a 1-hour [prompt cache TTL](/docs/en/prompt-caching#cache-lifetime) instead of the default 5 minutes. Intended for API key, [Amazon Bedrock](/docs/en/amazon-bedrock), [Google Cloud's Agent Platform](/docs/en/google-vertex-ai), [Microsoft Foundry](/docs/en/microsoft-foundry), and [Claude Platform on AWS](/docs/en/claude-platform-on-aws) users. For subscription users within included usage, Claude Code requests the 1-hour TTL automatically on the [main conversation](/docs/en/prompt-caching#which-ttl-each-request-gets). Subscription users drawing on [usage credits](https://support.claude.com/en/articles/12429409-extra-usage-for-paid-claude-plans) can set it to keep the 1-hour TTL. 1-hour cache writes are billed at a higher rate. To choose the TTL separately for the main conversation and for requests outside it, use `CLAUDE_CODE_PROMPT_CACHE_TTL` and `CLAUDE_CODE_SUBAGENT_PROMPT_CACHE_TTL`, which take precedence over this variable |
| `ENABLE_PROMPT_CACHING_1H_BEDROCK` | Deprecated. Use `ENABLE_PROMPT_CACHING_1H` instead. Has no effect on [Claude apps gateway](/docs/en/claude-apps-gateway) sessions, even when the gateway routes to Amazon Bedrock |
| `ENABLE_TOOL_SEARCH` | Controls [MCP tool search](/docs/en/mcp#scale-with-mcp-tool-search). Unset or `true` defers MCP tools, except in the [cases that keep tool search off](/docs/en/mcp#configure-tool-search). `auto` turns tool search on once definitions reach 10% of the context window. `auto:N` sets a custom threshold, such as `auto:5` for 5%. `false` loads all tools upfront. If a gateway rejects tool search, see [Tool search through an LLM gateway](/docs/en/mcp#tool-search-through-a-gateway) |
| `FORCE_AUTOUPDATE_PLUGINS` | Set to `1` to force plugin auto-updates even when the main auto-updater is disabled via `DISABLE_AUTOUPDATER` |
| `FORCE_HYPERLINK` | Set to `1` to enable clickable OSC 8 hyperlinks when your terminal supports them but Claude Code doesn't detect that support. When unset, Claude Code enables most hyperlinks only when it detects terminal support. The footer [PR or merge request badge](/docs/en/interactive-mode#pr-review-status) and long sign-in URLs are links either way. Set to `0`, `false`, `no`, or `off` to render all of them as plain text. Before v2.1.314, `false`, `no`, and `off` enabled hyperlinks instead |
| `FORCE_PROMPT_CACHING_5M` | Set to `1` to force the 5-minute prompt cache TTL even when the 1-hour TTL would otherwise apply. Overrides `CLAUDE_CODE_PROMPT_CACHE_TTL`, `CLAUDE_CODE_SUBAGENT_PROMPT_CACHE_TTL`, `ENABLE_PROMPT_CACHING_1H`, and the `promptCacheTtl` and `subagentPromptCacheTtl` settings |
| `HTTP_PROXY` | Specify the HTTP proxy server for network connections |
| `HTTPS_PROXY` | Specify the HTTPS proxy server for network connections |
| `IS_DEMO` | Set to `1` to enable demo mode: hides your email and organization name from the header and `/status` output, and skips onboarding. Useful when streaming or recording a session |
| `MAX_MCP_OUTPUT_TOKENS` | Maximum number of tokens allowed in MCP tool responses (default: 25000). Tools that declare [`anthropic/maxResultSizeChars`](/docs/en/mcp#raise-the-limit-for-a-specific-tool) use that character limit for text content instead, but image content from those tools is still subject to this variable. A successful text result longer than 50,000 characters from a tool without that annotation is [saved to a file](/docs/en/mcp#mcp-output-limits-and-warnings) regardless of this variable |
| `MAX_STRUCTURED_OUTPUT_RETRIES` | Number of attempts Claude Code allows when the model's response fails validation against the schema passed with [`--json-schema`](/docs/en/cli-reference#cli-flags) in non-interactive mode with the `-p` flag. After that many failed attempts with no valid output, the run fails. The same cap applies when a [workflow](/docs/en/workflows) subagent's structured output fails validation. Defaults to 5: a first attempt plus four retries |
| `MAX_THINKING_TOKENS` | Fixed token budget for [extended thinking](https://platform.claude.com/docs/en/build-with-claude/extended-thinking) on models that aren't using [adaptive reasoning](/docs/en/model-config#adaptive-reasoning-and-fixed-thinking-budgets). Claude Code keeps the budget between 1,024 and one token below the request's max output tokens, and uses that upper limit when you leave this unset. See `CLAUDE_CODE_MAX_OUTPUT_TOKENS` for how max output tokens are set. Set to `0` to turn thinking off on the Anthropic API for [models that allow it](/docs/en/model-config#where-you-cant-turn-thinking-off) |
| `MCP_CLIENT_SECRET` | OAuth client secret for MCP servers that require [pre-configured credentials](/docs/en/mcp#use-pre-configured-oauth-credentials). Avoids the interactive prompt when adding a server with `--client-secret` |
| `MCP_CONNECTION_NONBLOCKING` | Set to `0` to make a [non-interactive](/docs/en/headless) session wait for MCP servers at startup, as [Make startup wait for servers](/docs/en/agent-sdk/mcp#make-startup-wait-for-servers) describes. In non-interactive mode (`-p`) without `--input-format stream-json`, Claude Code also waits for still-pending servers before the first turn regardless of this variable. When you pass [`--mcp-config`](/docs/en/cli-reference#cli-flags) explicitly, that wait has a longer deadline; see that flag's entry for the cached-server exception |
| `MCP_CONNECT_TIMEOUT_MS` | How long [blocking MCP startup](/docs/en/agent-sdk/mcp#make-startup-wait-for-servers) waits in a non-interactive session, in milliseconds, for the connection batch before snapshotting the tool list (default: 5000). Applies when `MCP_CONNECTION_NONBLOCKING=0` or for servers marked [`alwaysLoad: true`](/docs/en/mcp#exempt-a-server-from-deferral) |
| `MCP_DISCOVERY_CACHE` | Turns the [MCP discovery cache](/docs/en/mcp#server-status-detail) on or off. With the cache on, a remote HTTP or SSE server you've used before can show the [`cached` status](/docs/en/mcp#server-status-detail). The cache is off by default unless a gradual rollout has enabled it for your account. Set to `1` to turn it on, or `0` to keep it off. The `cached` status requires Claude Code v2.1.221 or later |
| `MCP_DISCOVERY_CACHE_MAX_STALE_S` | Maximum age, in seconds, of a [discovery-cache](/docs/en/mcp#server-status-detail) entry (default: 14400, or 4 hours). If the entry is older than that when Claude Code starts, Claude Code discards it and connects the server at startup, as it does with the cache off. Claude Code caps the value at 7 days. Before v2.1.238, the default was 86400, or 24 hours, and Claude Code didn't cap the value |
| `MCP_DISCOVERY_CACHE_STRIKES` | Number of consecutive background refreshes that can fail before Claude Code discards a [discovery-cache](/docs/en/mcp#server-status-detail) entry and connects the server at the next start instead (default: 1). Claude Code runs a background refresh when the entry is older than `MCP_DISCOVERY_CACHE_TTL_S` at startup. Raise this value if your network connection drops occasionally, so that one failed refresh doesn't discard the entry. Requires Claude Code v2.1.238 or later |
| `MCP_DISCOVERY_CACHE_TTL_S` | Number of seconds Claude Code uses a [discovery-cache](/docs/en/mcp#server-status-detail) entry without refreshing it (default: 900). If the entry is older than that when Claude Code starts, Claude Code still uses it but refreshes it in the background. Once the entry is older than `MCP_DISCOVERY_CACHE_MAX_STALE_S`, Claude Code discards it instead. Claude Code caps the value at `MCP_DISCOVERY_CACHE_MAX_STALE_S`, which is 4 hours by default |
| `MCP_OAUTH_CALLBACK_PORT` | Fixed port for the OAuth redirect callback, as an alternative to `--callback-port` when adding an MCP server with [pre-configured credentials](/docs/en/mcp#use-pre-configured-oauth-credentials) |
| `MCP_PROTOCOL_NEGOTIATION` | On the [v2 MCP client runtime](/docs/en/mcp#mcp-client-runtimes) outside [compatibility mode](/docs/en/mcp#compatibility-mode), controls whether Claude Code probes servers for MCP protocol revision 2026-07-28. Set to `legacy` to turn the probe off, or `auto` to probe the server kinds that support it. When unset, Claude Code probes those server kinds but can [skip some servers](/docs/en/mcp#mcp-client-runtimes) |
| `MCP_REMOTE_SERVER_CONNECTION_BATCH_SIZE` | Maximum number of remote MCP servers (HTTP/SSE) to connect in parallel during startup (default: 20) |
| `MCP_SDK_GENERATION` | Set to `v1` to keep every MCP server on the earlier handshake, without MCP tasks and with weaker MCP OAuth sign-in checks. See [compatibility mode](/docs/en/mcp#compatibility-mode). Claude Code reads the value once per process |
| `MCP_SERVER_CONNECTION_BATCH_SIZE` | Maximum number of local MCP servers (stdio) to connect in parallel during startup (default: 3) |
| `MCP_TIMEOUT` | Timeout in milliseconds for MCP server startup (default: 30000, or 30 seconds) |
| `MCP_TOOL_TIMEOUT` | Timeout in milliseconds for MCP tool execution (default: 100000000, about 28 hours). A per-server `timeout` field in `.mcp.json` overrides this variable for that server. For an HTTP, SSE, or claude.ai connector server, each request also times out after 60 seconds by default; set this variable, or the per-server `timeout`, above 60000 to raise that per-request limit. A lower value still shortens the overall tool-execution timeout but leaves the per-request limit at 60 seconds. Stdio and WebSocket servers have no per-request timer. A per-server `timeout` of at least 1000 also sets the minimum idle window for that server's tool calls, so `CLAUDE_CODE_MCP_TOOL_IDLE_TIMEOUT` never aborts them sooner; this floor requires Claude Code v2.1.203 or later. Values below 1000 are raised to one second for this variable and ignored for the per-server field |
| `NO_PROXY` | List of domains and IP addresses that Claude Code sends requests to directly, bypassing the proxy |
| `OTEL_ATTRIBUTE_VALUE_LENGTH_LIMIT` | Standard OpenTelemetry SDK limit on attribute value length. Claude Code caps content-bearing telemetry attributes at the smaller of this and `CLAUDE_CODE_OTEL_CONTENT_MAX_LENGTH`, so the truncation marker stays within the SDK limit. Claude Code reads the `OTEL_LOGRECORD_ATTRIBUTE_VALUE_LENGTH_LIMIT` and `OTEL_SPAN_ATTRIBUTE_VALUE_LENGTH_LIMIT` variants the same way, and the smallest set value applies to all signals. Requires Claude Code v2.1.214 or later. See [Monitoring](/docs/en/monitoring-usage#common-configuration-variables) |
| `OTEL_LOG_ASSISTANT_RESPONSES` | Set to `1` to include the model's response text on `assistant_response` OpenTelemetry log events. When unset, Claude Code uses the value of `OTEL_LOG_USER_PROMPTS` instead. Set to `0` to keep responses redacted even when `OTEL_LOG_USER_PROMPTS` is set. Set it in your shell, user settings, or managed settings. Ignored in [project and local settings](/docs/en/settings-reference#variables-claude-code-ignores-in-env). See [Monitoring](/docs/en/monitoring-usage#assistant-response-event) |
| `OTEL_LOG_MANAGED_SETTINGS` | Set to `1` to add the redacted managed settings, and a SHA-256 digest of the settings before redaction, to `managed_settings_resolved` OpenTelemetry log events. Disabled by default. Set it in your shell, user settings, or managed settings; a value in project or local settings doesn't turn it on. Requires Claude Code v2.1.274 or later. See [Monitoring](/docs/en/monitoring-usage#managed-settings-resolved-event) |
| `OTEL_LOG_RAW_API_BODIES` | Emit Anthropic Messages API request and response JSON as `api_request_body` / `api_response_body` log events. Set to `1` for inline bodies truncated at the [content limit](/docs/en/monitoring-usage#common-configuration-variables), or `file:<dir>` to write untruncated bodies to disk and emit a `body_ref` path instead. Disabled by default; bodies can include the entire conversation history. Set it in your shell, user settings, or managed settings. Ignored in [project and local settings](/docs/en/settings-reference#variables-claude-code-ignores-in-env). See [Monitoring](/docs/en/monitoring-usage#api-request-body-event) |
| `OTEL_LOG_TOOL_CONTENT` | Set to `1` to include tool content in the `tool.output` OpenTelemetry span event. Span attributes carry tool content under [their own gates](/docs/en/monitoring-usage#new-context-gates). Requires [tracing](/docs/en/monitoring-usage#traces-beta). Disabled by default to protect sensitive data. Set it in your shell, user settings, or managed settings. Ignored in [project and local settings](/docs/en/settings-reference#variables-claude-code-ignores-in-env), apart from the off values that section describes. See [Monitoring](/docs/en/monitoring-usage#tool-output-span-event) |
| `OTEL_LOG_TOOL_DETAILS` | Set to `1` to include tool input arguments, MCP server names, user-authored workflow names, and raw tool error strings in [OpenTelemetry traces and logs](/docs/en/monitoring-usage). Some [span attributes](/docs/en/monitoring-usage#span-attributes), such as `tool_name`, carry MCP server and tool names either way. See [other details it adds](/docs/en/monitoring-usage#security-and-privacy). Set to `0` to hide [third-party plugin and skill names](/docs/en/monitoring-usage#cost-counter) that can appear when unset. Ignored in project and local settings, except [off values](/docs/en/settings-reference#variables-claude-code-ignores-in-env) |
| `OTEL_LOG_USER_PROMPTS` | Set to `1` to include user prompt text in OpenTelemetry traces and logs. Disabled by default (prompts are redacted). Set it in your shell, user settings, or managed settings. Ignored in [project and local settings](/docs/en/settings-reference#variables-claude-code-ignores-in-env), apart from the off values that section describes. See [Monitoring](/docs/en/monitoring-usage) |
| `OTEL_METRICS_INCLUDE_ACCOUNT_UUID` | Set to `false` to exclude the account UUID from metric and event attributes (default: included). See [Monitoring](/docs/en/monitoring-usage#metrics-cardinality-control) |
| `OTEL_METRICS_INCLUDE_ENTRYPOINT` | Set to `true` to include the session entrypoint in metric and event attributes (default: excluded). See [Monitoring](/docs/en/monitoring-usage#metrics-cardinality-control) |
| `OTEL_METRICS_INCLUDE_REPOSITORY` | Set to `true` to tag OpenTelemetry metrics and events with `vcs.*` attributes identifying the session's repository (default: excluded). Requires Claude Code v2.1.269 or later. See [Repository attributes](/docs/en/monitoring-usage#repository-attributes) |
| `OTEL_METRICS_INCLUDE_RESOURCE_ATTRIBUTES` | Claude Code attaches `OTEL_RESOURCE_ATTRIBUTES` keys to metric datapoint labels. Set to `false` to exclude them (default: included). See [Monitoring](/docs/en/monitoring-usage#multi-team-organization-support) |
| `OTEL_METRICS_INCLUDE_SESSION_ID` | Set to `false` to exclude the session ID from metric and event attributes (default: included). See [Monitoring](/docs/en/monitoring-usage#metrics-cardinality-control) |
| `OTEL_METRICS_INCLUDE_VERSION` | Set to `true` to include the Claude Code version in metric and event attributes (default: excluded). See [Monitoring](/docs/en/monitoring-usage#metrics-cardinality-control) |
| `OTEL_RESOURCE_INCLUDE_HOST` | Set to `1` to add the machine's name and ID to OpenTelemetry resource attributes as `host.name` and `host.id` (default: excluded). Set it in your shell, user settings, or managed settings. Ignored in [project and local settings](/docs/en/settings-reference#variables-claude-code-ignores-in-env). Requires Claude Code v2.1.326 or later. See [Identify the machine a session ran on](/docs/en/monitoring-usage#identify-the-machine-a-session-ran-on) |
| `SLASH_COMMAND_TOOL_CHAR_BUDGET` | Override the character budget for skill metadata shown to the [Skill tool](/docs/en/skills#control-who-invokes-a-skill). Without an override, the budget scales at 1% of the context window, with a fallback of 8,000 characters. The variable keeps its legacy name for backward compatibility |
| `TASK_MAX_OUTPUT_LENGTH` | Removed in v2.1.277 and now a no-op, together with the `TaskOutput` tool it sized. Previously set the maximum number of characters of a [background task's](/docs/en/tools-reference#background-commands) output that the `TaskOutput` tool kept. Claude reads a background task's output file with `Read` instead |
| `USE_BUILTIN_RIPGREP` | Set to `0` to use the system-installed `rg` instead of the `rg` included with Claude Code |
| `VERTEX_REGION_CLAUDE_3_5_HAIKU` | Override region for Claude 3.5 Haiku when using Google Cloud's Agent Platform |
| `VERTEX_REGION_CLAUDE_3_5_SONNET` | Override region for Claude 3.5 Sonnet when using Google Cloud's Agent Platform |
| `VERTEX_REGION_CLAUDE_3_7_SONNET` | Override region for Claude 3.7 Sonnet when using Google Cloud's Agent Platform |
| `VERTEX_REGION_CLAUDE_4_0_OPUS` | Override region for Claude Opus 4 when using Google Cloud's Agent Platform |
| `VERTEX_REGION_CLAUDE_4_0_SONNET` | Override region for Claude Sonnet 4 when using Google Cloud's Agent Platform |
| `VERTEX_REGION_CLAUDE_4_1_OPUS` | Override region for Claude Opus 4.1 when using Google Cloud's Agent Platform |
| `VERTEX_REGION_CLAUDE_4_5_OPUS` | Override region for Claude Opus 4.5 when using Google Cloud's Agent Platform |
| `VERTEX_REGION_CLAUDE_4_5_SONNET` | Override region for Claude Sonnet 4.5 when using Google Cloud's Agent Platform |
| `VERTEX_REGION_CLAUDE_4_6_OPUS` | Override region for Claude Opus 4.6 when using Google Cloud's Agent Platform |
| `VERTEX_REGION_CLAUDE_4_6_SONNET` | Override region for Claude Sonnet 4.6 when using Google Cloud's Agent Platform |
| `VERTEX_REGION_CLAUDE_4_7_OPUS` | Override region for Claude Opus 4.7 when using Google Cloud's Agent Platform |
| `VERTEX_REGION_CLAUDE_4_8_OPUS` | Override region for Claude Opus 4.8 when using Google Cloud's Agent Platform |
| `VERTEX_REGION_CLAUDE_5_5_OPUS` | Override region for Claude Opus 5.5 when using Google Cloud's Agent Platform. Added in v2.1.280 |
| `VERTEX_REGION_CLAUDE_5_5_SONNET` | Override region for Claude Sonnet 5.5 when using Google Cloud's Agent Platform. Added in v2.1.284 |
| `VERTEX_REGION_CLAUDE_5_6_OPUS` | Override region for Claude Opus 5.6 when using Google Cloud's Agent Platform. When unset, `VERTEX_REGION_CLAUDE_5_5_OPUS` applies, unless that region is global and you set `CLOUD_ML_REGION`. Added in v2.1.354 |
| `VERTEX_REGION_CLAUDE_5_6_SONNET` | Override region for Claude Sonnet 5.6 when using Google Cloud's Agent Platform. When unset, `VERTEX_REGION_CLAUDE_5_5_SONNET` applies, unless that region is global and you set `CLOUD_ML_REGION`. Added in v2.1.354 |
| `VERTEX_REGION_CLAUDE_5_OPUS` | Override region for Claude Opus 5 when using Google Cloud's Agent Platform |
| `VERTEX_REGION_CLAUDE_5_SONNET` | Override region for Claude Sonnet 5 when using Google Cloud's Agent Platform |
| `VERTEX_REGION_CLAUDE_FABLE_5` | Override region for Claude Fable 5 when using Google Cloud's Agent Platform |
| `VERTEX_REGION_CLAUDE_FABLE_5_1` | Override region for Claude Fable 5.1 when using Google Cloud's Agent Platform |
| `VERTEX_REGION_CLAUDE_FABLE_5_2` | Override region for Claude Fable 5.2 when using Google Cloud's Agent Platform. Added in v2.1.321 |
| `VERTEX_REGION_CLAUDE_HAIKU_4_5` | Override region for Claude Haiku 4.5 when using Google Cloud's Agent Platform |
| `VERTEX_REGION_CLAUDE_HAIKU_5_5` | Override region for Claude Haiku 5.5 when using Google Cloud's Agent Platform. Added in v2.1.293 |
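
The two discovery-cache age limits interact, so it can help to see them together. The sketch below models the rules in the `MCP_DISCOVERY_CACHE_TTL_S` and `MCP_DISCOVERY_CACHE_MAX_STALE_S` rows. The `cache_action` helper is hypothetical, not part of Claude Code, and it leaves out `MCP_DISCOVERY_CACHE_STRIKES`.

```bash
# Hypothetical helper: prints what happens at startup to an entry of a given age in seconds.
cache_action() {
  age=$1
  ttl=${MCP_DISCOVERY_CACHE_TTL_S:-900}
  max_stale=${MCP_DISCOVERY_CACHE_MAX_STALE_S:-14400}

  # The maximum age is capped at 7 days (604800 seconds).
  if [ "$max_stale" -gt 604800 ]; then max_stale=604800; fi
  # The TTL is capped at the maximum age.
  if [ "$ttl" -gt "$max_stale" ]; then ttl=$max_stale; fi

  if [ "$age" -gt "$max_stale" ]; then
    echo "discard and connect"
  elif [ "$age" -gt "$ttl" ]; then
    echo "use and refresh in background"
  else
    echo "use"
  fi
}

# With both variables unset, the defaults apply.
cache_action 600     # use
cache_action 3600    # use and refresh in background
cache_action 20000   # discard and connect
```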

Standard OpenTelemetry exporter variables (`OTEL_METRICS_EXPORTER`, `OTEL_LOGS_EXPORTER`, `OTEL_EXPORTER_OTLP_ENDPOINT`, `OTEL_EXPORTER_OTLP_PROTOCOL`, `OTEL_EXPORTER_OTLP_HEADERS`, `OTEL_METRIC_EXPORT_INTERVAL`, `OTEL_RESOURCE_ATTRIBUTES`, and signal-specific variants) are also supported. See [Monitoring](/docs/en/monitoring-usage) for configuration details.
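
As the `OTEL_ATTRIBUTE_VALUE_LENGTH_LIMIT` row describes, the smallest set length limit applies to all signals. This minimal sketch shows that rule. The `effective_limit` helper and the example values are assumptions, and the helper only looks at exported values, so it ignores any built-in default for `CLAUDE_CODE_OTEL_CONTENT_MAX_LENGTH`.

```bash
# Hypothetical helper: prints the smallest exported limit, or "unset" if none is set.
effective_limit() {
  min=""
  for name in CLAUDE_CODE_OTEL_CONTENT_MAX_LENGTH \
              OTEL_ATTRIBUTE_VALUE_LENGTH_LIMIT \
              OTEL_LOGRECORD_ATTRIBUTE_VALUE_LENGTH_LIMIT \
              OTEL_SPAN_ATTRIBUTE_VALUE_LENGTH_LIMIT; do
    value=$(printenv "$name") || continue   # skip variables that aren't exported
    [ -n "$value" ] || continue             # skip empty values
    if [ -z "$min" ] || [ "$value" -lt "$min" ]; then min=$value; fi
  done
  echo "${min:-unset}"
}

# Example values (assumed): the span limit is the smaller of the two.
export OTEL_ATTRIBUTE_VALUE_LENGTH_LIMIT=8192
export OTEL_SPAN_ATTRIBUTE_VALUE_LENGTH_LIMIT=4096
effective_limit
```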

Use your shell, user settings, or managed settings to set `CLAUDE_CODE_ENABLE_TELEMETRY` and the OpenTelemetry variables that turn on export, choose its destination, or capture content. Claude Code [ignores them in project and local settings](/docs/en/settings-reference#variables-claude-code-ignores-in-env), apart from the off values that section describes. `OTEL_RESOURCE_ATTRIBUTES` and the export interval, timeout, and compression variables, such as `OTEL_METRIC_EXPORT_INTERVAL`, still apply from project and local settings.
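
A minimal shell setup might look like the following. It assumes an OTLP collector listening for gRPC on `localhost:4317`; the endpoint, interval, and `team` attribute are example values to replace with your own.

```bash
# Turn on export and choose its destination.
# These are ignored in project and local settings.
export CLAUDE_CODE_ENABLE_TELEMETRY=1
export OTEL_METRICS_EXPORTER=otlp
export OTEL_LOGS_EXPORTER=otlp
export OTEL_EXPORTER_OTLP_PROTOCOL=grpc
export OTEL_EXPORTER_OTLP_ENDPOINT="http://localhost:4317"   # assumed local collector

# These two also apply from project and local settings.
export OTEL_METRIC_EXPORT_INTERVAL=60000          # milliseconds (example value)
export OTEL_RESOURCE_ATTRIBUTES="team=platform"   # hypothetical attribute
```

Start `claude` from the same shell afterward. The example leaves content variables such as `OTEL_LOG_USER_PROMPTS` unset, so prompts stay redacted.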

## What the subprocess environment scrub removes

When you set [`CLAUDE_CODE_SUBPROCESS_ENV_SCRUB`](#variables) to `1`, Claude Code removes credentials from the environments of the subprocesses it starts, such as Bash commands, hooks, and stdio MCP servers. This reduces what a prompt injection attack can read. The Claude Code process keeps the credentials for its own API calls.
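
One way to see what a subprocess receives is to test for a variable without printing its value. In this sketch, `check_var` is a hypothetical helper, not a Claude Code command.

```bash
# Turn the scrub on before launching claude.
export CLAUDE_CODE_SUBPROCESS_ENV_SCRUB=1

# Hypothetical helper: reports whether a variable is exported, without revealing its value.
check_var() {
  if printenv "$1" >/dev/null; then
    echo "$1: present"
  else
    echo "$1: absent"
  fi
}

check_var ANTHROPIC_API_KEY
```

Run the same check from a hook or a Bash command inside the session and compare the result with what your terminal reports.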

The scrub recognizes a credential by its variable name or by the shape of its value, so use it as one layer alongside narrow [permission rules](/docs/en/permissions) rather than as the only control.

The table shows what the scrub does to example variables:

| Example variable | What the scrub does |
| :- | :- |
| `ANTHROPIC_API_KEY`, `AWS_SECRET_ACCESS_KEY` | Removes them |
| `NPM_TOKEN`, `DB_PASSWORD` | Removes them, because the names look like credentials |
| `DATABASE_URL` that contains a password | Removes it, because the value looks like a credential |
| `PIP_INDEX_URL` or `NPM_CONFIG_REGISTRY` that contains a password | Keeps the URL and cuts the username and password from it |
| `CLAUDE_CONFIG_DIR` | Removes it |
| `GITHUB_TOKEN`, `GH_TOKEN`, `GH_ENTERPRISE_TOKEN`, `GITHUB_ENTERPRISE_TOKEN` | Leaves them in place, so that `gh` and scripts that call the GitHub API keep working |
| `HTTP_PROXY`, `HTTPS_PROXY` | Leaves them in place, including a [username and password in the URL](/docs/en/network-config#basic-authentication). The [sandbox](/docs/en/sandbox-setup#network-isolation) can set these variables itself for sandboxed commands |
| `GIT_CONFIG_COUNT`, `GIT_CONFIG_KEY_<n>`, `GIT_CONFIG_VALUE_<n>` | Leaves them in place, whatever they hold |
| A secret whose variable name and value don't look like a credential | Leaves it in place |

Leave the scrub unset if a subprocess needs one of the removed variables. Because the scrub leaves `GITHUB_TOKEN` in place, give a GitHub Actions job the narrowest `permissions` it needs. To remove a GitHub token from the environment that sandboxed Bash commands start with, add a `deny` entry under [`sandbox.credentials`](/docs/en/sandbox-setup#protect-credentials).

A `claude -p` run inside a hook or Bash command doesn't inherit `CLAUDE_CODE_OAUTH_TOKEN`, even with the scrub off. If the run fails with `Not logged in`, set a credential such as `ANTHROPIC_API_KEY` in that hook or command.
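
A hook script could supply the credential for that one command only. This sketch assumes you keep an API key in a file that the hook can read; the `run_nested_claude` helper and the key file are hypothetical.

```bash
# Hypothetical helper: run_nested_claude KEY_FILE PROMPT
run_nested_claude() {
  key=$(cat "$1") || return 1   # stop if the assumed key file can't be read
  shift
  # Pass the key in the environment of the claude command.
  ANTHROPIC_API_KEY=$key claude -p "$@"
}
```

For example, call `run_nested_claude "$HOME/.secrets/anthropic-key" "Summarize the last commit"`, with a path of your own. Reading the key from a file keeps it out of the hook definition.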

On Linux, the scrub also runs Bash subprocesses in an isolated PID namespace so they can't read host process environments through `/proc`. As a side effect, `ps`, `pgrep`, and `kill` can't see or signal host processes.
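
To check whether a command runs in a separate PID namespace, you can compare namespace identifiers. This sketch relies on the Linux `/proc/self/ns/pid` link; the `pid_namespace` helper is hypothetical.

```bash
# Hypothetical helper: prints this process's PID namespace identifier,
# or "unavailable" if the link can't be read.
pid_namespace() {
  readlink /proc/self/ns/pid || echo unavailable
}

pid_namespace
```

Run it once in your terminal and once as a Bash command in the session. Different identifiers mean the two commands run in different PID namespaces, though the output doesn't show which mechanism created the namespace.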

> [!WARNING]
>
> On Linux and WSL2, the scrub can also turn off the sandbox's list of [credentials hidden by default](/docs/en/sandbox-reference#credentials-hidden-by-default).

Before v2.1.251, the scrub removed `ANTHROPIC_API_KEY` and `AWS_SECRET_ACCESS_KEY` and left the table's other example variables unchanged.

## Features that need feature-flag fetching

Claude Code turns some features on through feature flags it fetches from Anthropic. Claude Code skips that fetch in some sessions, for example:

* A session where you set `CLAUDE_CODE_DISABLE_FEATURE_FLAGS`, `DISABLE_TELEMETRY`, `DO_NOT_TRACK`, or `CLAUDE_CODE_DISABLE_NONESSENTIAL_TRAFFIC`; each variable's row in the [variables table](#variables) says which values turn fetching off
* A session on a [third-party provider](/docs/en/third-party-integrations), such as Amazon Bedrock, Claude Platform on AWS, Google Cloud's Agent Platform, or Microsoft Foundry, unless a host platform that embeds Claude Code sets `CLAUDE_CODE_PROVIDER_MANAGED_BY_HOST`
* A [Claude apps gateway](/docs/en/claude-apps-gateway) session
* A session that the VS Code extension starts while VS Code's telemetry setting is off
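
To check the first case, you can list which of those four variables your shell exports. The `list_flag_fetch_vars` helper in this sketch is hypothetical. It doesn't see values set in a settings file, and it doesn't decide whether a given value turns fetching off.

```bash
# Hypothetical helper: prints NAME=value for each listed variable that is exported.
list_flag_fetch_vars() {
  for name in CLAUDE_CODE_DISABLE_FEATURE_FLAGS DISABLE_TELEMETRY \
              DO_NOT_TRACK CLAUDE_CODE_DISABLE_NONESSENTIAL_TRAFFIC; do
    if value=$(printenv "$name"); then
      echo "$name=$value"
    fi
  done
}

list_flag_fetch_vars
```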

With fetching off, you can't:

* Use [Remote Control](/docs/en/remote-control) with `CLAUDE_CODE_DISABLE_NONESSENTIAL_TRAFFIC` or [`CLAUDE_CODE_DISABLE_FEATURE_FLAGS`](#variables) set. For `DISABLE_TELEMETRY` and `DO_NOT_TRACK`, see the [Remote Control requirements](/docs/en/remote-control#requirements)
* [Message sessions beyond this machine](/docs/en/cross-session-messaging#message-sessions-on-other-machines) when [Remote Control](/docs/en/remote-control#requirements) is unavailable. Messaging between sessions on this machine works with fetching off
* Turn on [mobile push notifications](/docs/en/remote-control#mobile-push-notifications) in `/config`
* Run [`claude import` or the `/import` command](/docs/en/cli-reference#cli-commands)
* Have `claude --cloud` [upload your local repository](/docs/en/claude-code-on-the-web#send-local-repositories-without-github)
* Run [`/skill-doctor`](/docs/en/skills#find-unused-skills) or open its report in the `/plugin` **Stats** tab
* Run [`/restart`](/docs/en/commands) on Pro, Max, and Ultra plans
* Use the [effort level keyboard shortcuts](/docs/en/model-config#change-the-effort-level-with-keyboard-shortcuts) with a Claude subscription or Anthropic API key
* Run [`/ship` or `/steward`](/docs/en/ship-command), except with Claude Code v2.1.331 or later on a third-party provider or in a Claude apps gateway session
* Run [`/big-bets`](/docs/en/claude-code-on-the-web#big-bets)
* Run [`/claude-approvals`](/docs/en/commands#all-commands)
* Run [`/eval-builder`](/docs/en/eval-builder)
* Use [computer use](/docs/en/computer-use) from the CLI
* Run [`/access`](/docs/en/commands#all-commands)
* Run [`/project` or `/tags`](/docs/en/commands#all-commands)
* Run [`/notifications`](/docs/en/commands#all-commands) or turn on previews with [`showNotificationPreviews`](/docs/en/settings-reference#shownotificationpreviews)
* [Archive a session](/docs/en/sessions#archive-a-session) from the session picker
* Automatically sync the [skills](/docs/en/skills#where-synced-skills-load) and [plugins](/docs/en/plugins/loading#synced-plugins) enabled for your claude.ai account into your terminal sessions. If you turned fetching off with only `DISABLE_TELEMETRY` or `DO_NOT_TRACK`, you can still sync on v2.1.341 or later. Check the other sync requirements for [skills](/docs/en/skills#where-synced-skills-load) and [plugins](/docs/en/plugins/loading#sign-in-requirements-for-terminal-sync)
* [Save an auto-compact window for cloud sessions](/docs/en/model-config#save-a-window-for-cloud-sessions) from the terminal or VS Code
* Turn on the [You should know mod](/docs/en/interactive-mode#you-should-know-suggestions)
* Run [ultrareview](/docs/en/ultrareview)
* See a plugin's [permissions](/docs/en/plugins/cli-reference#plugin-details) in `claude plugin details`, or the [permissions warning](/docs/en/plugins/security#permissions-warning-after-you-install) when you install or enable one
* Use [channels](/docs/en/channels)
* Send files to a connector with [file transfers](/docs/en/mcp#send-files-to-a-connector) in a local session
* Use [the advisor tool](/docs/en/advisor#requirements), except with Claude Code v2.1.300 or later on Claude Platform on AWS or [Claude Models on Google Cloud (Anthropic managed)](/docs/en/feature-availability#availability-by-model-provider). On the Anthropic API, you can still use it if you set [`CLAUDE_CODE_ENABLE_DEPRECATED_ADVISOR=1`](#variables)
* Use [MCP tasks](/docs/en/mcp#requirements-for-mcp-tasks) outside an interactive terminal session, or from a subagent
* Use [skills from MCP servers](/docs/en/mcp#use-skills-from-mcp-servers), except with Claude Code v2.1.347 or later on a cloud provider where an administrator [turned them on](/docs/en/mcp#mcp-skills-on-cloud-providers)
* Use [MCP events](/docs/en/mcp#mcp-events)
* Run [`claude mcp add --web`](/docs/en/mcp#add-a-connector-from-your-terminal)
* Have Claude read [another organization's public artifact](/docs/en/artifacts#read-an-artifact-shared-with-you)
* Publish a design system as an artifact with `/design-sync`, unless you're on v2.1.334 or later and turned fetching off with `DISABLE_TELEMETRY`, `DO_NOT_TRACK`, or `CLAUDE_CODE_DISABLE_FEATURE_FLAGS`. In that case, check the other [`/design-sync` requirements](/docs/en/artifacts#design-sync-requirements)
* Get the [PowerShell tool](/docs/en/tools-reference#powershell-tool) by default for claude.ai and Console accounts on Windows with Git Bash installed; Claude Code routes shell commands through Git Bash unless you set `CLAUDE_CODE_USE_POWERSHELL_TOOL=1`. On Windows without Git Bash, the tool stays on

### First session after an install or upgrade

In your first session after you install Claude Code, or upgrade to a version that adds a feature, a [flag-gated feature](#features-that-need-feature-flag-fetching) can be missing. The same holds in your first session after Anthropic turns a feature on. When Claude Code fetches its feature flags during that session, it saves them on the machine, so you have the feature the next time you start Claude Code there.

In some setups, later sessions also start without freshly fetched flags. For example:

* **A clean environment on every run**: if each run starts in a CI container, or any other environment without the flags an earlier session saved, every run is a first session
* **A gateway token with no API key**: if you authenticate with `ANTHROPIC_AUTH_TOKEN` and no API key, and `ANTHROPIC_BASE_URL` points at a host other than Anthropic's, such as an [LLM gateway](/docs/en/llm-gateway), Claude Code has no credential to fetch the flags with
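
The gateway case combines three conditions, which this sketch tests against your shell's variables. The `gateway_without_api_key` helper is hypothetical. It compares the base URL with the Claude API's address, `https://api.anthropic.com`, and looks for an API key in `ANTHROPIC_API_KEY`.

```bash
# Hypothetical helper: succeeds when all three conditions hold.
gateway_without_api_key() {
  [ -n "${ANTHROPIC_AUTH_TOKEN:-}" ] || return 1   # a gateway token is set
  [ -z "${ANTHROPIC_API_KEY:-}" ] || return 1      # no API key in this variable
  case "${ANTHROPIC_BASE_URL:-}" in
    # Unset, or pointing at the Claude API host.
    ""|https://api.anthropic.com|https://api.anthropic.com/*) return 1 ;;
  esac
  return 0
}

if gateway_without_api_key; then
  echo "matches the gateway case"
else
  echo "doesn't match the gateway case"
fi
```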

## See also

* [Settings](/docs/en/settings): all `settings.json` configuration, including the `env` key
* [CLI reference](/docs/en/cli-reference): launch-time flags
* [Network configuration](/docs/en/network-config): proxy and TLS setup
* [Monitoring](/docs/en/monitoring-usage): OpenTelemetry configuration