# Speed up responses with fast mode
Source: https://code.claude.com/docs/en/fast-mode

Get faster Opus and Fable responses in Claude Code by toggling fast mode with `/fast`.

> [!NOTE]
>
> Fast mode for Claude Fable 5.2 and Claude Opus 5.5 is available. Fast mode for Claude Opus 5 is in [research preview](#research-preview).

Fast mode is a high-speed configuration that makes supported models up to 2.5x faster at a higher cost per token. Toggle it on with `/fast` when you need speed for interactive work such as rapid iteration or live debugging, and toggle it off when cost matters more than latency.

On the Anthropic API, fast mode is supported on Fable 5.2, Opus 5.5, and Opus 5. It isn't generally available for [Opus 5.6](#opus-5-6-and-fast-mode). On subscription plans, fast mode bills to usage credits only. See [Requirements](#requirements) and [pricing](#understand-the-cost-tradeoff).

> [!WARNING]
>
> Fast mode for Opus 4.8 was deprecated on October 30, 2026, and removed on November 30, 2026. If Opus 4.8 is still your model with fast mode on, the API rejects your requests. Switch to Opus 5.5 or turn fast mode off in your session:
>
> * **To keep fast mode**: run [`/model claude-opus-5-5`](/docs/en/model-config#setting-your-model) to switch to Opus 5.5, which requires Claude Code v2.1.280 or later. If a new session still starts on Opus 4.8, see [A new session starts on a different model than you picked](/docs/en/model-config#a-new-session-starts-on-a-different-model-than-you-picked).
> * **To stay on Opus 4.8 at standard speed**: run [`/fast off`](/docs/en/commands#all-commands).

## Toggle fast mode

On Google Cloud, `/fast` and the `fastMode` setting work differently, so follow the section for [Agent Platform](#use-fast-mode-on-agent-platform) or [Claude Models on Google Cloud (Anthropic managed)](#use-fast-mode-on-claude-models-on-google-cloud-anthropic-managed) instead.

Toggle fast mode in any of these ways:

* Run `/fast`, press Space to toggle on or off, then press Enter to confirm
* In the [VS Code extension](/docs/en/vs-code), use the **Toggle fast mode** command
* On a model that supports fast mode, set `"fastMode": true` in your [user settings file](/docs/en/settings). On Fable 5.2, that setting alone has no effect until you run `/fast` while using Fable 5.2.
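
The settings-file option can be scripted. This is a minimal sketch with a hypothetical helper, `write_fast_mode_setting`, that creates a settings file containing only the `fastMode` key and leaves an existing file alone.

```bash
# Hypothetical helper: create a settings file that turns fast mode on.
write_fast_mode_setting() {
  local file="$1"
  # Refuse to overwrite an existing file, which may hold other settings.
  if [ -e "$file" ]; then
    echo "Add \"fastMode\": true to $file by hand." >&2
    return 1
  fi
  mkdir -p "$(dirname "$file")"
  printf '{\n  "fastMode": true\n}\n' > "$file"
}
```

For example, run `write_fast_mode_setting ~/.claude/settings.json`, assuming your user settings file is at that path.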

By default on the Anthropic API, if you turn on fast mode in an interactive session, it persists across sessions on a supported model. On Fable 5.2, fast mode persists only if you [turned it on while using Fable 5.2](#switch-models-while-fast-mode-is-on). To make fast mode reset each session instead, see [require per-session opt-in](#require-per-session-opt-in).

To use `/fast` in [non-interactive mode](/docs/en/headless) outside a [cloud session](#use-fast-mode-in-cloud-sessions), start the session with `"fastMode": true` in its [`--settings`](/docs/en/cli-reference#cli-flags) value. If you then toggle fast mode, the change affects that session only.

This example runs one prompt on Opus 5.5 in fast mode:

```bash
claude -p "Summarize this project" --model claude-opus-5-5 --settings '{"fastMode": true}'
```

For the best cost efficiency, enable fast mode at the start of a session rather than switching mid-conversation. See [understand the cost tradeoff](#understand-the-cost-tradeoff) for details.

When you enable fast mode with `/fast`:

* On the Anthropic API, Claude Code switches you from most models without fast mode to Opus 5.5 by default
* You'll see a confirmation message: "Fast mode ON"
* A small `↯` icon appears next to the prompt while fast mode is active

When you run `/fast` again to disable fast mode, you stay on your current model. To switch to a different model, use `/model`.

### Toggle fast mode while Claude is working

You can turn fast mode off or on with `/fast` while Claude is working:

* **Off**: the running turn and any running [subagents](/docs/en/sub-agents) or [in-process teammates](/docs/en/agent-teams#choose-a-display-mode) use standard speed from their next request to the model. Before v2.1.354, the running turn and its subagents could finish in fast mode.
* **On**: if the running turn started at standard speed, fast mode takes effect from your next turn.
* **Back on**: when you turn fast mode back on during a turn that started in fast mode, that turn returns to fast mode from its next request.

If Claude Code also [switches your model](#toggle-fast-mode) when you turn fast mode on, the running turn uses the new model from its next request.
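
The three toggle cases above reduce to one rule: a running turn uses fast mode only if it started in fast mode and fast mode is currently on. This sketch models that rule with a hypothetical function, `next_request_speed`; it illustrates the described behavior and isn't part of Claude Code.

```bash
# Hypothetical model of the running turn's next request.
# $1: speed the turn started at (fast or standard); $2: current toggle (on or off).
next_request_speed() {
  if [ "$1" = fast ] && [ "$2" = on ]; then
    echo fast
  else
    echo standard
  fi
}

next_request_speed fast off     # Off: standard
next_request_speed standard on  # On: standard until your next turn
next_request_speed fast on      # Back on: fast
```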

### Switch models while fast mode is on

Fast mode follows your model switches:

* **Switch away**: when you switch to most unsupported models, such as Opus 4.7, fast mode turns off.
* **Switch back**: if fast mode turned off when you switched away, it turns on again when you switch to a supported Opus model, provided your saved preference is on. With [per-session opt-in](#require-per-session-opt-in), run `/fast` to turn it on again.
* **Switch to Opus 4.8 on the Anthropic API**: requests fail while fast mode is on. Fast mode stays on through the switch, or comes back when your saved preference is on and [per-session opt-in](#require-per-session-opt-in) isn't set. To use Opus 4.8 at standard speed, run `/fast off`.
* **Switch to Fable 5.2**: fast mode turns off unless you turned it on while using Fable 5.2. To turn it on, run `/fast` on Fable 5.2. Unless you've set [per-session opt-in](#require-per-session-opt-in), that choice lasts across sessions on the Anthropic API until you turn fast mode off or turn it on with another model.
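
The switch rules above can be sketched as a lookup for the Anthropic API. The function name, the short model labels, and the argument names are hypothetical, the sketch assumes fast mode stays on when you move between supported Opus models, and it leaves out Opus 5.6.

```bash
# Hypothetical model of the fast mode state after a model switch.
# Every argument after the model label is "on" or "off".
fast_mode_after_switch() {
  local model="$1"     # label of the model you switch to
  local current="$2"   # fast mode state before the switch
  local saved="$3"     # saved fast mode preference
  local opt_in="$4"    # per-session opt-in
  local on_fable="$5"  # fast mode was turned on while using Fable 5.2
  case "$model" in
    fable-5.2)
      echo "$on_fable" ;;
    opus-5.5|opus-5|opus-4.8)
      # On opus-4.8, "on" means requests fail until you run /fast off.
      if [ "$current" = on ] || { [ "$saved" = on ] && [ "$opt_in" = off ]; }; then
        echo on
      else
        echo off
      fi ;;
    opus-5.6)
      echo "Opus 5.6 is not modeled here." >&2
      return 1 ;;
    *)
      # Most unsupported models, such as opus-4.7, turn fast mode off.
      echo off ;;
  esac
}

fast_mode_after_switch opus-4.7 on on off off    # off
fast_mode_after_switch opus-5.5 off on off off   # on
fast_mode_after_switch opus-5.5 off on on off    # off
fast_mode_after_switch fable-5.2 on on off off   # off
```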

### Opus 5.6 and fast mode

On the Anthropic API, including subscription plans, fast mode isn't generally available for Opus 5.6. With fast mode on, Claude Code uses Opus 5.5 where it can:

* **New sessions**: terminal, VS Code, and Agent SDK sessions start on Opus 5.5 at fast mode pricing until you select Opus 5.6. This applies when your account's [default model](/docs/en/model-config#default-model-setting) or your saved `opus` alias would start you on Opus 5.6.
* **If you select Opus 5.6**: it runs at standard speed, even though `/fast` shows **ON**. To return to fast mode, run `/model claude-opus-5-5`.
* **[Background sessions](/docs/en/agent-view)**: these don't switch to Opus 5.5, so Opus 5.6 runs at standard speed.

After a [flagged request](/docs/en/model-config#automatic-model-fallback), Claude Code can move your session from Opus 5.6 to a model with fast mode, such as Opus 5. If fast mode is on, later turns can then be billed at fast mode pricing.

### Use fast mode in cloud sessions

Fast mode works in [cloud sessions](/docs/en/claude-code-on-the-web) when it's available on your account, whether the session runs on Anthropic-managed infrastructure or a [self-hosted runner](/docs/en/self-hosted-environments) on the Anthropic API. The session's environment needs Claude Code v2.1.271 or later.
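
On a self-hosted runner, you can check the installed version against that minimum. This is a minimal sketch with two hypothetical helpers; it assumes `claude --version` prints the version number as its first word and that your `sort` supports `-V`.

```bash
# Hypothetical helper: succeed if version $1 is greater than or equal to $2.
version_at_least() {
  [ "$(printf '%s\n%s\n' "$2" "$1" | sort -V | head -n 1)" = "$2" ]
}

# Hypothetical helper: report whether this environment meets the cloud minimum.
check_cloud_fast_mode_version() {
  local installed
  # Assumption: the version number is the first word of the output.
  installed=$(claude --version | cut -d ' ' -f 1)
  if version_at_least "$installed" 2.1.271; then
    echo "ok: $installed"
  else
    echo "too old: $installed"
  fi
}
```

A version-aware sort matters here because a plain string comparison would rank `2.1.99` above `2.1.271`.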

Type `/fast on` in the session to turn fast mode on. It stays on for that session only and isn't saved as your default. The [requirements](#requirements) apply in cloud sessions too.

In the browser at [claude.ai/code](https://claude.ai/code), you can also turn fast mode on and off from the model menu on the message box. The menu shows the switch when your plan includes fast mode and the selected model supports it.

## Understand the cost tradeoff

Fast mode has higher per-token pricing than standard speed. For Anthropic's rate on each model, see [Fast mode pricing](https://platform.claude.com/docs/en/about-claude/pricing#fast-mode-pricing). Fast mode pricing is flat across the full 1M token context window.

> [!NOTE]
>
> The first time you enable fast mode in a conversation, the conversation so far is billed as a [cache write](https://platform.claude.com/docs/en/about-claude/pricing#prompt-caching) at fast mode pricing. The charge is smallest at the start. Part or all of the conversation is billed again on each later switch, because fast mode and standard speed keep [separate caches](/docs/en/prompt-caching#turning-on-fast-mode).
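
To see why timing matters, you can estimate that first charge as conversation tokens multiplied by the cache write rate. This sketch uses a hypothetical helper, `switch_cost`, and a placeholder rate of \$10 per million tokens, which isn't a real price; substitute the rate from the pricing page.

```bash
# Hypothetical helper: estimated cache write charge in dollars.
# $1: tokens in the conversation so far; $2: rate per million tokens.
switch_cost() {
  awk -v tokens="$1" -v rate="$2" 'BEGIN { printf "%.2f\n", tokens * rate / 1000000 }'
}

# The rate of 10 is a placeholder, not an actual price.
switch_cost 2000 10     # near the start: 0.02
switch_cost 200000 10   # deep into a session: 2.00
```

The charge grows linearly with conversation length, so enabling fast mode at 200,000 tokens costs 100 times as much as enabling it at 2,000.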

### See where fast mode spend appears

You see fast mode spend in a different place depending on how you signed in, so first run [`/status`](/docs/en/commands#all-commands) to check. If it shows a `Login method` row such as `Claude Max account`, you signed in with a Claude subscription. If it shows an `API key` row instead, your requests bill to a Claude Console organization.

* **Pro, Max, and Ultra**: you pay for fast mode from your usage credits. Go to [**Settings > Usage**](https://claude.ai/settings/usage) on claude.ai, where the **Usage credits** section shows how much you've spent in usage credits this month. That figure includes fast mode but doesn't break it out separately.
* **Team and Enterprise**: your organization pays for your fast mode usage from its usage credits. To see your own usage-credits spend, run [`/usage`](/docs/en/costs#check-your-usage-credits-spend). For where your organization sees that spend, see [Claude for Teams and Enterprise](/docs/en/costs#claude-for-teams-and-enterprise).
* **Claude Console**: your organization pays for fast mode with the rest of its API usage. On the Console [Usage](https://platform.claude.com/usage) and [Cost](https://platform.claude.com/cost) pages, select **Speed** in the **Group by** menu to separate fast mode from standard-speed usage. You see that option only when the selected date range includes fast mode usage.

## Decide when to use fast mode

Fast mode is best for interactive work where response latency matters more than cost:

* Rapid iteration on code changes
* Live debugging sessions
* Time-sensitive work with tight deadlines

Standard speed is better for:

* Long autonomous tasks where speed matters less
* Batch processing or CI/CD pipelines
* Cost-sensitive workloads

### Fast mode vs effort level

Fast mode and effort level both affect response speed, but in different ways:

| Setting | Effect |
| - | - |
| **Fast mode** | Same model quality, lower latency, higher cost |
| **Lower effort level** | Less thinking time, faster responses, potentially lower quality on complex tasks |

You can combine both: use fast mode with a lower [effort level](/docs/en/model-config#adjust-effort-level) for maximum speed on straightforward tasks.
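
As a sketch of that combination, this hypothetical `quick_ask` wrapper runs one prompt on Opus 5.5 in fast mode at low effort. It assumes the `CLAUDE_CODE_EFFORT_LEVEL` environment variable sets the effort level and accepts `low`; confirm both on the effort level page.

```bash
# Hypothetical wrapper: fast mode plus low effort for a straightforward prompt.
quick_ask() {
  # Assumption: CLAUDE_CODE_EFFORT_LEVEL controls effort and accepts "low".
  CLAUDE_CODE_EFFORT_LEVEL=low claude -p "$1" \
    --model claude-opus-5-5 \
    --settings '{"fastMode": true}'
}
```

For example, run `quick_ask "List the files that define CLI commands"`.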

## Requirements

Fast mode requires each of the following that applies to your account type:

* **Supported provider**: fast mode is available through the Anthropic Console API, for Claude subscription plans using usage credits, and on Google Cloud. For the conditions on Google Cloud, see [Agent Platform](#use-fast-mode-on-agent-platform) or [Claude Models on Google Cloud (Anthropic managed)](#use-fast-mode-on-claude-models-on-google-cloud-anthropic-managed).

  Fast mode is not available on Amazon Bedrock, Microsoft Foundry, or Claude Platform on AWS, where `/fast` reports "Fast mode is not available on this provider". Console organizations must also have [fast mode access provisioned](#enable-fast-mode-for-your-organization) to use it with Opus 5.
* **Usage credits turned on for subscription plans**: on a Pro, Max, Ultra, Team, or Enterprise plan, your account must have [usage credits](/docs/en/costs#add-usage-credits-to-your-subscription) turned on, which allows billing beyond your plan's included usage. Until they're on, `/fast` reports "Fast mode requires usage credits". To turn them on, follow the step for your plan:
  * On Pro, Max, and Ultra, turn them on in the **Usage credits** section of [**Settings > Usage**](https://claude.ai/settings/usage) on claude.ai, or run `/usage-credits` to open that page.
  * On Team and Enterprise, a member with billing access turns them on for the organization at [**Organization settings > Usage**](https://claude.ai/admin-settings/usage), and a member without it runs `/usage-credits` to send the organization's admins a request.

> [!NOTE]
>
> Fast mode usage draws directly from usage credits, even if you have remaining usage on your plan.

* **Paid Console organization**: Claude Console accounts don't use usage credits, and your organization pays for fast mode per token with the rest of its API usage. On the Console's free Evaluation plan, `/fast` shows "Fast mode unavailable during evaluation. Please purchase credits." To clear it, purchase credits in your [Console billing settings](https://platform.claude.com/settings/billing).

  Fast mode with Fable 5.2 or Opus 5.5 also depends on your organization's [usage tier](https://platform.claude.com/docs/en/api/rate-limits).
* **Owner enablement for Team and Enterprise**: fast mode is disabled by default for Team and Enterprise organizations. An Owner must explicitly [enable fast mode](#enable-fast-mode-for-your-organization) before users can access it.

> [!NOTE]
>
> Four organization settings can block turning fast mode on with `/fast`:
>
> * **Fast mode not enabled**: if fast mode hasn't been enabled for your organization, turning fast mode on with `/fast` shows "Fast mode has been disabled by your organization."
> * **Fast mode turned off by managed settings**: if your organization deploys [managed settings](/docs/en/managed-settings) that set [`fastMode: false`](/docs/en/settings-reference#fastmode), turning fast mode on with `/fast` shows the same "Fast mode has been disabled by your organization" message.
> * **Per-session opt-in required**: managed settings that set [`fastModePerSessionOptIn: true`](#require-per-session-opt-in) refuse `/fast on` with the same message everywhere except an interactive terminal session.
> * **Fast-mode model not allowed**: if your organization's [`availableModels`](/docs/en/model-config#restrict-model-selection) allowlist excludes the model `/fast` switches to, turning it on is refused with "is not in your organization's allowed models". In a session already running on an allowed model that supports fast mode, `/fast` instead enables fast mode on your current model without switching models.

### Enable fast mode for your organization

Where you enable fast mode depends on which product your organization uses:

* **Console** (API customers): an admin enables it at [**Capabilities > Claude Code**](https://platform.claude.com/settings/claude-code)
* **Claude AI** (Team and Enterprise): an Owner enables it at [**Organization settings > Claude Code**](https://claude.ai/admin-settings/claude-code)

Console organizations that use Claude Opus 5 also need provisioned access, as described in [fast mode on the Claude API](https://platform.claude.com/docs/en/build-with-claude/fast-mode). Until your organization has that access, fast mode requests on Opus 5 hit the [fast mode rate limit](#handle-rate-limits) and fall back to standard speed.

To disable fast mode entirely in an environment, set `CLAUDE_CODE_DISABLE_FAST_MODE=1`. See [Environment variables](/docs/en/env-vars).
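
For example, you might disable fast mode only in CI/CD pipelines, where standard speed is the better fit. This is a minimal sketch with a hypothetical helper, and it assumes your CI system sets a non-empty `CI` variable.

```bash
# Hypothetical helper: turn fast mode off for claude commands run in CI.
disable_fast_mode_in_ci() {
  # Assumption: the CI system sets CI to a non-empty value.
  if [ -n "${CI:-}" ]; then
    export CLAUDE_CODE_DISABLE_FAST_MODE=1
  fi
}

disable_fast_mode_in_ci
```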

### Use fast mode on Agent Platform

On [Google Cloud's Agent Platform](/docs/en/google-vertex-ai), you can turn fast mode on for Opus 5.6 and Fable 5.2. Fable 5.2 requires Claude Code v2.1.322 or later, and Opus 5.6 requires v2.1.354 or later. In the Code tab of [Claude Desktop](/docs/en/desktop), Opus 5.6 runs at standard speed on this provider.

To use fast mode, run Opus 5.6 or Fable 5.2 in the global [region](/docs/en/google-vertex-ai#region-configuration) or the US or EU multi-region. In another region, `/fast` shows a message containing `Fast mode needs Vertex region`, and non-interactive sessions run at standard speed.

Set the region in your shell before you start Claude Code, for example to `global` for both models:

```bash
export VERTEX_REGION_CLAUDE_5_6_OPUS=global
export VERTEX_REGION_CLAUDE_FABLE_5_2=global
```

Then turn fast mode on:

* **In an interactive session**: run `/fast` in each session. In the terminal, select Opus 5.6 or Fable 5.2 in `/model` first. From a model without fast mode on Agent Platform, `/fast` switches you to one of the two.
* **In [non-interactive mode](/docs/en/headless)**: pass Opus 5.6 or Fable 5.2 as [`--model`](/docs/en/cli-reference#cli-flags) and fast mode in [`--settings`](/docs/en/cli-reference#cli-flags), for example:

  ```bash
  claude -p "Summarize this project" --model claude-fable-5-2 --settings '{"fastMode": true}'
  ```

On Agent Platform, `"fastMode": true` in your user, project, local, or managed settings has no effect.
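
Because the saved setting is ignored, each non-interactive run has to pass the setting itself. One way to avoid retyping it is a shell function; this sketch uses the hypothetical name `fable_fast` and assumes your shell is already configured for Agent Platform.

```bash
# Hypothetical wrapper: set the region, model, and fast mode on every run.
# Assumption: Agent Platform credentials and project are already configured.
fable_fast() {
  VERTEX_REGION_CLAUDE_FABLE_5_2=global claude -p "$1" \
    --model claude-fable-5-2 \
    --settings '{"fastMode": true}'
}
```

Setting the region as a command prefix scopes it to that `claude` process instead of exporting it to your whole shell.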

If Agent Platform refuses fast mode, Claude Code falls back to standard speed. An interactive session then shows one of these terminal messages:

* `Using standard speed on <model> · fast mode wasn't available`: run `/fast on` to try fast mode again
* `Fast mode paused: your cloud provider refused a fast request · trying again in 30m`: Agent Platform answered a fast mode request with a 403 or 404 error. To try sooner, run `/fast on`. Requires Claude Code v2.1.323 or later.

### Use fast mode on Claude Models on Google Cloud (Anthropic managed)

On [Claude Models on Google Cloud (Anthropic managed)](/docs/en/claude-models-on-google-cloud-anthropic-managed), you can turn fast mode on for Opus 5.5 and later and for Fable 5.2. You need Claude Code v2.1.352 or later, or v2.1.354 or later for Opus 5.6. For rates, see [fast mode pricing](https://platform.claude.com/docs/en/about-claude/pricing#fast-mode-pricing). On this provider, fast mode isn't available in the Code tab of [Claude Desktop](/docs/en/desktop).

You can turn fast mode on in the following ways:

* **In an interactive session**: run `/fast` in each session. It switches you to Opus 5.5 from a model without fast mode on this provider.
* **In [non-interactive mode](/docs/en/headless)**: pass Opus 5.5 or later, or Fable 5.2, as [`--model`](/docs/en/cli-reference#cli-flags) and fast mode in [`--settings`](/docs/en/cli-reference#cli-flags), for example:

  ```bash
  claude -p "Summarize this project" --model claude-opus-5-5 --settings '{"fastMode": true}'
  ```

On this provider, Claude Code ignores `"fastMode": true` when it's saved in your user, project, local, or managed settings.

If you see one of these terminal messages, your session fell back to standard speed. The first message names the model you're using, shown here as Opus 5.5:

* `Using standard speed on Opus 5.5 · fast mode wasn't available`: run `/fast on` to try fast mode again
* `Fast mode paused: your cloud provider refused a fast request · trying again in 30m`: a fast mode request failed with a 403 or 404 error. To try sooner, run `/fast on`.

### Use fast mode behind proxies and LLM gateways

Before offering fast mode on the Anthropic API, Claude Code checks your organization's fast mode availability with a request directly to `api.anthropic.com`. The check doesn't follow [`ANTHROPIC_BASE_URL`](/docs/en/llm-gateway-connect#set-the-base-url-and-credential), so on a network that routes Claude traffic through an [LLM gateway](/docs/en/llm-gateway) and blocks direct egress to `api.anthropic.com`, the check fails even though inference requests work.

The check does use a configured [HTTP proxy](/docs/en/network-config#proxy-configuration), so a network block fails the check only where `api.anthropic.com` is unreachable even through the proxy. If your organization has fast mode enabled and `/fast` says otherwise, find the message it shows among these cases.

#### Fast mode unavailable due to network connectivity issues

The availability check failed, for example because your network blocks `api.anthropic.com`, and requests run at standard speed. A check that succeeded in the past keeps working from its cached result, so a blocked check mostly affects new installations.

To restore fast mode, allowlist direct egress to `api.anthropic.com`, or set `CLAUDE_CODE_SKIP_FAST_MODE_NETWORK_ERRORS=1`, which treats a failed check as available and still honors a "disabled by your organization" response.
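
To set the variable only on networks that block the host, you can probe it first. This is a minimal sketch with a hypothetical helper; it assumes a request to the root URL is a fair stand-in for the availability check and that your proxy is configured through `HTTPS_PROXY`, which `curl` also reads.

```bash
# Hypothetical helper: tolerate a failed check only when the host is unreachable.
skip_check_errors_if_blocked() {
  # Without --fail, curl exits 0 on any HTTP response, so this tests reachability only.
  # Assumption: the root URL stands in for the endpoint Claude Code actually calls.
  if curl -sS -o /dev/null --max-time 10 https://api.anthropic.com; then
    echo "api.anthropic.com is reachable"
  else
    export CLAUDE_CODE_SKIP_FAST_MODE_NETWORK_ERRORS=1
    echo "api.anthropic.com is unreachable; treating a failed check as available"
  fi
}
```

Run `skip_check_errors_if_blocked` in the same shell before you start `claude`, so the exported variable reaches it.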

#### Fast mode is currently unavailable

Behind a gateway, this message can appear when Claude Code doesn't send the availability check and has no earlier successful check cached. Check for these configurations:

* You point `ANTHROPIC_BASE_URL` at your gateway and set [`ANTHROPIC_API_KEY`](/docs/en/llm-gateway-connect#set-the-base-url-and-credential) to a gateway-issued key that isn't in the format of an Anthropic API key.
* You set [`CLAUDE_CODE_DISABLE_NONESSENTIAL_TRAFFIC`](/docs/en/env-vars), so Claude Code skips the check.

To restore fast mode in either configuration, set `CLAUDE_CODE_SKIP_FAST_MODE_NETWORK_ERRORS=1`.
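
For the gateway-issued key case, the environment might look like this sketch. The gateway URL and key are placeholders for your own values.

```bash
# Placeholder values: replace with your gateway's URL and key.
export ANTHROPIC_BASE_URL="https://llm-gateway.example.com"
export ANTHROPIC_API_KEY="your-gateway-issued-key"

# The check isn't sent with this key format, so restore fast mode explicitly.
export CLAUDE_CODE_SKIP_FAST_MODE_NETWORK_ERRORS=1
```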

#### Fast mode has been disabled by your organization

Behind a gateway, you can see this message even when your organization has fast mode enabled, in either of these configurations:

* You authenticate with [`ANTHROPIC_AUTH_TOKEN`](/docs/en/llm-gateway-connect#set-the-base-url-and-credential) alone, with no claude.ai login, no API key, and no cached successful check. Claude Code then treats fast mode as disabled by your organization without sending the request.
* A proxy intercepts the check and answers with its own page, for example a TLS-inspecting proxy returning an HTTP 200 block page. Claude Code reads that page as a response saying your organization has fast mode disabled.

In both cases, set `CLAUDE_CODE_SKIP_FAST_MODE_ORG_CHECK=1`, which skips the check entirely, rather than `CLAUDE_CODE_SKIP_FAST_MODE_NETWORK_ERRORS`, which doesn't apply to either.

> [!NOTE]
>
> The `CLAUDE_CODE_SKIP_FAST_MODE_ORG_CHECK` and `CLAUDE_CODE_SKIP_FAST_MODE_NETWORK_ERRORS` variables change only the client-side availability check. If the API rejects a fast mode request because your organization has fast mode disabled, Claude Code retries the request at standard speed and turns fast mode off. `/fast` then reports that your organization has disabled fast mode.
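
The three messages in this section map to two variables. This sketch captures the mapping in a hypothetical helper, `fast_mode_workaround`, and assumes you're behind a gateway or proxy and your organization has fast mode enabled.

```bash
# Hypothetical helper: print the variable to set for a given /fast message.
# Assumption: your organization has fast mode enabled.
fast_mode_workaround() {
  case "$1" in
    *"network connectivity issues"*|*"currently unavailable"*)
      echo CLAUDE_CODE_SKIP_FAST_MODE_NETWORK_ERRORS ;;
    *"disabled by your organization"*)
      echo CLAUDE_CODE_SKIP_FAST_MODE_ORG_CHECK ;;
    *)
      # Any other message has no matching workaround here.
      return 1 ;;
  esac
}

fast_mode_workaround "Fast mode is currently unavailable"
# CLAUDE_CODE_SKIP_FAST_MODE_NETWORK_ERRORS
```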

### Require per-session opt-in

By default on the Anthropic API, if a user turns on fast mode in an interactive session, it persists across sessions on a supported model. On Fable 5.2, fast mode persists only if the user [turned it on while using Fable 5.2](#switch-models-while-fast-mode-is-on).

To make every session start with fast mode off, set `fastModePerSessionOptIn` to `true` in any [settings file](/docs/en/settings#where-settings-live). Users then enable it with `/fast` in each session. Owners on [Team](https://claude.com/pricing?utm_source=claude_code&utm_medium=docs&utm_content=fast_mode_teams#team-&-enterprise) or [Enterprise](https://anthropic.com/contact-sales?utm_source=claude_code&utm_medium=docs&utm_content=fast_mode_enterprise) plans can deploy it organization-wide through [server-managed settings](/docs/en/server-managed-settings).

```json
{
  "fastModePerSessionOptIn": true
}
```

Per-session opt-in helps control costs in organizations where users run multiple concurrent sessions. The user's fast mode preference is still saved, so removing this setting restores the default persistent behavior.

When managed settings set `fastModePerSessionOptIn` to `true`, `/fast on` works only in an interactive terminal session. Everywhere else, including [non-interactive mode](/docs/en/headless), the [VS Code extension](/docs/en/vs-code), and [cloud sessions](#use-fast-mode-in-cloud-sessions), it's refused with a message that your organization has disabled fast mode.

## Handle rate limits

Fast mode has separate rate limits from standard speed; for Console organizations, the Claude Platform's [rate limits](https://platform.claude.com/docs/en/api/rate-limits) page describes them. When you hit the fast mode rate limit:

1. Fast mode automatically falls back to standard speed
2. The `↯` icon turns gray to indicate cooldown
3. You continue working at standard speed and pricing
4. When the cooldown expires, fast mode automatically re-enables

To disable fast mode manually instead of waiting for cooldown, run `/fast` again.

If you run out of usage credits mid-session, Claude Code retries each rejected fast mode request at standard speed and pricing, so you keep working, and there is no cooldown. How you see the rejection depends on the session type:

* In an interactive session, Claude Code shows a "Fast mode disabled · Out of usage credits" notification and turns fast mode off. Your saved fast mode preference doesn't change; run `/fast` to turn fast mode back on.
* In [non-interactive mode](/docs/en/headless) with `--output-format stream-json`, and through the Agent SDK, Claude Code emits the same text on the message stream as a `system` message with subtype `notification`. The message arrives once per turn while you're out of usage credits. Fast mode stays on.
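
To spot that notification in a script, you can filter the stream for it. This is a minimal sketch with two hypothetical helpers; it assumes the stream has one JSON object per line, that the message kind is in a field named `type`, and that `stream-json` output needs `--verbose`.

```bash
# Hypothetical filter: keep system messages whose subtype is notification.
# Assumption: one JSON object per line, with "type" and "subtype" fields.
only_notifications() {
  grep -E '"type": ?"system"' | grep -E '"subtype": ?"notification"'
}

# Hypothetical wrapper: run one fast mode prompt and print only its notifications.
# Assumption: stream-json output in non-interactive mode needs --verbose.
watch_fast_run() {
  claude -p "$1" --model claude-opus-5-5 \
    --settings '{"fastMode": true}' \
    --output-format stream-json --verbose | only_notifications
}
```

The filter matches any notification, so check the printed line for the "Out of usage credits" text before you act on it.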

## Research preview

Fast mode for Claude Opus 5 is a research preview feature, which means:

* The feature may change based on feedback
* Availability and pricing are subject to change
* The underlying API configuration may evolve

Report issues or feedback through Anthropic support.

## See also

* [Model configuration](/docs/en/model-config): switch models and adjust effort levels
* [Manage costs effectively](/docs/en/costs): track token usage and reduce costs
* [Status line configuration](/docs/en/statusline): display model and context information