# Fullscreen rendering
Source: https://code.claude.com/docs/en/fullscreen

Enable a smoother, flicker-free rendering mode with mouse support and stable memory usage in long conversations.

> [!NOTE]
>
> Fullscreen rendering is a [research preview](#research-preview). Whether you [start in fullscreen or in the classic renderer](#fullscreen-by-default) depends on your setup. Run `/tui fullscreen` or `/tui default` to switch in your current conversation. Behavior may change based on feedback.

Fullscreen rendering is an alternative rendering path for the Claude Code CLI that eliminates flicker, keeps memory usage flat in long conversations, and adds mouse support. It draws the interface on the terminal's alternate screen buffer, like `vim` or `htop`, and only renders messages that are currently visible. This reduces the amount of data sent to your terminal on each update.
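
To see what the alternate screen buffer does on its own, you can toggle it from a shell. This is a minimal sketch, assuming an xterm-compatible terminal that supports private mode `1049`. The function names are hypothetical, and it isn't Claude Code's rendering code.

```bash theme={null}
# Assumes an xterm-compatible terminal. Function names are hypothetical.

# Switch to the alternate screen buffer (private mode 1049).
enter_alt_screen() { printf '\033[?1049h'; }

# Switch back to the normal buffer, which still holds your earlier output.
leave_alt_screen() { printf '\033[?1049l'; }

# Draw one line on the alternate screen, wait, then restore the terminal.
alt_screen_demo() {
  enter_alt_screen
  printf '\033[H'   # move the cursor to the top-left corner
  echo "This line is drawn on the alternate screen."
  sleep "${1:-2}"   # seconds to wait, 2 by default
  leave_alt_screen
}
```

Run `alt_screen_demo` and the line should disappear when the normal buffer returns, the same way a `vim` session does when you quit.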

The difference is most noticeable in terminals where rendering throughput is the bottleneck, such as the VS Code integrated terminal, tmux, and iTerm2. If your scroll position jumps to the top while Claude is working, or the screen flashes as tool output streams in, this mode addresses both problems.

## Enable fullscreen rendering

Run `/tui fullscreen` inside any Claude Code conversation. The CLI saves the [`tui` setting](/docs/en/settings-reference#tui) and relaunches into fullscreen. Run `/tui default` to switch back to the classic renderer, or `/tui` with no argument to print which renderer is active.

In [screen reader mode](/docs/en/accessibility), Claude Code always uses the classic renderer except in attached [background sessions](/docs/en/agent-view), which still render fullscreen. If you run `/tui fullscreen` in any other session, Claude Code prints an explanation instead of switching and doesn't change the saved `tui` setting.

Claude Code carries the following state into the relaunched session:

* The conversation as it appears on screen. After a [`/rewind`](/docs/en/checkpointing#rewind-and-summarize), that means:
  * If you rewound earlier in the session, Claude Code relaunches from the rewound point, not from the longer transcript saved on disk. For example, if you rewound past your last three messages, the relaunched session opens without them
  * If you rewound to before your first message, Claude Code relaunches with an empty conversation
* Your [permission mode](/docs/en/permission-modes) and [effort level](/docs/en/model-config#adjust-effort-level)
* The model you last picked with [`/model`](/docs/en/model-config#setting-your-model)
* Rules you passed with [`--allowed-tools` or `--disallowed-tools`](/docs/en/cli-reference#cli-flags), and your `--agent`, `--agents`, `--append-system-prompt`, and `--system-prompt-snapshot` flags
* A `--chrome` or `--no-chrome` flag you launched with, so [Chrome integration](/docs/en/chrome) stays on or off as you chose for this session

Claude Code declines to relaunch if the session has a restriction it can't pass to the restarted process. Restrictions it can't pass include:

* Launch flags such as a [`--system-prompt`](/docs/en/cli-reference#cli-flags) replacement, a [`--tools`](/docs/en/cli-reference#cli-flags) allowlist, or [`--setting-sources`](/docs/en/cli-reference#cli-flags)
* Deny or ask rules that a [hook or SDK permission update](/docs/en/hooks#permission-update-entries) added for this session only

In that case Claude Code prints [`Cannot switch renderers in this session`](/docs/en/errors#cannot-switch-renderers-in-this-session) with the reasons. It doesn't switch or save anything.
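
If you launch Claude Code from a script, you can check its arguments for the blocking flags named above and in the [error's entry](/docs/en/errors#cannot-switch-renderers-in-this-session). This is a rough sketch: `blocking_flags` is a hypothetical helper, it covers only those six flags (the list may not be exhaustive), and it can't see rules added by hooks or the SDK.

```bash theme={null}
# Hypothetical helper: print each launch flag that would block a renderer switch.
# Covers the six flags named on this page and the errors page; others may also block it.
blocking_flags() {
  for arg in "$@"; do
    case "$arg" in
      --system-prompt | --system-prompt=* | --system-prompt-file | --system-prompt-file=* | --append-system-prompt-file | --append-system-prompt-file=* | --tools | --tools=* | --setting-sources | --setting-sources=* | --permission-prompt-tool | --permission-prompt-tool=*)
        # Drop any "=value" suffix so only the flag name is printed.
        printf '%s\n' "${arg%%=*}"
        ;;
    esac
  done
}

# "reviewer" is a hypothetical agent name.
blocking_flags --agent reviewer --tools Read   # prints --tools
```

The patterns match whole flag names, so `--system-prompt-snapshot` and `--append-system-prompt`, which do carry over, aren't reported.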

You can also set the `CLAUDE_CODE_NO_FLICKER` environment variable before starting Claude Code:

```bash theme={null}
CLAUDE_CODE_NO_FLICKER=1 claude
```

For how the [`tui`](/docs/en/settings-reference#tui) setting and the variable combine when both are set, see the setting's entry. After a [failed fullscreen start](#fullscreen-renderer-didnt-finish-starting), Claude Code still honors the variable but not the setting. If you set the variable in your shell, you can still run `/tui default` to switch to the classic renderer.
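
If you want to pick the renderer per launch instead of exporting the variable globally, one option is a pair of small wrappers in your shell profile. The names `claude_fullscreen` and `claude_classic` are hypothetical, and the sketch assumes `claude` is on your `PATH`.

```bash theme={null}
# Hypothetical wrapper names. Assumes `claude` is on your PATH.

# Start in fullscreen and forward any arguments to claude.
claude_fullscreen() { CLAUDE_CODE_NO_FLICKER=1 claude "$@"; }

# Start in the classic renderer and forward any arguments to claude.
claude_classic() { CLAUDE_CODE_NO_FLICKER=0 claude "$@"; }
```

Because the assignment is a prefix on the command, it applies to that `claude` process and doesn't change the rest of your shell session.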

### Fullscreen by default

Attached [background sessions](/docs/en/agent-view) render fullscreen, and other sessions in [screen reader mode](/docs/en/accessibility) use the classic renderer. Otherwise, Claude Code starts you in the renderer from the first row of this table that matches your setup:

| Your situation | Renderer you start in |
| :- | :- |
| You set [`CLAUDE_CODE_DISABLE_ALTERNATE_SCREEN=1`](/docs/en/env-vars) or `CLAUDE_CODE_NO_FLICKER=0` | Classic |
| You set `CLAUDE_CODE_NO_FLICKER=1` | Fullscreen |
| Claude Code [turned fullscreen off after a failed fullscreen start](#fullscreen-renderer-didnt-finish-starting) on this machine | Classic |
| You're in iTerm2's [`tmux -CC` integration mode](#use-with-tmux), or you're connected over SSH to Claude Code running on Windows | Classic |
| You saved a [`tui` setting](/docs/en/settings-reference#tui) | The renderer the setting names |
| Your session doesn't [fetch feature flags from Anthropic](/docs/en/env-vars#features-that-need-feature-flag-fetching), and Claude Code has stopped offering the startup dialog on this machine | Classic |
| Your session doesn't fetch feature flags from Anthropic, and this machine's first Claude Code launch ran v2.1.239 or later | Fullscreen |
| Your session fetches feature flags from Anthropic, and you first used Claude Code on or after May 6, 2026 | Fullscreen |
| Anything else | Classic |

Sessions that don't fetch feature flags include those through [Amazon Bedrock](/docs/en/amazon-bedrock), [Google Cloud's Agent Platform](/docs/en/google-vertex-ai), or [Microsoft Foundry](/docs/en/microsoft-foundry), and those with telemetry turned off.
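
The first-match order can be sketched as a chain of conditions. Only the two `CLAUDE_CODE_*` variables are real. Every other variable is a hypothetical stand-in for state that Claude Code tracks itself, so treat this as a reading aid for the table rather than the actual logic.

```bash theme={null}
# Succeeds when its argument is 1.
is_on() { [ "${1:-}" = 1 ]; }

# Variables without the CLAUDE_CODE_ prefix are hypothetical stand-ins.
starting_renderer() {
  if is_on "${BACKGROUND_SESSION:-}"; then echo fullscreen
  elif is_on "${SCREEN_READER:-}"; then echo classic
  # Table rows, checked top to bottom. The first match wins.
  elif is_on "${CLAUDE_CODE_DISABLE_ALTERNATE_SCREEN:-}" ||
    [ "${CLAUDE_CODE_NO_FLICKER:-}" = 0 ]; then echo classic
  elif is_on "${CLAUDE_CODE_NO_FLICKER:-}"; then echo fullscreen
  elif is_on "${OFF_AFTER_FAILED_START:-}"; then echo classic
  elif is_on "${TMUX_CC:-}" || is_on "${SSH_TO_WINDOWS:-}"; then echo classic
  elif [ -n "${SAVED_RENDERER:-}" ]; then echo "$SAVED_RENDERER"
  elif ! is_on "${FETCHES_FLAGS:-}" && is_on "${DIALOG_STOPPED:-}"; then echo classic
  elif ! is_on "${FETCHES_FLAGS:-}" && is_on "${FIRST_LAUNCH_2_1_239_OR_LATER:-}"; then echo fullscreen
  elif is_on "${FETCHES_FLAGS:-}" && is_on "${FIRST_USED_FROM_2026_05_06:-}"; then echo fullscreen
  else echo classic
  fi
}
```

The order explains two results that are easy to miss: `CLAUDE_CODE_NO_FLICKER=1` wins over a failed start, while a saved `tui` setting doesn't.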

If you start in the classic renderer and haven't saved a `tui` setting, Claude Code may open a dialog at startup offering the switch:

* If you accept, Claude Code relaunches the same way `/tui fullscreen` does, carrying the same session state, and saves the setting once the relaunched session has [started successfully](#fullscreen-renderer-didnt-finish-starting).
* If you choose **Not now**, Claude Code doesn't offer again on this machine.
* Claude Code stops offering after it has shown the dialog on three launches, answered or not.
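
The conditions for the dialog can be summarized as a single check. `may_offer_dialog` and its arguments are hypothetical, and a passing check only means the dialog may appear, not that it will.

```bash theme={null}
# Hypothetical helper and arguments:
#   $1 starting renderer, $2 saved tui setting (empty if none),
#   $3 "yes" if you chose Not now, $4 launches that already showed the dialog
may_offer_dialog() {
  [ "$1" = classic ] &&   # only offered from the classic renderer
    [ -z "$2" ] &&        # no tui setting saved yet
    [ "$3" != yes ] &&    # Not now ends the offer on this machine
    [ "$4" -lt 3 ]        # stops after three launches, answered or not
}

may_offer_dialog classic "" no 2 && echo "may offer"   # prints may offer
```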

## What changes

Fullscreen rendering changes how the CLI draws to your terminal. The input box stays fixed at the bottom of the screen instead of moving as output streams in. If the input doesn't move while Claude is working, fullscreen rendering is active. Only visible messages are kept in the render tree, so memory stays constant regardless of conversation length.
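
The idea of drawing only what fits on screen can be sketched with a viewport over a stream of lines. This simplification treats each line as one message, and `visible_rows` is a hypothetical helper, not part of Claude Code.

```bash theme={null}
# Hypothetical helper: read lines on stdin and print only the visible window.
#   $1 viewport height in rows, $2 rows scrolled up from the bottom
visible_rows() {
  # Keep the window plus the rows below it, then cut off the rows below it.
  tail -n "$(($1 + $2))" | head -n "$1"
}

seq 1 1000 | visible_rows 3 0    # prints 998, 999, 1000 on separate lines
seq 1 1000 | visible_rows 3 10   # prints 988, 989, 990 on separate lines
```

The amount drawn depends on the viewport height, not on how long the input is.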

Because the conversation lives in the alternate screen buffer instead of your terminal's scrollback, a few things work differently:

| Before | Now | Details |
| :- | :- | :- |
| `Cmd+f` or tmux search to find text | `Ctrl+o` for transcript mode, then `/` to search or `[` to write to scrollback | [Search and review the conversation](#search-and-review-the-conversation) |
| Terminal's native click-and-drag to select and copy | In-app selection, copies automatically on mouse release | [Use the mouse](#use-the-mouse) |
| `Cmd`-click to open a URL | `Cmd`-click on macOS, `Ctrl`-click elsewhere | [Use the mouse](#use-the-mouse) |

If mouse capture interferes with your workflow, you can [turn it off](#keep-native-text-selection) while keeping the flicker-free rendering.

## Use the mouse

Fullscreen rendering captures mouse events and handles them inside Claude Code:

* **Click in the prompt input** to position your cursor anywhere in the text you're typing.
* **Click a suggestion in the `/` command or `@` file list** to accept it. Hovering highlights the row under your cursor.
* **Click an option in a select menu** to choose it, such as in `/model` or a permission prompt. If a click doesn't choose the option, click again or use the keyboard.
* **Click an option in a multi-select menu** to toggle it, and click the submit button to confirm your choices. Click a free-text row to type an answer.
* **Click a setting's value in the `/config` panel** to change it, and scroll the settings list with the mouse wheel. Requires Claude Code v2.1.271 or later.
* **Scroll a select or multi-select menu with the mouse wheel** when it has more options than it shows at once, such as the `/model` list in a short terminal window. The wheel scrolls the list while the pointer is over its options. Requires Claude Code v2.1.280 or later.
* **Scroll an overflowing list with its scrollbar.** In list panels such as `/skills`, `/mcp`, and `/plugin`'s Installed list, a scrollbar appears beside a list with more rows than fit while the pointer is over it. Click the track to jump to that point, or drag the thumb. Requires Claude Code v2.1.281 or later.
  * Where the bar has `↑` and `↓` arrows at its ends, click an arrow to scroll a single row, or hold it to keep scrolling. The arrows require Claude Code v2.1.286 or later.
* **Click the `↑ N more` or `↓ N more` row at the edge of a list** to jump to that end of the list without choosing an option. Requires Claude Code v2.1.286 or later.
* **Click a collapsed tool result** to expand it and see the full output. Click again to collapse. The tool call and its result expand together. Only messages that have more to show are clickable.
  * Clicking also expands the output of a `!` shell command, whether an older truncated result or the live progress row while the command runs. Requires Claude Code v2.1.257 or later.
  * Clicking also expands a dim `Message from @<sender>` line when the sender is a [teammate](/docs/en/agent-teams) or another agent running in your session.
* **Hold `Cmd` on macOS, or `Ctrl` on Linux and Windows, and click a URL or file path** to open it. When Claude Code handles the click, file paths in tool output open in your file manager with the file selected.
  * On Linux and WSL, clicking a file path needs a file manager that provides the `org.freedesktop.FileManager1` D-Bus interface. Without one, nothing opens.
  * Claude Code renders a network (UNC) path, such as `\\server\share\file.ts`, as plain text with no link, because opening a network path can send your Windows credentials to the host it names.
  * On macOS, in Ghostty or Warp, hold `Cmd` and click a file path to open it [beside the conversation](#view-a-file-beside-the-conversation) when Claude Code can show it there.
  * In the VS Code integrated terminal and similar xterm.js-based terminals, Claude Code defers to the terminal's own link handler, which uses the same gesture.
* **Click and drag** to select text anywhere in the conversation. Double-click to select a word, file path, or URL. Triple-click to select the line.
  * To select text without dragging, click where the text starts, then hold `Shift` and click where it ends.
  * Some terminals don't select text on `Shift`-click. In that case, double-click a word, extend the selection with `Shift` and the arrow keys, then press `Ctrl+c` to copy it.
* **Scroll with the mouse wheel** to move through the conversation.
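
If clicking a file path does nothing on Linux or WSL, you can check whether the session bus offers the file manager service. This sketch assumes `dbus-send` is installed and that the service registers under the bus name `org.freedesktop.FileManager1`. The function names are hypothetical.

```bash theme={null}
# Hypothetical helpers. Assumes dbus-send is installed.

# Succeeds if the dbus-send reply on stdin lists the file manager bus name.
lists_file_manager() {
  grep -q '"org\.freedesktop\.FileManager1"'
}

# Check names that are running now and names the bus can start on demand.
has_file_manager() {
  for method in ListNames ListActivatableNames; do
    dbus-send --session --print-reply --dest=org.freedesktop.DBus \
      /org/freedesktop/DBus "org.freedesktop.DBus.$method" 2>/dev/null
  done | lists_file_manager
}
```

Run `has_file_manager && echo found`. If nothing prints, a missing file manager service is a likely cause.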

Selected text copies to your clipboard automatically on mouse release. To turn this off, toggle Copy on select in `/config`.

With Copy on select off, press `Ctrl+Shift+c` to copy manually. On terminals that support the kitty keyboard protocol, such as kitty, WezTerm, Ghostty, and iTerm2, `Cmd+c` also works. If you have a selection active, `Ctrl+c` copies instead of cancelling.

With a selection active, hold `Shift` and press the arrow keys to extend it from the keyboard. `Shift+↑` and `Shift+↓` scroll the viewport when the selection reaches the top or bottom edge. `Shift+Home` and `Shift+End` extend to the start or end of the current line.

In the normal prompt view, what happens to an active selection depends on the key you press:

* **`Esc`**: Claude Code performs the key's usual action, such as interrupting the running response or dismissing an open dialog, and the selection stays highlighted.
* **`PgUp`, `PgDn`, `Ctrl+Home`, `Ctrl+End`, or an arrow, `Home`, or `End` key pressed with `Shift`, `Alt`, `Option`, `Cmd`, `Win`, or `Super`**: the selection stays.
* **Any other key, including plain arrow keys, `Enter`, and typed characters**: Claude Code clears the selection.
* **A key bound to [`selection:clear`](/docs/en/keybindings#scroll-actions)**: Claude Code clears the selection, even when the key is `Esc` or another key that otherwise keeps it. The action has no default binding.

In [transcript mode](#search-and-review-the-conversation), the navigation keys listed there also keep the selection.
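
The rules for the normal prompt view can be sketched as a lookup. The function and the lowercase key names are hypothetical, and the sketch handles one modifier at a time.

```bash theme={null}
# Hypothetical helper and key names.
#   $1 key pressed, $2 key bound to selection:clear (optional)
selection_after_key() {
  # A selection:clear binding overrides every other rule.
  if [ "$1" = "${2:-}" ]; then
    echo clear
    return
  fi
  case "$1" in
    esc | pgup | pgdn | ctrl+home | ctrl+end) echo keep ;;
    shift+* | alt+* | option+* | cmd+* | win+* | super+*)
      # A modifier keeps the selection only with an arrow, Home, or End key.
      case "${1#*+}" in
        up | down | left | right | home | end) echo keep ;;
        *) echo clear ;;
      esac
      ;;
    *) echo clear ;;
  esac
}

selection_after_key shift+left   # prints keep
selection_after_key left         # prints clear
selection_after_key esc esc      # prints clear
```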

### View a file beside the conversation

To view a file from your working directory beside the conversation, click an underlined file path in Claude's reply or a file link in a tool call. You need a git repository and a terminal at least 110 columns wide. The VS Code integrated terminal isn't supported. Requires Claude Code v2.1.335 or later.
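
You can check the repository and terminal requirements from your shell before you start. This is a sketch with a hypothetical `can_view_beside` helper. It assumes the VS Code terminal sets `TERM_PROGRAM=vscode`, and it doesn't check your Claude Code version.

```bash theme={null}
# Hypothetical helper. $1 overrides the detected column count.
can_view_beside() {
  cols=${1:-$(tput cols)}
  if [ "$(git rev-parse --is-inside-work-tree 2>/dev/null)" != true ]; then
    echo "not in a git repository"
  elif [ "$cols" -lt 110 ]; then
    echo "terminal is narrower than 110 columns"
  # Assumption: VS Code identifies itself through TERM_PROGRAM.
  elif [ "${TERM_PROGRAM:-}" = vscode ]; then
    echo "VS Code integrated terminal"
  else
    echo ok
  fi
}
```

Run `can_view_beside` from your working directory. It prints the first requirement that isn't met, or `ok`.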

## Scroll the conversation

Fullscreen rendering handles scrolling inside the app. Use these shortcuts to navigate:

| Shortcut | Action |
| :- | :- |
| `PgUp` / `PgDn` | Scroll up or down by half a screen |
| `Ctrl+Home` | Jump to the start of the conversation |
| `Ctrl+End` | Jump to the latest message and re-enable auto-follow |
| Mouse wheel | Scroll a few lines at a time |

On keyboards without dedicated `PgUp`, `PgDn`, `Home`, or `End` keys, like MacBook keyboards, hold `Fn` with the arrow keys: `Fn+↑` sends `PgUp`, `Fn+↓` sends `PgDn`, `Fn+←` sends `Home`, and `Fn+→` sends `End`. `Ctrl+Fn+→` doesn't reach Claude Code on macOS, so a MacBook keyboard has no working jump-to-bottom chord by default. Instead, use one of these options:

* Click the [jump-to-bottom button](#auto-follow).
* Scroll to the bottom with the mouse wheel to resume following.
* Rebind `scroll:bottom` to a chord your keyboard can send.

These actions are rebindable. See [Scroll actions](/docs/en/keybindings#scroll-actions) for the full list of action names, including half-page and full-page variants that have no default binding.

While you're scrolled up, a dim header row at the top of the conversation shows the most recent prompt that has scrolled above the view. Click the row to jump to that prompt.

### Auto-follow

Scrolling up pauses auto-follow so new output doesn't pull you back to the bottom. A `Jump to bottom` button floats over the bottom edge of the transcript while you're scrolled up, and shows a count such as `3 new messages` when new output arrives. Click it, press `Ctrl+End`, or scroll to the bottom to resume following.

While auto-follow is paused, the view also stays where you scrolled it when a response finishes streaming.

The button's keyboard hint reflects what your keyboard can send. On macOS it suggests clicking, or `Fn+↓` to scroll, because `Ctrl+End` doesn't reach Claude Code from a Mac keyboard. Rebind [`scroll:bottom`](/docs/en/keybindings#scroll-actions) and the button shows your chord on every platform.

On a terminal too narrow for the full label, the button shortens the hint instead of wrapping onto the transcript row underneath.

#### Turn off Auto-scroll

To keep auto-follow paused after you send a message or scroll to the bottom, open `/config` and set [Auto-scroll](/docs/en/settings-reference#autoscrollenabled) to off.

### Mouse wheel scrolling

Mouse wheel scrolling requires your terminal to forward mouse events to Claude Code. Most terminals do this whenever an application requests it. iTerm2 makes it a per-profile setting: if the wheel does nothing but `PgUp` and `PgDn` work, open Settings → Profiles → Terminal and turn on Enable mouse reporting. Click-to-expand and text selection need the same setting.

If mouse wheel scrolling feels slow, your terminal may be sending one scroll event per physical notch with no multiplier. Some terminals, like Ghostty and iTerm2 with faster scrolling enabled, already amplify wheel events. Others, including the VS Code integrated terminal, send exactly one event per notch. Claude Code can't detect which behavior your terminal uses.

Set `CLAUDE_CODE_SCROLL_SPEED` to multiply the base scroll distance:

```bash theme={null}
export CLAUDE_CODE_SCROLL_SPEED=3
```

A value of `3` matches the default in `vim` and similar applications. The setting accepts any positive value up to 20, including fractional values below 1 such as `0.25` to slow accelerated trackpad and wheel scrolling in terminals that already amplify wheel events.
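
If you switch between terminals that amplify wheel events and terminals that don't, you could choose the value in your shell profile. This sketch assumes those terminals set `TERM_PROGRAM` to `vscode` and `ghostty`. The helper name and the `0.5` value are illustrative.

```bash theme={null}
# Hypothetical helper: print a scroll speed for a TERM_PROGRAM value.
# The TERM_PROGRAM values and the 0.5 speed are assumptions.
scroll_speed_for() {
  case "$1" in
    vscode) echo 3 ;;      # one event per notch, so speed it up
    ghostty) echo 0.5 ;;   # already amplified, so slow it down
  esac                     # print nothing for other terminals
}

speed=$(scroll_speed_for "${TERM_PROGRAM:-}")
# Export only when a value was chosen, so other terminals keep the default.
if [ -n "$speed" ]; then
  export CLAUDE_CODE_SCROLL_SPEED="$speed"
fi
```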

To adjust scroll speed interactively, run `/scroll-speed`. Scroll while the dialog is open to feel the change immediately. Press `←` and `→` to adjust the speed, `r` to reset to the auto-detected default, and `Enter` to save. The dialog steps in whole numbers up to 10, and on terminals that support finer control it also offers quarter steps down to 0.25.

The command sets the same value as the `CLAUDE_CODE_SCROLL_SPEED` environment variable and saves it to `~/.claude/settings.json`. The dialog's maximum is 10: if you set a higher value through the environment variable, the dialog shows 10, and saving from the dialog persists 10. The command isn't available in the JetBrains IDE terminal.
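
The two limits (20 for the variable, 10 for the dialog) can be sketched together. `dialog_speed` is a hypothetical helper, and rejecting out-of-range values with a failing exit status is this sketch's choice, not documented behavior.

```bash theme={null}
# Hypothetical helper: print the speed the dialog would show for a given value.
# awk is used because shell arithmetic can't compare fractions such as 0.25.
dialog_speed() {
  awk -v v="$1" 'BEGIN {
    v += 0                          # force a numeric comparison
    if (v <= 0 || v > 20) exit 1    # assumption: reject values outside (0, 20]
    print (v > 10 ? 10 : v)         # the dialog caps the value at 10
  }'
}

dialog_speed 15     # prints 10
dialog_speed 0.25   # prints 0.25
```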

Separately from the base speed, Claude Code accelerates the scroll rate when you spin the wheel quickly, so a fast spin covers more distance than the same number of slow notches. To turn acceleration off and keep a constant rate per notch, set `wheelScrollAccelerationEnabled` to `false` in [`settings.json`](/docs/en/settings-reference#all-settings). This setting requires Claude Code v2.1.174 or later.
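
One way to make that change without opening an editor is to update the file with `jq`. This sketch assumes `jq` is installed, that `~/.claude` exists, and that the setting is a top-level key. The function name is hypothetical.

```bash theme={null}
# Hypothetical helper. Assumes jq is installed and the key is top-level.
disable_wheel_acceleration() {
  file=${1:-$HOME/.claude/settings.json}
  # Start from an empty object if the file is missing or empty.
  [ -s "$file" ] || printf '{}\n' > "$file"
  # Write to a temporary file first so a jq error leaves the original intact.
  tmp=$(mktemp) &&
    jq '.wheelScrollAccelerationEnabled = false' "$file" > "$tmp" &&
    mv "$tmp" "$file"
}
```

Run `disable_wheel_acceleration` with no argument to edit your user settings. Other keys in the file are kept.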

### Scroll in the JetBrains IDE terminal

In the JetBrains IDE terminal, Claude Code applies its own scroll handling and ignores `CLAUDE_CODE_SCROLL_SPEED`. The terminal sends scroll events at a much higher rate than other emulators, so a multiplier tuned elsewhere overshoots here.

In IDE version 2025.2, the terminal also has scroll-wheel bugs that produce spurious arrow keys and wrong-direction events. Claude Code detects these at runtime, mitigates them automatically, and shows a hint the first time you scroll. For the best scroll experience, upgrade to 2025.3 or later.

## Search and review the conversation

`Ctrl+o` toggles between the normal prompt and transcript mode.

For a quieter view that shows only your last prompt, a one-line summary of tool calls with edit diffstats, and the final response, run `/focus`. The setting persists across sessions. Run `/focus` again to turn it off.

In fullscreen rendering, transcript mode gains `less`-style navigation and search:

| Key | Action |
| :- | :- |
| `/` | Open search. Type to find matches, `Enter` to accept, `Esc` to cancel and restore your scroll position |
| `n` / `N` | Jump to next or previous match. Works after you've closed the search bar |
| `j` / `k` or `↓` / `↑` | Scroll down or up one line |
| `g` / `G` or `Home` / `End` | Jump to top or bottom |
| `{` / `}` | Jump to the previous or next prompt |
| `Ctrl+u` / `Ctrl+d` | Scroll up or down half a page |
| `Ctrl+b` / `Ctrl+f` or `b` / `Space` | Scroll up or down a full page |
| `Ctrl+o`, `Esc`, or `q` | Exit transcript mode and return to the prompt |

Your terminal's `Cmd+f` and tmux search don't see the conversation because it lives in the alternate screen buffer, not the native scrollback. To hand the content back to your terminal, press `Ctrl+o` to enter transcript mode first, then:

* **`[`**: writes the full conversation into your terminal's native scrollback buffer, with all tool output expanded. The conversation is now ordinary text in your terminal, so `Cmd+f`, tmux copy mode, and any other native tool can search or select it. Long sessions may pause for a moment while this happens. This lasts until you exit transcript mode with `Esc` or `q`, which returns you to fullscreen rendering. The next `Ctrl+o` starts fresh.
* **`v`**: writes the conversation to a temporary file and opens it in `$VISUAL` or `$EDITOR`.

## Watch your changes in the diff panel

In fullscreen rendering, [`/diff`](/docs/en/interactive-mode#review-changes-with-%2Fdiff) opens a panel beside the conversation, so you can watch the changes accumulate while Claude works. [Diff panel](/docs/en/interactive-mode#diff-panel) covers what it shows, when it opens on its own, how to keep it closed, and how to change what it compares against.

## Clear the conversation

Run `/clear` to start a new conversation.

If the display looks garbled or partially blank, press `Ctrl+L` to redraw the screen. The redraw keeps the conversation and your input in place.

`Cmd+K` does the same as `Ctrl+L` when your terminal passes it through to Claude Code. iTerm2 handles `Cmd+K` itself and clears its own screen. Claude Code detects the cleared screen and repaints the conversation.

From v2.1.260 up to, but not including, v2.1.280, pressing `Ctrl+L` (or `Cmd+K` where it reaches Claude Code) cleared the screen in fullscreen rendering. Before v2.1.238, pressing `Ctrl+L` twice within two seconds ran `/clear`.

## Use with tmux

Fullscreen rendering works inside tmux, with three caveats.

To scroll Claude Code with the mouse wheel while another tmux pane is active, turn on tmux's mouse mode in `~/.tmux.conf` and reload your config:

```bash theme={null}
set -g mouse on
```
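
Both steps, editing the file and reloading it, can be scripted. This is a minimal sketch with a hypothetical function name, assuming your config lives at `~/.tmux.conf`.

```bash theme={null}
# Hypothetical helper. $1 overrides the assumed config path.
enable_tmux_mouse() {
  conf=${1:-$HOME/.tmux.conf}
  line='set -g mouse on'
  # Append the line only if it isn't there yet, so reruns don't duplicate it.
  grep -qxF "$line" "$conf" 2>/dev/null || printf '\n%s\n' "$line" >> "$conf"
  # Reload the config when running inside a tmux session.
  if [ -n "${TMUX:-}" ]; then
    tmux source-file "$conf"
  fi
}
```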

Fullscreen rendering is incompatible with iTerm2's tmux integration mode, which is the mode you enter with `tmux -CC`. In integration mode, iTerm2 renders each tmux pane as a native split rather than letting tmux draw to the terminal. The alternate screen buffer and mouse tracking don't work correctly there: the mouse wheel does nothing, and double-click can corrupt the terminal state. Don't enable fullscreen rendering in `tmux -CC` sessions. Regular tmux inside iTerm2, without `-CC`, works fine.
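
Because `CLAUDE_CODE_NO_FLICKER=1` forces fullscreen even in integration mode, a shell profile that exports it may need a guard. This sketch asks tmux for its `client_control_mode` format variable. The function name is hypothetical, and the result may not reflect your window if several clients are attached to the session.

```bash theme={null}
# Hypothetical helper: succeeds when the tmux client is in control mode (-CC).
in_tmux_control_mode() {
  [ -n "${TMUX:-}" ] &&
    [ "$(tmux display-message -p '#{client_control_mode}' 2>/dev/null)" = 1 ]
}

# Force fullscreen everywhere except tmux -CC sessions.
if ! in_tmux_control_mode; then
  export CLAUDE_CODE_NO_FLICKER=1
fi
```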

tmux releases through the 3.6 series don't implement synchronized output, so under those versions you may see more flicker during redraws than when running Claude Code directly in your terminal. Claude Code probes the terminal for synchronized-output support at startup and uses it when the terminal reports it. If you see flicker under tmux, upgrade to the newest tmux or run Claude Code in its own terminal tab outside tmux.
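
To see whether your tmux falls in the affected range, you can parse the output of `tmux -V`. This sketch assumes the output contains a `major.minor` number, such as `tmux 3.6a`. The function name is hypothetical.

```bash theme={null}
# Hypothetical helper: succeeds for tmux 3.6.x and earlier.
# $1 is the output of `tmux -V`, assumed to contain major.minor.
lacks_sync_output() {
  version=$(printf '%s\n' "$1" |
    sed -n 's/^[^0-9]*\([0-9][0-9]*\)\.\([0-9][0-9]*\).*/\1 \2/p')
  [ -n "$version" ] || return 2   # no version number found
  major=${version% *}
  minor=${version#* }
  [ "$major" -lt 3 ] || { [ "$major" -eq 3 ] && [ "$minor" -le 6 ]; }
}

lacks_sync_output "tmux 3.6a" && echo "may flicker"   # prints may flicker
```

To check your installed version, run `lacks_sync_output "$(tmux -V)" && echo "may flicker"`.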

## Keep native text selection

Mouse capture is the most common friction point, especially over SSH or inside tmux. When Claude Code captures mouse events, your terminal's native copy-on-select stops working. A click-and-drag selection exists inside Claude Code, not in your terminal's selection buffer, so tmux copy mode, kitty hints, and similar tools don't see it.

Claude Code writes the selection to your system clipboard, and the path it uses depends on your setup. On a local session it runs a native clipboard tool:

* **macOS**: `pbcopy`
* **Linux**: `wl-copy` on Wayland, or `xclip` or `xsel` on X11, whichever is installed. Claude Code writes both the clipboard and the PRIMARY selection, so middle-click paste works.
* **Windows and WSL**: PowerShell `Set-Clipboard`

Inside tmux, Claude Code also writes to the tmux paste buffer. Over SSH, it falls back to OSC 52 escape sequences. After each copy, it shows a toast telling you which path it used.

Inside GNU screen, long selections copy to the clipboard too. Before v2.1.219, copying a selection longer than roughly 570 characters made GNU screen print base64 text into the window instead.
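
If copying fails on a local Linux session, check that a matching clipboard tool is installed. This sketch assumes `WAYLAND_DISPLAY` marks a Wayland session and tries `xclip` before `xsel`. Both choices and the function name are assumptions, not Claude Code's detection logic.

```bash theme={null}
# Hypothetical helper: print the first installed clipboard tool for this session.
linux_clipboard_tool() {
  # Assumption: WAYLAND_DISPLAY is set on Wayland and unset on X11.
  if [ -n "${WAYLAND_DISPLAY:-}" ]; then
    set -- wl-copy
  else
    set -- xclip xsel   # the order is an assumption
  fi
  for tool in "$@"; do
    if command -v "$tool" >/dev/null 2>&1; then
      echo "$tool"
      return 0
    fi
  done
  return 1   # no matching tool is installed
}
```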

Some terminals block OSC 52 by default. iTerm2 blocks it until you turn on Settings → General → Selection → Applications in terminal may access clipboard; running [`/terminal-setup`](/docs/en/terminal-config) in iTerm2 enables this for you.
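
To test whether your terminal accepts OSC 52, you can send the sequence yourself. This minimal sketch uses a hypothetical function name and assumes the sequence goes straight to the terminal. Inside tmux or GNU screen, it may need extra configuration to get through.

```bash theme={null}
# Hypothetical helper: ask the terminal to put $1 on the clipboard.
# Sequence layout: ESC ] 52 ; c ; <base64 text> BEL, where c means clipboard.
osc52_copy() {
  # tr removes the line breaks that base64 may add to long input.
  encoded=$(printf '%s' "$1" | base64 | tr -d '\n')
  printf '\033]52;c;%s\007' "$encoded"
}
```

Run `osc52_copy hello`, then paste on your local machine. If `hello` doesn't appear, the terminal is probably blocking the sequence.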

For a one-off native selection, the key to use depends on your terminal:

* **Terminal.app**: `Fn`
* **iTerm2**: `Option`
* **VS Code, Cursor, and Devin Desktop**: `Shift`, or `Option` on macOS with the `terminal.integrated.macOptionClickForcesSelection` setting enabled
* **Most other terminals**: `Shift`

Hold that key while you click and drag. Your terminal handles the selection itself instead of passing it to Claude Code, so copy shortcuts like `Cmd+C` work on what you select. Claude Code also shows the correct key in its on-screen hint.

Over SSH or inside tmux, Claude Code can't always detect the terminal you're connecting from, so the hint lists the candidate keys instead.

If you rely on native selection all the time, set `CLAUDE_CODE_DISABLE_MOUSE=1` to opt out of mouse capture while keeping the flicker-free rendering and flat memory:

```bash theme={null}
CLAUDE_CODE_NO_FLICKER=1 CLAUDE_CODE_DISABLE_MOUSE=1 claude
```

With mouse capture disabled, keyboard scrolling with `PgUp`, `PgDn`, `Ctrl+Home`, and `Ctrl+End` still works, and your terminal handles selection natively. You lose click-to-position-cursor, click-to-expand, URL clicking, and wheel scrolling inside Claude Code.

To keep wheel scrolling but turn off click, drag, and hover handling, set `CLAUDE_CODE_DISABLE_MOUSE_CLICKS=1` instead. `CLAUDE_CODE_DISABLE_MOUSE` takes precedence when both variables are set.

With clicks disabled, Claude Code still captures the mouse, so the wheel and touchpad scroll the conversation but left clicks do nothing inside Claude Code. You still need to hold your terminal's key for native click-and-drag selection. Right-click and middle-click paste continue to work on terminals that support them.
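
The precedence between the two variables can be sketched as follows. The function and its output labels are hypothetical, and it assumes each variable is turned on with the value `1`.

```bash theme={null}
# Hypothetical helper: describe which mouse input Claude Code handles.
mouse_mode() {
  # DISABLE_MOUSE is checked first because it wins when both are set.
  if [ "${CLAUDE_CODE_DISABLE_MOUSE:-}" = 1 ]; then
    echo "none"         # the terminal handles selection natively
  elif [ "${CLAUDE_CODE_DISABLE_MOUSE_CLICKS:-}" = 1 ]; then
    echo "wheel only"   # still captured, but click, drag, and hover are off
  else
    echo "full"
  fi
}
```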

## Troubleshooting

### Stale or misplaced text on screen

Fullscreen rendering sends only the cells that changed between frames. Some terminals, most commonly Windows Terminal and other ConPTY-backed hosts, coalesce these positioned writes incorrectly and leave fragments of earlier output on screen until you resize the window.

Set [`CLAUDE_CODE_ALT_SCREEN_FULL_REPAINT=1`](/docs/en/env-vars) to repaint every cell on every frame instead of sending incremental updates.

On Windows PowerShell:

```powershell theme={null}
$env:CLAUDE_CODE_ALT_SCREEN_FULL_REPAINT = "1"
claude
```

On macOS or Linux:

```bash theme={null}
CLAUDE_CODE_ALT_SCREEN_FULL_REPAINT=1 claude
```

On Windows, Claude Code already enables full repaint automatically for background sessions and [agent view](/docs/en/agent-view), so you only need to set the variable for an interactive fullscreen session you launched directly.
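
The difference between incremental updates and a full repaint can be sketched for a single row. This simplification assumes single-width ASCII text and standard ANSI cursor sequences. The function names are hypothetical, and it isn't Claude Code's renderer.

```bash theme={null}
# Hypothetical helpers. Assumes single-width ASCII text without backslashes.

# Incremental: move the cursor to each changed cell and write only that cell.
#   $1 row, $2 previous text, $3 new text
diff_row() {
  awk -v row="$1" -v old="$2" -v new="$3" 'BEGIN {
    n = (length(old) > length(new)) ? length(old) : length(new)
    for (i = 1; i <= n; i++) {
      a = substr(old, i, 1); if (a == "") a = " "
      b = substr(new, i, 1); if (b == "") b = " "   # blank out removed cells
      if (a != b) printf "\033[%d;%dH%s", row, i, b
    }
  }'
}

# Full repaint: move to column 1, erase the row, and write all of it.
#   $1 row, $2 new text
full_row() { printf '\033[%d;1H\033[2K%s' "$1" "$2"; }
```

Changing `cat` to `car` with `diff_row` sends one positioned write. If the terminal mishandles that write, the old character stays on screen, whereas `full_row` overwrites the whole row each time.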

### `Claude Code's fullscreen renderer didn't finish starting last time` appears at startup

If a fullscreen session on this machine crashes before it has started successfully, Claude Code starts your next session in the classic renderer and prints one of two lines. A session has started successfully once it has drawn its first frame and has then either stayed up for 10 seconds or been ended by you with `/exit`, `Ctrl+C`, or `Ctrl+D`. The line you see tells you what Claude Code does after this session:

* After one failed start, you see `Claude Code's fullscreen renderer didn't finish starting last time on this machine`. Claude Code tries fullscreen rendering again in the next session you start
* After two failed starts, you see `Claude Code's fullscreen renderer has repeatedly failed to start on this machine`. Claude Code keeps using the classic renderer until you update Claude Code or run `/tui fullscreen`, and prints nothing in those later sessions

To confirm that a failed start is why you're in the classic renderer, run `/tui` with no argument. While a failed start is the reason, the `Current renderer` line says so.

To keep the classic renderer, run `/tui default`, which saves the `tui` setting without relaunching. To try fullscreen rendering again, run `/tui fullscreen`. If that session doesn't finish starting either, [report the problem](#research-preview).

Before v2.1.236, Claude Code kept starting sessions in fullscreen rendering after a failed start.

#### How Claude Code counts failed starts

* Sessions that count: only sessions that started in fullscreen rendering because your `tui` setting says so, because you accepted the [startup dialog](#fullscreen-by-default), or because Claude Code starts you in fullscreen by default
* `CLAUDE_CODE_NO_FLICKER=1`: if you set it, Claude Code renders that session fullscreen even after a failed start, and doesn't count it
* Count reset: Claude Code counts failed starts per Claude Code version, and a successful fullscreen start resets the count
* Startup dialog: if you accepted the dialog and the relaunched session crashed, Claude Code prints neither line and doesn't show the dialog again on this Claude Code version
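
The counting rules can be sketched as a small state update for one Claude Code version. The function names and labels are hypothetical. The sketch covers only sessions that count, and it leaves out `CLAUDE_CODE_NO_FLICKER=1` sessions and the startup dialog case.

```bash theme={null}
# Hypothetical helper: print the failed-start count after a fullscreen session.
#   $1 current count, $2 outcome (ok or crash)
next_count() {
  if [ "$2" = ok ]; then echo 0       # a successful start resets the count
  else echo "$(($1 + 1))"
  fi
}

# Hypothetical helper: describe what follows a given count.
what_follows() {
  case "$1" in
    0) echo "fullscreen" ;;
    1) echo "classic once, then fullscreen again" ;;
    *) echo "classic until you update or run /tui fullscreen" ;;
  esac
}

what_follows "$(next_count 0 crash)"   # prints classic once, then fullscreen again
```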

## Research preview

Fullscreen rendering is a research preview feature. It has been tested on common terminal emulators, but you may encounter rendering issues on less common terminals or unusual configurations.

If you encounter a problem, run `/feedback` inside Claude Code to report it, or open an issue on the [claude-code GitHub repo](https://github.com/anthropics/claude-code/issues). Include your terminal emulator name and version.

To turn fullscreen rendering off, run `/tui default`, or unset `CLAUDE_CODE_NO_FLICKER` if you enabled it that way. When you switch back with `/tui default`, Claude Code may first show an optional feedback prompt asking what made you switch. Type a reason and press `Enter` to send it, or press `Esc` to skip. The CLI relaunches into the classic renderer either way.

To force the classic renderer regardless of the saved `tui` setting, set `CLAUDE_CODE_DISABLE_ALTERNATE_SCREEN=1`. The classic renderer keeps the conversation in your terminal's native scrollback so `Cmd+f` and tmux copy mode work as usual.

Background sessions opened from [agent view](/docs/en/agent-view) or `claude attach` always use fullscreen rendering. The attaching terminal enters the alternate screen buffer to show the session, and the classic renderer has no scrollback or mouse handling there, so the `tui` setting and `CLAUDE_CODE_DISABLE_ALTERNATE_SCREEN` don't apply to them.