# Glossary
Source: https://code.claude.com/docs/en/glossary

Definitions for Claude Code terminology. Learn what agentic loop, compaction, CLAUDE.md, hooks, subagents, MCP, and other core concepts mean.

This glossary defines Claude Code terminology. Each entry links to the page where the concept is covered in depth. For model-level concepts like tokens, temperature, and RAG, see the [platform glossary](https://platform.claude.com/docs/en/about-claude/glossary). For Claude Desktop terms such as desktop extension, MCPB, and DXT, see the [Claude Help Center](https://support.claude.com/).

## A

### Advisor

A second, typically stronger model that Claude consults at key moments in a task, such as before committing to an approach. The advisor is deprecated and turns off starting in January 2027.

Learn more: [Escalate hard decisions with the advisor tool](/docs/en/advisor)

### AGENTS.md

A markdown file of project instructions you write for AI coding agents. If your repository has one and no [CLAUDE.md](#claude-md), Claude reads it as your project instructions. You can change the **Project instructions** setting in `/config` to have Claude read both files or only `CLAUDE.md`. Reading `AGENTS.md` directly requires Claude Code v2.1.277 or later. In some sessions Claude [can't read `AGENTS.md`](/docs/en/memory#when-agents-md-support-is-unavailable), so [import it from a `CLAUDE.md`](/docs/en/memory#share-one-file-with-other-coding-tools) there instead.
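
The selection rule can be sketched as a small function. This is an illustration, not Claude Code's implementation: the function name and the setting labels `fallback`, `both`, and `claude_only` are hypothetical, and it assumes a session where `AGENTS.md` support is available.

```python
def instruction_files(present: set[str], setting: str = "fallback") -> list[str]:
    """Pick which project instruction files load. Setting labels are hypothetical."""
    if setting == "both":
        wanted = ["CLAUDE.md", "AGENTS.md"]
    elif setting == "claude_only":
        wanted = ["CLAUDE.md"]
    else:
        # Default: AGENTS.md is used only when there is no CLAUDE.md.
        wanted = ["CLAUDE.md"] if "CLAUDE.md" in present else ["AGENTS.md"]
    # Drop any file the repository doesn't actually contain.
    return [name for name in wanted if name in present]


print(instruction_files({"AGENTS.md"}))  # ['AGENTS.md']
```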

Learn more: [AGENTS.md](/docs/en/memory#agents-md)

### Agent teams

Multiple independent Claude Code sessions, called teammates, coordinated by a team lead. Teammates message each other, and you can interact with any of them directly. Agent teams are experimental and disabled by default; see [Enable agent teams](/docs/en/agent-teams#enable-agent-teams).

Learn more: [Run agent teams](/docs/en/agent-teams)

### Agent view

A screen where you start [background sessions](#background-session) and see which ones need your input. Open it with `claude agents`. Agent view is in research preview.

Learn more: [Manage multiple agents with agent view](/docs/en/agent-view)

### Agentic coding

A workflow where the AI reads files, runs commands, and makes changes autonomously while you watch, redirect, or step away. Chat-based assistants, by contrast, only respond with text you must apply yourself. Claude Code is agentic because it has [tools](#tool) that let it act, not just advise.

Learn more: [How Claude Code works](/docs/en/how-claude-code-works)

### Agentic harness

The tools, context management, and execution environment that turn a language model into a capable coding agent. Claude Code is the harness; Claude is the model inside it. The harness supplies file access, shell execution, permission gating, memory loading, and the loop that chains actions together.

Learn more: [How Claude Code works](/docs/en/how-claude-code-works)

### Agentic loop

The cycle Claude works through for every task: gather context, take action, verify results, and repeat until done. Each tool use returns information that informs the next step. You can interrupt the loop at any point to redirect. Most extension points, including [hooks](#hook), [skills](#skill), and [MCP](#mcp-model-context-protocol), plug into specific phases of this loop.
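
A minimal sketch of the loop's shape, with a scripted `decide` function standing in for the model. All names, the two toy tools, and the step limit are hypothetical; the point is that each tool result feeds the next decision.

```python
def agentic_loop(decide, tools, task, max_steps=10):
    """Hypothetical loop: decide, act, record the result, repeat."""
    context = [task]
    for _ in range(max_steps):
        step = decide(context)
        if step is None:  # the decider considers the task done
            return context
        name, arg = step
        context.append(tools[name](arg))  # the result informs the next step
    raise RuntimeError("step limit reached")


files = {"greet.txt": "helo"}


def write(text):
    files["greet.txt"] = text
    return "written"


def decide(context):
    """Scripted stand-in for the model."""
    last = context[-1]
    if last == "hello":
        return None  # verified: the file now reads correctly
    if last == "helo":
        return ("write", "hello")  # take action
    return ("read", "")  # gather context, or verify after a write


tools = {"read": lambda _: files["greet.txt"], "write": write}
trace = agentic_loop(decide, tools, "fix the typo")
print(trace)  # ['fix the typo', 'helo', 'written', 'hello']
```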

Learn more: [How Claude Code works](/docs/en/how-claude-code-works#the-agentic-loop)

### Artifact

A live, interactive web page Claude Code publishes from your session to a private URL on claude.ai, so you can see output visually or share it instead of reading terminal text. The page updates in place when the session republishes. Artifacts you create from Claude Code appear in the same gallery as artifacts created in claude.ai conversations. Sharing options depend on your plan: see [Share an artifact](/docs/en/artifacts#share-an-artifact).

Learn more: [Share session output as artifacts](/docs/en/artifacts)

### Auto memory

Notes Claude writes for itself based on your corrections and preferences, usually stored per git repository under `~/.claude/projects/` and shared across worktrees. Auto memory is the Claude-written counterpart to [CLAUDE.md](#claude-md), which you write.

Learn more: [Auto memory](/docs/en/memory#auto-memory)

### Auto mode

A [permission mode](#permission-mode) where a classifier model reviews actions in your place, so Claude Code runs most of them without asking you. Claude Code still asks before any action that matches one of your explicit ask rules. The classifier looks for scope escalation, untrusted infrastructure, and [prompt injection](#prompt-injection), and blocks the actions it judges risky.

* **Claude Code v2.1.283 or later**: auto mode is the [built-in starting permission mode](/docs/en/permission-modes#which-mode-a-session-starts-in) for interactive terminal and VS Code sessions
* **Earlier versions**: auto mode is the built-in starting permission mode only on Pro, Max, Ultra, and Team plans

Learn more: [Eliminate prompts with auto mode](/docs/en/permission-modes#eliminate-prompts-with-auto-mode)

## B

### Background session

A [session](#session) that keeps running without a terminal attached, so you can leave it and come back. Start one with `claude --bg`, or send your current session to the background with `/background`.

Learn more: [Manage multiple agents with agent view](/docs/en/agent-view)

### Bare mode

A startup mode, enabled with `--bare`, in which Claude Code starts without your hooks, skills, custom commands, subagents, MCP servers, auto memory, or CLAUDE.md. The exception is skills in a directory you pass with `--add-dir`, which still load. Recommended for CI and scripted calls.

Learn more: [Start faster with bare mode](/docs/en/headless#start-faster-with-bare-mode)

### Bundled skills

Prompt-based playbooks included with Claude Code, such as `/batch`, `/code-review`, `/debug`, and `/loop`. Unlike built-in commands, which execute fixed logic, bundled skills give Claude a detailed prompt and let it orchestrate the work, so they can spawn agents, read files, and adapt to your codebase.

Learn more: [Bundled skills](/docs/en/skills#bundled-skills)

## C

### Channel

An [MCP server](#mcp-model-context-protocol) that pushes events into your running session so Claude can react to things that happen while you're away from the terminal. Channels can be two-way: Claude reads an inbound event and replies back through the same channel. Telegram, Discord, and iMessage are included in the research preview.

Learn more: [Channels](/docs/en/channels)

### Checkpoint

A restore point created each time you send a prompt that starts a turn. Claude Code snapshots the files Claude edits so you can restore them. Press `Esc` twice or run `/rewind` to restore code, conversation, or both to an earlier point, or to summarize part of the conversation from a selected message.

Checkpoints are saved with the conversation, so a resumed session can still `/rewind` to them. Rewinding doesn't undo a Bash command's changes to a file unless Claude had already used its file editing tools on that file in your conversation.
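
One way to model the Bash caveat is to snapshot only files that the editing tools have touched. This in-memory sketch is a hypothetical model, not how Claude Code stores checkpoints; the class and method names are invented, and it assumes every file already exists.

```python
class Workspace:
    """Hypothetical model: only files touched by edit() are snapshotted."""

    def __init__(self, files):
        self.files = dict(files)
        self.tracked = set()
        self.checkpoints = []

    def prompt(self):
        # Each new turn records the current content of tracked files.
        self.checkpoints.append({p: self.files[p] for p in self.tracked})

    def edit(self, path, text):
        if path not in self.tracked:
            self.tracked.add(path)
            # Give earlier checkpoints the pre-edit content to restore.
            for snapshot in self.checkpoints:
                snapshot[path] = self.files[path]
        self.files[path] = text

    def bash(self, path, text):
        self.files[path] = text  # changes the file without tracking it

    def rewind(self, index):
        self.files.update(self.checkpoints[index])


ws = Workspace({"a.py": "v1", "b.py": "v1"})
ws.prompt()
ws.edit("a.py", "v2")
ws.bash("a.py", "v3")  # tracked, so rewinding undoes this
ws.bash("b.py", "v2")  # never edited, so this change stays
ws.rewind(0)
print(ws.files)  # {'a.py': 'v1', 'b.py': 'v2'}
```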

Learn more: [Checkpointing](/docs/en/checkpointing)

### `.claude` directory

The directory where Claude Code reads project-scoped configuration: settings, hooks, skills, subagents, and rules. A project has `.claude/` at its root; your user-level defaults are at `~/.claude/`.

Learn more: [The `.claude` directory](/docs/en/claude-directory)

### CLAUDE.md

A markdown file of persistent instructions you write for Claude, loaded at the start of every session as a user message after the system prompt. Put project conventions, architecture notes, and "always do X" rules here. Project-root CLAUDE.md survives [compaction](#compaction) and is re-read fresh from disk afterward.

You can place CLAUDE.md at project scope in `./CLAUDE.md` or `./.claude/CLAUDE.md`, at user scope in `~/.claude/CLAUDE.md`, or as [managed policy](#managed-settings) for your organization. All discovered files are concatenated into context rather than overriding each other, ordered from broadest scope to most specific. Claude Code can also load a project's [AGENTS.md](#agents-md) files in place of CLAUDE.md.
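
A sketch of concatenation versus override, assuming managed policy is the broadest scope, then user, then project. The scope labels, function name, and blank-line separator are hypothetical.

```python
# Assumed order, broadest to most specific.
SCOPES = ["managed", "user", "project"]


def combine_claude_md(found: dict[str, str]) -> str:
    """Join every discovered file; no scope replaces another."""
    return "\n\n".join(found[scope] for scope in SCOPES if scope in found)


combined = combine_claude_md(
    {"project": "Run tests before commit.", "user": "Prefer short answers."}
)
print(combined)
```

Both sets of instructions end up in context, with the project file last.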

Learn more: [CLAUDE.md files](/docs/en/memory#claude-md-files)

### Claude Ship

A set of agents that help get your team's GitHub pull requests ready to merge: [Code Review](/docs/en/code-review), [PR Steward](/docs/en/pr-steward), and [Claude Approvals](/docs/en/approvals).

Learn more: [Claude Ship](/docs/en/claude-ship)

### Cloud session

A Claude Code session that keeps running after you close your laptop, because it runs on cloud infrastructure instead of your machine. That infrastructure is Anthropic-managed by default, or a [self-hosted environment](/docs/en/self-hosted-environments) your organization operates. You start one from claude.ai/code, the Claude mobile app, the Desktop app with **Cloud** selected, `claude --cloud`, or a [cloud scheduled task](/docs/en/routines).

A session in your terminal, IDE, or the Desktop app with **Local** selected is a local session; to reach a local session from another device, use [Remote Control](#remote-control).

Learn more: [Use Claude Code in the cloud](/docs/en/claude-code-on-the-web)

### Code Mode

An experimental feature that lets Claude make several [tool](#tool) calls in one step. Claude writes JavaScript that makes the calls, and Claude Code runs it in your session.

Learn more: [Run tool calls from code with Code Mode](/docs/en/code-mode)

### Command

A reusable instruction you invoke by typing `/name` in the prompt. Built-in commands such as `/clear`, `/model`, and `/compact` control the session. You can define your own commands as files in `.claude/commands/`, or install them from a [plugin](#plugin). [Skills](#skill) are the recommended way to package multi-step commands.

Two other uses of the word are unrelated: `claude` CLI subcommands such as `claude mcp add`, listed in the [CLI reference](/docs/en/cli-reference#cli-commands), and the `command` field of a stdio [MCP server](#mcp-server) entry, which specifies the executable Claude Code launches to start the server.

Learn more: [Commands](/docs/en/commands) · [Skills](/docs/en/skills)

### Compaction

Automatic summarization of your conversation when it approaches the [auto-compact window](/docs/en/model-config#context-window-and-auto-compaction). Project-root CLAUDE.md and auto memory survive compaction, but instructions given only in conversation may not. Run `/compact` to trigger manually, optionally with a focus like `/compact focus on the API changes`.
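
A rough sketch of why file-backed instructions survive while conversational ones may not. The names, the word count used as a stand-in for tokens, and the placeholder summarizer are all assumptions for illustration.

```python
def build_context(history, load_persistent, summarize, limit):
    """Hypothetical: collapse history at the limit, then reload persistent files."""
    used = sum(len(message.split()) for message in history)  # crude token proxy
    if used >= limit:
        history = [summarize(history)]  # details survive only if summarized
    return load_persistent() + history  # persistent files are read again


context = build_context(
    history=["use tabs here", "read three large files today"],
    load_persistent=lambda: ["Run tests before commit."],
    summarize=lambda messages: f"summary of {len(messages)} messages",
    limit=8,
)
print(context)  # ['Run tests before commit.', 'summary of 2 messages']
```

In this run, the conversational instruction `use tabs here` is gone because the summary didn't keep it.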

Learn more: [What survives compaction](/docs/en/context-window#what-survives-compaction) · [When context fills up](/docs/en/how-claude-code-works#when-context-fills-up) · [When Claude Code compacts a conversation you leave idle](/docs/en/settings-reference#idlecompaction)

### Connector

An [MCP server](#mcp-server) added to your claude.ai account rather than configured in Claude Code. When you sign in to Claude Code with that account, your connectors appear in `/mcp` alongside the servers you added locally. Organizations can also provision connectors and set per-tool controls on them.

Learn more: [Use MCP servers from claude.ai](/docs/en/mcp#use-mcp-servers-from-claude-ai)

### Context window

The working memory for a session, holding conversation history, file contents, command outputs, CLAUDE.md, auto memory, loaded skills, and system instructions. As you work, context fills up until [compaction](#compaction) summarizes it. Run `/context` to see what's using space. For the underlying model concept, see the [platform glossary](https://platform.claude.com/docs/en/about-claude/glossary#context-window).

Learn more: [Explore the context window](/docs/en/context-window)

## D

### Dispatch

A retired feature that started Claude Code sessions in the Desktop app from tasks you sent from your phone.

Learn more: [Sessions from Dispatch](/docs/en/desktop#sessions-from-dispatch)

### Dynamic workflow

A script that runs many [subagents](#subagent) at once, for work such as a codebase-wide audit or a large migration. Claude writes the script for the task you describe, and it runs in the background while you keep working.

Learn more: [Dynamic workflows](/docs/en/workflows)

## E

### Effort level

A setting that controls adaptive reasoning, which lets the model decide whether and how much to think on each step. Higher effort means more thinking tokens and deeper reasoning; lower effort is faster and cheaper. Effort is supported on Fable models, on Opus 4.6 and later, on Sonnet 4.6 and later, and on Haiku 5.5.

Learn more: [Adjust effort level](/docs/en/model-config#adjust-effort-level)

### Extended thinking

Step-by-step reasoning the model performs before responding. You can adjust it with the [effort level](#effort-level), or cap thinking tokens with `MAX_THINKING_TOKENS` on models with a fixed thinking budget.

Learn more: [Use extended thinking](/docs/en/model-config#extended-thinking)

## F

### Fork

A copy of the conversation so far that takes on separate work. A fork can run as a [subagent](#subagent) that returns its result to your conversation, or as a separate [session](#session).

Learn more: [Fork the current conversation](/docs/en/sub-agents#fork-the-current-conversation) · [Send or copy a session to the background](/docs/en/agent-view#from-inside-a-session)

### Frontmatter

A block of YAML settings at the very top of a Markdown file, between an opening `---` line and a closing `---` line. Skills, subagents, output styles, and rules each read their configuration from frontmatter, such as a skill's `description` or a subagent's `tools`, and treat everything after the closing `---` as the instructions. The opening `---` must be the file's first line. Each file type accepts its own set of fields.
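
A minimal sketch of the split between settings and instructions. The function name and sample file are hypothetical, and the YAML is returned as raw text rather than parsed.

```python
def split_frontmatter(text: str) -> tuple[str, str]:
    """Return (raw YAML, instructions). Hypothetical helper."""
    lines = text.splitlines()
    if not lines or lines[0] != "---":
        return "", text  # the opening marker must be the first line
    end = lines.index("---", 1)  # first closing marker after line one
    return "\n".join(lines[1:end]), "\n".join(lines[end + 1:])


sample = "---\ndescription: Deploy the app\n---\nRun the release checklist."
settings, instructions = split_frontmatter(sample)
print(settings)      # description: Deploy the app
print(instructions)  # Run the release checklist.
```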

Learn more: [Skill frontmatter](/docs/en/skills#frontmatter-reference) · [Subagent frontmatter](/docs/en/sub-agents#supported-frontmatter-fields) · [Output style frontmatter](/docs/en/output-styles#frontmatter) · [Rule frontmatter](/docs/en/memory#rules-frontmatter-reference)

## H

### Hook

A user-defined handler that executes automatically at a specific point in Claude Code's lifecycle, such as before a tool runs, after a file edit, or at session start. A handler can be a shell command, HTTP endpoint, MCP tool, LLM prompt, or subagent. Hooks are deterministic: they fire at fixed lifecycle points rather than at the model's discretion.

A hook configuration has three levels:

* **Hook event**: the lifecycle point
* **Matcher**: the filter that decides which occurrences of the event fire the hook
* **Hook handler**: what runs
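
The three levels nest roughly as in this sketch, which builds a settings fragment and prints it as JSON. The event name `PostToolUse`, the matcher syntax, and the key names are assumptions to check against the hooks reference; `./scripts/format.sh` is a hypothetical script.

```python
import json

# Key names and the event name are assumptions; verify them in the hooks reference.
settings = {
    "hooks": {
        "PostToolUse": [  # hook event: after a tool runs
            {
                "matcher": "Edit|Write",  # matcher: only file-editing tools
                "hooks": [
                    # hook handler: a hypothetical shell script
                    {"type": "command", "command": "./scripts/format.sh"}
                ],
            }
        ]
    }
}

print(json.dumps(settings, indent=2))
```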

Learn more: [Get started with hooks](/docs/en/hooks-guide) · [Hooks reference](/docs/en/hooks)

## M

### Managed settings

Settings enforced org-wide by IT or DevOps, delivered from Anthropic's servers through the admin console or deployed to devices at an OS-level path outside `~/.claude`. User and project settings cannot override managed settings. Server-managed delivery applies on [eligible configurations](/docs/en/server-managed-settings#platform-availability); see [Security considerations](/docs/en/server-managed-settings#security-considerations). Use managed settings for security policies, compliance requirements, or standardized tooling across a fleet.

Learn more: [Server-managed settings](/docs/en/server-managed-settings) · [Settings files](/docs/en/settings#where-settings-live)

### MCP (Model Context Protocol)

An open standard for connecting AI tools to external data sources and services. MCP servers give Claude new tools for Slack, Jira, databases, browsers, and hundreds of other integrations. For the protocol itself, see the [platform glossary](https://platform.claude.com/docs/en/about-claude/glossary#mcp-model-context-protocol).

Learn more: [Model Context Protocol](/docs/en/mcp)

### MCP server

A program that gives Claude tools, prompts, or resources over [MCP](#mcp-model-context-protocol). You add servers with `claude mcp add`, in `.mcp.json`, through a [plugin](#plugin), or as a claude.ai [connector](#connector). A local stdio server runs as a process Claude Code starts from the `command` and `args` fields of its configuration, which have nothing to do with the [commands](#command) you type at the prompt.
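
A sketch of how `command` and `args` combine into the process to launch. The top-level `mcpServers` key is an assumption to confirm in the MCP page, and the server name and script path are hypothetical.

```python
import json

# Assumed .mcp.json shape; "notes" and its script path are hypothetical.
mcp_json = """
{
  "mcpServers": {
    "notes": {"command": "python", "args": ["servers/notes.py", "--readonly"]}
  }
}
"""

server = json.loads(mcp_json)["mcpServers"]["notes"]
# The executable comes first, followed by its arguments.
argv = [server["command"], *server.get("args", [])]
print(argv)  # ['python', 'servers/notes.py', '--readonly']
```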

Learn more: [Model Context Protocol](/docs/en/mcp)

### MCP Tool Search

A context-saving mechanism that defers MCP tool schemas until needed. Only tool names and server instructions load at startup; Claude fetches the full schema on demand when it decides to use a specific tool. This keeps idle MCP servers from consuming much context.
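
The idea resembles lazy loading. In this sketch the class, tool names, and schema contents are hypothetical.

```python
class ToolIndex:
    """Hypothetical index: names load up front, schemas load on demand."""

    def __init__(self, names, fetch_schema):
        self.names = list(names)  # cheap, available at startup
        self._fetch_schema = fetch_schema

    def schema(self, name):
        if name not in self.names:
            raise KeyError(name)
        return self._fetch_schema(name)  # fetch on demand


index = ToolIndex(
    ["search_issues", "post_message"],
    lambda name: {"name": name, "type": "object"},
)
print(index.schema("search_issues"))  # {'name': 'search_issues', 'type': 'object'}
```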

Learn more: [Scale with MCP Tool Search](/docs/en/mcp#scale-with-mcp-tool-search)

### Mod

A [plugin](#plugin) that changes how Claude Code looks and behaves, such as by adding a pane beside the conversation. A mod is made of JavaScript or TypeScript event handlers.

Learn more: [Mods overview](/docs/en/plugins/mods/overview)

## N

### Non-interactive mode

A mode, invoked with `-p` or `--print`, that runs a single prompt and exits without opening the interactive interface. Used for CI, scripts, and piping. The run is still saved as a resumable session unless you pass `--no-session-persistence`. The [Agent SDK](/docs/en/agent-sdk/overview) is the Python and TypeScript equivalent. Formerly called headless mode.
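
A sketch of calling this mode from a script, using only flags named in this glossary. The helper names are hypothetical, and `run_once` assumes `claude` is on your `PATH` and already authenticated.

```python
import subprocess


def build_argv(prompt: str, persist: bool = True) -> list[str]:
    """Hypothetical helper that assembles a non-interactive invocation."""
    argv = ["claude", "-p", prompt]
    if not persist:
        argv.append("--no-session-persistence")  # don't save a resumable session
    return argv


def run_once(prompt: str) -> str:
    """Run one prompt and return stdout; raises if claude exits non-zero."""
    result = subprocess.run(
        build_argv(prompt, persist=False), capture_output=True, text=True, check=True
    )
    return result.stdout


print(build_argv("summarize README.md", persist=False))
```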

Learn more: [Run Claude Code programmatically](/docs/en/headless)

## O

### Output style

A configuration that sets response behavior, tone, or format by changing the instructions Claude Code gives Claude. Unlike [CLAUDE.md](#claude-md), which adds project context alongside Claude Code's default instructions, a custom output style adds its own instructions and can leave out the default software engineering instructions.

Learn more: [Output styles](/docs/en/output-styles)

## P

### Permission mode

The baseline approval behavior for the session. Cycle with `Shift+Tab` in the CLI or use the mode selector in VS Code, Desktop, and claude.ai. Available modes are `default`, `acceptEdits`, `plan`, `auto`, `dontAsk`, and `bypassPermissions`.

The `default` mode is labeled Manual in the CLI, in the VS Code and JetBrains extensions, and in the desktop app, and Claude Code accepts `manual` as an alias for the value.

Learn more: [Choose a permission mode](/docs/en/permission-modes)

### Permission rule

A settings entry that allows, asks about, or denies a tool invocation based on the tool name and argument pattern. Rules are evaluated in deny, ask, allow order, and the first match wins. Permission rules are fine-grained controls layered on top of the broader [permission mode](#permission-mode).
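
A minimal sketch of the evaluation order. It swaps in Python's `fnmatch` globs and `(tool, pattern)` tuples for Claude Code's real rule syntax, so treat the rule format and function name as hypothetical.

```python
from fnmatch import fnmatchcase


def evaluate(rules, tool, argument):
    """Return the first matching decision, or None if no rule matches."""
    for decision in ("deny", "ask", "allow"):  # fixed evaluation order
        for rule_tool, pattern in rules.get(decision, []):
            if rule_tool == tool and fnmatchcase(argument, pattern):
                return decision
    return None  # assumption: the permission mode decides from here


# Hypothetical rule format: (tool name, glob over the argument).
rules = {"deny": [("Bash", "git push*")], "allow": [("Bash", "git *")]}
print(evaluate(rules, "Bash", "git push origin main"))  # deny
print(evaluate(rules, "Bash", "git status"))  # allow
```

The push command matches both rules, but deny is checked first, so the broader allow rule never applies.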

Learn more: [Configure permissions](/docs/en/permissions)

### Plan mode

A [permission mode](#permission-mode) where Claude researches and proposes changes. Claude reads, searches, and runs exploration commands, then presents a plan for approval before starting the work.

Learn more: [Analyze before you edit with plan mode](/docs/en/permission-modes#analyze-before-you-edit-with-plan-mode)

### Plugin

A bundle of skills, hooks, subagents, and MCP servers packaged as a single installable unit. Plugin skills are namespaced as `plugin-name:skill-name` so multiple plugins can coexist without name collisions. Distribute plugins across teams via a [marketplace](#plugin-marketplace).

Learn more: [Plugins](/docs/en/plugins/overview)

### Plugin marketplace

A catalog that lists [plugins](#plugin) and where to fetch each one. You add a marketplace once, then install plugins from it by name.

Learn more: [Get plugins from a marketplace](/docs/en/plugins/overview#get-plugins-from-a-marketplace)

### Projects

A feature where Claude coordinates a stream of related work from one ongoing conversation. Claude runs each task in a separate [session](#session) called a thread. Projects are in public beta.

Learn more: [Let Claude coordinate ongoing work with Projects](/docs/en/claude-projects)

### Prompt injection

Hostile instructions embedded in a file, web page, or tool result that attempt to redirect Claude toward actions you didn't ask for. Claude Code's defenses include the permission system and trust verification. In [auto mode](#auto-mode), a server-side probe scans tool results for suspicious content, and a classifier reviews actions.

Learn more: [Protect against prompt injection](/docs/en/security#protect-against-prompt-injection)

## R

### Remote Control

A way to continue a local Claude Code session from your phone or browser via claude.ai. Your code execution and files stay on your machine; the interface is remote. Different from a [cloud session](/docs/en/claude-code-on-the-web), which runs in a cloud sandbox.

Learn more: [Remote Control](/docs/en/remote-control)

### Rules

Modular instruction files in `.claude/rules/` that load alongside CLAUDE.md. A rule can be path-scoped with YAML `paths:` frontmatter so it only loads [on demand](/docs/en/memory#path-specific-rules) for matching files, keeping context lean.
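
A sketch of path scoping, assuming each rule's `paths:` value is already parsed into a list. The rule file names and function are hypothetical, and `fnmatch` stands in for Claude Code's glob matching, which may differ (for example, `fnmatch` lets `*` match `/`).

```python
from fnmatch import fnmatchcase

# Hypothetical rules: file name mapped to its parsed `paths:` list.
rules = {
    "style.md": [],  # no paths: always loads
    "api.md": ["src/api/*.py"],  # path-scoped: loads on demand
}


def active_rules(rules, path):
    """Return rules that are unscoped or whose patterns match the path."""
    return [
        name
        for name, patterns in rules.items()
        if not patterns or any(fnmatchcase(path, p) for p in patterns)
    ]


print(active_rules(rules, "src/api/users.py"))  # ['style.md', 'api.md']
print(active_rules(rules, "README.md"))  # ['style.md']
```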

Learn more: [Organize rules with `.claude/rules/`](/docs/en/memory#organize-rules-with-claude/rules/)

## S

### Sandboxing

OS-level filesystem and network isolation for the Bash tool. Sandboxing is a separate layer from [permission rules](#permission-rule).

Learn more: [Sandboxing](/docs/en/sandboxing)

### Scheduled task

A prompt that runs automatically, such as on a recurring interval or once at a set time. Scheduled tasks differ in where they run:

* **[Cloud scheduled task](/docs/en/routines)**: runs as a [cloud session](#cloud-session)
* **[Desktop scheduled task](/docs/en/desktop-scheduled-tasks)**: runs on your machine through the Desktop app
* **[Session-scoped scheduled task](/docs/en/scheduled-tasks)**: runs inside an open session, for example with `/loop`

Learn more: [Compare scheduling options](/docs/en/scheduled-tasks#compare-scheduling-options)

### Session

A conversation tied to your current directory, with its own independent [context window](#context-window). Sessions can be resumed with `claude -c`, forked with `--fork-session` to preserve history under a new session ID, or run in parallel across terminals. Running `/clear` starts a new session; the previous one stays stored and is available via `/resume`. Each session's transcript is stored under `~/.claude/projects/`.

Learn more: [Work with sessions](/docs/en/how-claude-code-works#work-with-sessions)

### Settings layers

The hierarchy Claude Code reads configuration from. From highest to lowest precedence, the layers are [managed policy](#managed-settings), settings you pass with the `--settings` flag, local settings at `.claude/settings.local.json`, project settings at `.claude/settings.json`, and user settings at `~/.claude/settings.json`. Most lists, such as `permissions.allow`, [merge across files](/docs/en/settings#lists-merge-instead-of-overriding). See [Settings precedence](/docs/en/settings#settings-precedence).
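
A sketch of how precedence and list merging interact. The `merge` function, the `model` key and its values, and the sample rules are illustrative.

```python
from functools import reduce


def merge(low, high):
    """Hypothetical merge: higher layer wins, except lists such as permissions.allow are combined."""
    if isinstance(low, dict) and isinstance(high, dict):
        merged = dict(low)
        for key, value in high.items():
            merged[key] = merge(low[key], value) if key in low else value
        return merged
    if isinstance(low, list) and isinstance(high, list):
        return low + high
    return high  # single values: higher precedence overrides


user = {"model": "model-a", "permissions": {"allow": ["Read"]}}
project = {"model": "model-b", "permissions": {"allow": ["Edit"]}}
local, cli, managed = {}, {}, {}

# Apply layers from lowest to highest precedence.
effective = reduce(merge, [user, project, local, cli, managed])
print(effective)  # {'model': 'model-b', 'permissions': {'allow': ['Read', 'Edit']}}
```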

Learn more: [Settings files](/docs/en/settings#where-settings-live)

### Skill

A `SKILL.md` file containing instructions, knowledge, or a workflow that Claude adds to its toolkit. Claude loads a skill automatically when relevant, or you invoke it directly with `/skill-name`. Skills follow the Agent Skills open standard; Claude Code extends it with invocation control and subagent execution.

Skills are the recommended successor to custom commands. A file at `.claude/commands/deploy.md` and one at `.claude/skills/deploy/SKILL.md` both create `/deploy` and work the same way; existing command files continue to work.
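
A small sketch of how both layouts map to the same name. The helper is hypothetical and considers only the path, ignoring frontmatter and plugin namespacing.

```python
from pathlib import PurePosixPath


def command_name(path: str) -> str:
    """Hypothetical: skills use the directory name, commands use the file stem."""
    p = PurePosixPath(path)
    return "/" + (p.parent.name if p.name == "SKILL.md" else p.stem)


print(command_name(".claude/commands/deploy.md"))  # /deploy
print(command_name(".claude/skills/deploy/SKILL.md"))  # /deploy
```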

Learn more: [Extend Claude with skills](/docs/en/skills)

### Subagent

A specialized AI assistant that runs in its own context window with a custom system prompt, specific tool access, and your permission rules. It works on a delegated task and returns a summary to the main conversation. Use subagents to keep large explorations out of your primary context or to run research in parallel. A subagent stays inside the session that spawned it. To pass findings between separate sessions, use [cross-session messaging](/docs/en/cross-session-messaging).

Built-in subagents include Explore, Plan, and general-purpose.

Learn more: [Create custom subagents](/docs/en/sub-agents)

### Surface

Any place you access Claude Code: the CLI, VS Code, JetBrains, Desktop, or claude.ai. All surfaces share the same engine. Sessions on your machine read your local CLAUDE.md, settings, and skills; [cloud sessions](/docs/en/cloud-environments#what-carries-over-from-your-setup) start from a fresh clone of your repository and don't read `~/.claude/` on your machine. Slack and the Chrome extension are integrations that connect to a surface rather than surfaces themselves.

Learn more: [Platforms and integrations](/docs/en/platforms)

### System prompt

The instructions Claude reads ahead of your conversation on every request, covering how Claude uses tools, behaves safely, and formats its responses. You can add to the system prompt with `--append-system-prompt` or replace it with `--system-prompt`. The system prompt is the first layer of the [prompt cache](/docs/en/prompt-caching#how-the-cache-is-organized).

Your [CLAUDE.md](#claude-md) files and the instructions of your [output style](#output-style) aren't part of the system prompt. Claude Code delivers them in the conversation as [system reminders](#system-reminder).

Learn more: [System prompt flags](/docs/en/cli-reference#system-prompt-flags)

### System reminder

A message that Claude Code, as the [harness](#agentic-harness), adds to the conversation to give Claude context. You don't send system reminders yourself. Claude Code inserts them as a session runs, for example when the session starts or when a hook returns text. Claude reads them alongside your messages. The following all reach Claude as system reminders:

* Your [CLAUDE.md](#claude-md) files
* The instructions of your [output style](#output-style)
* Text a [hook](#hook) returns as `additionalContext`
* The list of available [skills](#skill)
* A note that a file Claude edited earlier has since changed on disk
* The commit and pull request attribution lines

In a logged API request, a system reminder appears wrapped in `<system-reminder>` tags inside a user message, or on some models as a separate message with the `system` role.
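
If you inspect logged requests, a sketch like this can pull out the tagged form. The message text and function name are hypothetical, and it doesn't cover the separate `system` role form.

```python
import re


def find_reminders(text: str) -> list[str]:
    """Return the contents of each <system-reminder> block in a message."""
    pattern = r"<system-reminder>(.*?)</system-reminder>"
    return [match.strip() for match in re.findall(pattern, text, flags=re.DOTALL)]


# Hypothetical logged user message.
logged = "<system-reminder>\nRun tests before commit.\n</system-reminder>\nFix the bug."
print(find_reminders(logged))  # ['Run tests before commit.']
```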

Learn more: [Context Claude Code adds outside the system prompt](/docs/en/agent-sdk/modifying-system-prompts#context-claude-code-adds-outside-the-system-prompt)

## T

### Teleport

A command, `/teleport`, that pulls a cloud Claude Code session into your local terminal. The reverse direction is `claude --cloud`, which sends a local task to run in the cloud.

Learn more: [Continue a cloud session in your terminal](/docs/en/claude-code-on-the-web#from-cloud-to-terminal)

### Tool

An action Claude can take, such as reading a file, editing code, running a shell command, searching the web, or spawning a subagent. Tools are what make Claude Code agentic. Without them, Claude can only respond with text. Each tool use returns a result that informs Claude's next decision in the [agentic loop](#agentic-loop).

Learn more: [Tools available to Claude](/docs/en/tools-reference)

### Transcript

The stored record of a [session](#session). The conversation is what you and Claude exchange; the transcript is that conversation kept as a file, by default at `~/.claude/projects/<project>/<session-id>.jsonl`. Claude Code reads the file back when you resume, which is how a conversation continues after the session ends. For the on-screen view of the same conversation, see the [transcript viewer](/docs/en/interactive-mode#transcript-viewer).
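
A sketch of locating and reading a transcript, relying only on the default path and the JSONL convention of one JSON value per line. The helper names are hypothetical, and the sample records are placeholders, not the real record format.

```python
import json
from pathlib import Path


def transcript_path(home: Path, project: str, session_id: str) -> Path:
    """Build the default transcript location under the given home directory."""
    return home / ".claude" / "projects" / project / f"{session_id}.jsonl"


def parse_transcript(lines):
    """Parse one JSON value per non-blank line."""
    return [json.loads(line) for line in lines if line.strip()]


# Placeholder records, not the real record format.
records = parse_transcript(['{"placeholder": 1}\n', "\n", '{"placeholder": 2}\n'])
print(len(records))  # 2
```

An open file handle also works as the `lines` argument, since iterating over it yields one line at a time.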

Learn more: [Where transcripts are stored](/docs/en/sessions#where-transcripts-are-stored)

### Turn

One complete response from Claude within a [session](#session). A turn begins when you send a message and ends when Claude finishes responding, with any number of [tool](#tool) calls in between. [Stop hooks](#hook) fire at the end of each turn. A session consists of many turns, and the [agentic loop](#agentic-loop) describes what happens inside one.

Learn more: [How Claude Code works](/docs/en/how-claude-code-works#the-agentic-loop)

## U

### Ultracode

A setting that has Claude plan a [dynamic workflow](#dynamic-workflow) for each substantive task in the session. Turn it on with `/effort ultracode`. Requests use more tokens while it's on.

Learn more: [Let Claude decide with ultracode](/docs/en/workflows#let-claude-decide-with-ultracode) · [Ask for a workflow in your prompt](/docs/en/workflows#ask-for-a-workflow-in-your-prompt)

## V

### Verification loop

How a session confirms the work is actually done instead of accepting a result that only looks plausible. You give Claude a check it can run, such as a test suite, a build, or a screenshot comparison, and Claude iterates until the check passes rather than stopping after one attempt. A verification loop is the prerequisite for [`/goal`](/docs/en/goal), unattended runs, and [dynamic workflows](/docs/en/workflows): without one, the agent alone decides when it is finished.
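
A minimal sketch of the pattern, with a scripted sequence of answers standing in for Claude and a simple comparison standing in for a test suite. The function name and attempt limit are hypothetical.

```python
def iterate_until_passing(attempt, check, max_attempts=5):
    """Hypothetical loop: the check, not the attempt, decides when to stop."""
    feedback = ""
    for count in range(1, max_attempts + 1):
        result = attempt(feedback)  # the next try sees the last failure message
        passed, feedback = check(result)
        if passed:
            return result, count
    raise RuntimeError(f"still failing: {feedback}")


answers = iter([5, 3, 4])  # scripted stand-in for successive attempts
outcome = iterate_until_passing(
    attempt=lambda feedback: next(answers),
    check=lambda value: (value == 4, f"expected 4, got {value}"),
)
print(outcome)  # (4, 3)
```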

Learn more: [Give Claude a check to run](/docs/en/best-practices#give-claude-a-check-to-run)

## W

### Workspace trust

The approval you give a directory in the [workspace trust dialog](/docs/en/security#additional-safeguards). Until you trust a directory, Claude Code holds back some of the content its repository supplies, such as project allow rules and marketplaces from `.claude/settings.json`. To see what Claude Code holds back, and what a `-p` session runs without the dialog, read [What runs before you trust a folder](/docs/en/permissions#what-runs-before-you-trust-a-folder).

Learn more: [Project allow rules and workspace trust](/docs/en/permissions#project-allow-rules-and-workspace-trust)

### Worktree isolation

An isolation mode that runs Claude in a separate git worktree under `.claude/worktrees/`, enabled with the `-w` flag or `isolation: worktree` in subagent config. Changes stay on a separate branch in a separate directory, so parallel agents each edit their own copy of the files.
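
In plain git terms, the effect is roughly one `git worktree add` per agent. This sketch only builds the commands; the helper, agent names, and branch naming are hypothetical and may not match what Claude Code uses.

```python
def worktree_command(name: str) -> list[str]:
    """Build a git command that creates a new branch in its own directory."""
    branch = f"agent-{name}"  # hypothetical branch naming
    return ["git", "worktree", "add", "-b", branch, f".claude/worktrees/{name}"]


# Each parallel agent gets a distinct branch and directory.
commands = [worktree_command(name) for name in ("auth", "billing")]
for command in commands:
    print(" ".join(command))
```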

Learn more: [Run parallel sessions with git worktrees](/docs/en/worktrees)

***

## Deprecated and renamed terms

These terms appear in older docs, blog posts, and community content. Use the current name when searching this site.

| Old term | Now called | Notes |
| - | - | - |
| Headless mode | [Non-interactive mode](#non-interactive-mode) | Same `-p` flag, same behavior |
| Web session; "Claude Code on the web" as the name for any cloud session | [Cloud session](#cloud-session) | "Claude Code on the web" now names only the browser surface at claude.ai/code |
| Custom commands | [Skills](#skill) | `.claude/commands/` files still work |
| Slash commands | [Commands](#command) | "Slash" dropped from product copy |
| Routines | [Cloud scheduled tasks](/docs/en/routines) | `/routines` is an alias for `/schedule` |
| Extra usage | [Usage credits](/docs/en/costs#add-usage-credits-to-your-subscription) | The command is `/usage-credits` |
| `Task` tool that started subagents | [Agent tool](/docs/en/tools-reference#agent-tool-behavior) | `Task(...)` in settings and agent definitions still works |