# Hooks reference
Source: https://code.claude.com/docs/en/hooks

Reference for Claude Code hook events, configuration schema, JSON input/output formats, exit codes, async hooks, HTTP hooks, prompt hooks, and MCP tool hooks.

> [!TIP]
>
> For a quickstart guide with examples, see [Automate actions with hooks](/docs/en/hooks-guide).

Hooks are user-defined shell commands, HTTP endpoints, MCP tool calls, LLM prompts, or subagents that execute automatically at specific points in Claude Code's lifecycle. Hooks run in the terminal, IDE extensions, the [Desktop app](/docs/en/desktop-quickstart), and [cloud sessions](/docs/en/claude-code-on-the-web). Use this reference to look up event schemas, configuration options, JSON input/output formats, and advanced features like async hooks, HTTP hooks, and MCP tool hooks.

A plugin can also register hooks as JavaScript functions that Claude Code calls in its own process. These functions can draw in the interface as well as act on events. A plugin that registers them is a [mod](/docs/en/plugins/mods/overview), and its function hooks are covered in [React to events](/docs/en/plugins/mods/events) rather than here. The hooks on this page keep working alongside mods.

## Hook lifecycle

Claude Code runs hooks at specific points during a session. When an event fires and a matcher matches, Claude Code passes JSON context about the event to your hook handler. For command hooks, input arrives on stdin. For HTTP hooks, it arrives as the POST request body. Your handler can then inspect the input, take action, and optionally return a decision.
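
As a minimal sketch of the stdin side of a command hook, the script below appends each event's JSON to a log file. The `log_event` function, the temporary log file, and the trimmed sample event are illustrative assumptions, not part of Claude Code:

```bash theme={null}
#!/bin/bash
# Hypothetical handler body: log_event and LOG_FILE are illustrative names.

log_event() {
  # A command hook receives the event JSON on stdin, so read all of it.
  input=$(cat)
  # Append to the file named by the first argument and print nothing to stdout.
  printf '%s\n' "$input" >> "$1"
}

# Stand in for Claude Code by piping a trimmed sample event into the handler.
LOG_FILE=$(mktemp)
echo '{"tool_name": "Bash", "tool_input": {"command": "npm test"}}' | log_event "$LOG_FILE"
cat "$LOG_FILE"
```

Because `log_event` writes nothing to stdout, it takes an action without returning a decision.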

The core events fall into three cadences:

* per session: `SessionStart` and `SessionEnd`
* per turn: `UserPromptSubmit`, `Stop`, `StopFailure`, and `Interrupt`
* on every tool call inside the agentic loop: `PreToolUse` and `PostToolUse`, except [`EndConversation`](/docs/en/tools-reference#endconversation-tool-behavior) calls, which skip both

![Hook lifecycle diagram showing optional Setup feeding into SessionStart, then a per-turn loop containing UserPromptSubmit, UserPromptExpansion for slash commands, the nested agentic loop (PreToolUse, PermissionRequest, PostToolUse, PostToolUseFailure, PostToolBatch, SubagentStart/Stop, TaskCreated, TaskCompleted), and Stop, StopFailure, or Interrupt, followed by TeammateIdle, PreCompact, PostCompact, and SessionEnd, with Elicitation and ElicitationResult nested inside MCP tool execution, PermissionDenied as a side branch from PermissionRequest for auto-mode denials, WorktreeCreate, WorktreeRemove, Notification, ConfigChange, InstructionsLoaded, CwdChanged, FileChanged, and DirectoryAdded as standalone async events, PreSkillShellCommand as a standalone blocking event that runs before a shell command in a loading skill, PreModelSwitch as a standalone sequential event that runs before a requested model switch, PostModelSwitch as a standalone async event that runs after the session's model changes, and MessageDisplay as a display-only event that runs while assistant message text streams](https://mintcdn.com/claude-code/gL7ZNMqlDOLl_1GR/images/hooks-lifecycle.svg?fit=max\&auto=format\&n=gL7ZNMqlDOLl_1GR\&q=85\&s=49fa0aeae84cbf0bd046dae3bc4d137b)

The table below summarizes when each event fires. The [Hook events](#hook-events) section documents the full input schema and decision control options for each one.

| Event | When it fires |
| :- | :- |
| `SessionStart` | When a session begins or resumes |
| `Setup` | When you start Claude Code with `--init-only`, or with `--init` or `--maintenance` in `-p` mode. For one-time preparation in CI or scripts |
| `UserPromptSubmit` | When a prompt is submitted, before Claude processes it. Also fires on [turns Claude Code starts on its own](/docs/en/hooks#userpromptsubmit) |
| `UserPromptExpansion` | When a user-typed command expands into a prompt, before it reaches Claude. Can block the expansion |
| `PreSkillShellCommand` | Before a skill's [injected shell command](/docs/en/skills#inject-dynamic-context) runs. Can block the command |
| `PreToolUse` | Before a tool call executes. Can block it |
| `PermissionRequest` | When a tool call needs a permission decision |
| `PermissionDenied` | When auto mode denies a tool call, including denials without a classifier verdict. Use JSON `hookSpecificOutput.retry: true` to tell the model it may retry the denied tool call. Claude Code ignores `retry` when the classifier produced no verdict |
| `PostToolUse` | After a tool call succeeds |
| `PostToolUseFailure` | After a tool call fails |
| `PostToolBatch` | After a full batch of parallel tool calls resolves, before the next model call |
| `Notification` | When Claude Code sends a notification |
| `MessageDisplay` | While assistant message text is displayed |
| `SubagentStart` | When a subagent is spawned |
| `SubagentStop` | When a subagent finishes |
| `TaskCreated` | When a task is being created via `TaskCreate` |
| `TaskCompleted` | When a task is being marked as completed |
| `Stop` | When Claude finishes responding |
| `StopFailure` | When the turn ends due to an API error |
| `Interrupt` | When an interrupt ends the main conversation's turn |
| `TeammateIdle` | When an [agent team](/docs/en/agent-teams) teammate is about to go idle |
| `InstructionsLoaded` | When a CLAUDE.md or `.claude/rules/*.md` file is loaded into context. Fires at session start and when files are lazily loaded during a session |
| `ConfigChange` | When a configuration file changes during a session |
| `CwdChanged` | When the working directory changes, for example when Claude executes a `cd` command. Useful for reactive environment management with tools like direnv |
| `DirectoryAdded` | When a working directory is added mid-session via `/add-dir` or the SDK `register_repo_root` control request |
| `FileChanged` | When a watched file changes on disk. The `matcher` field specifies which filenames to watch |
| `WorktreeCreate` | When a worktree is being created via `--worktree`, `isolation: "worktree"`, or for a background session. Replaces default git behavior |
| `WorktreeRemove` | When a worktree that a `WorktreeCreate` hook created is being removed |
| `PreCompact` | Before context compaction |
| `PostCompact` | After context compaction completes |
| `PreModelSwitch` | Before Claude Code applies a model switch that you or a client requested. Can block the switch |
| `PostModelSwitch` | After the session's model changes, including changes Claude Code makes on its own, such as restoring the model when you resume a session |
| `Elicitation` | When an MCP server requests user input during a tool call |
| `ElicitationResult` | After a user responds to an MCP elicitation, before the response is sent back to the server |
| `SessionEnd` | When a session terminates |

### How a hook resolves

To see how the event, the matcher, and the handler fit together, consider this `PreToolUse` hook that blocks `rm -rf` commands.

> [tab] macOS/Linux
>
> The matcher narrows to Bash tool calls and [Monitor commands](#match-monitor-commands), and the `if` condition narrows further to Bash subcommands matching `rm *`:
>
> ```json theme={null}
> {
>   "hooks": {
>     "PreToolUse": [
>       {
>         "matcher": "Bash",
>         "hooks": [
>           {
>             "type": "command",
>             "if": "Bash(rm *)",
>             "command": "${CLAUDE_PROJECT_DIR}/.claude/hooks/block-rm.sh",
>             "args": []
>           }
>         ]
>       }
>     ]
>   }
> }
> ```
>
> The handler script denies the call if the command contains the literal string `rm -rf`. It makes no decision on other spellings, such as `rm -fr`.
>
> Save it to `.claude/hooks/block-rm.sh` in your project:
>
> ```bash theme={null}
> #!/bin/bash
> # .claude/hooks/block-rm.sh
>
> # Deny the tool call if jq can't read the input.
> # A missing command becomes an empty string, so the script makes no decision.
> COMMAND=$(jq -er '.tool_input.command // ""') || {
>   echo '{"hookSpecificOutput": {"hookEventName": "PreToolUse", "permissionDecision": "deny", "permissionDecisionReason": "Hook could not read its input"}}'
>   exit 0
> }
>
> if echo "$COMMAND" | grep -q 'rm -rf'; then
>   jq -n '{
>     hookSpecificOutput: {
>       hookEventName: "PreToolUse",
>       permissionDecision: "deny",
>       permissionDecisionReason: "Destructive command blocked by hook"
>     }
>   }'
> else
>   exit 0  # no decision; normal permission flow applies
> fi
> ```
>
> From a shell in your project directory, make the script executable so Claude Code can run it:
>
> ```bash theme={null}
> chmod +x .claude/hooks/block-rm.sh
> ```
>
> This script and the other Bash examples on this page that parse JSON input use `jq`, so install it and make sure it's on your `PATH` before trying them.

> [tab] Windows (PowerShell)
>
> The matcher `Bash|PowerShell` covers the [PowerShell tool](#powershell) as well as Bash. A single `if` rule names one tool, so each tool gets its own handler:
>
> * **Bash**: narrows to subcommands matching `rm *`
> * **PowerShell**: narrows to commands matching `Remove-Item *`
>
> Both handlers run the same script through `powershell.exe`:
>
> ```json theme={null}
> {
>   "hooks": {
>     "PreToolUse": [
>       {
>         "matcher": "Bash|PowerShell",
>         "hooks": [
>           {
>             "type": "command",
>             "if": "Bash(rm *)",
>             "command": "powershell.exe",
>             "args": [
>               "-NoProfile",
>               "-ExecutionPolicy",
>               "Bypass",
>               "-File",
>               "${CLAUDE_PROJECT_DIR}/.claude/hooks/block-rm.ps1"
>             ]
>           },
>           {
>             "type": "command",
>             "if": "PowerShell(Remove-Item *)",
>             "command": "powershell.exe",
>             "args": [
>               "-NoProfile",
>               "-ExecutionPolicy",
>               "Bypass",
>               "-File",
>               "${CLAUDE_PROJECT_DIR}/.claude/hooks/block-rm.ps1"
>             ]
>           }
>         ]
>       }
>     ]
>   }
> }
> ```
>
> The `-ExecutionPolicy Bypass` flag lets PowerShell run the local script file unless [Group Policy blocks it](/docs/en/tools-reference#enable-the-powershell-tool). To deny the call when the script can't run, [set `onFailure` to `"block"`](#block-the-action-when-a-hook-fails) on both handlers. The `-NoProfile` flag skips loading your PowerShell profile so the hook starts fast.
>
> The script denies the call if the command contains either of these patterns:
>
> * `rm -rf`
> * `Remove-Item` followed by `-Recurse`
>
> Save this script to `.claude/hooks/block-rm.ps1` in your project:
>
> ```powershell theme={null}
> # .claude/hooks/block-rm.ps1
>
> # Deny the tool call if PowerShell can't read the input.
> $callInput = $null
> try { $callInput = [Console]::In.ReadToEnd() | ConvertFrom-Json -ErrorAction Stop } catch {}
> if ($null -eq $callInput) {
>   '{"hookSpecificOutput": {"hookEventName": "PreToolUse", "permissionDecision": "deny", "permissionDecisionReason": "Hook could not read its input"}}'
>   exit 0
> }
>
> $command = $callInput.tool_input.command
>
> if ($command -match 'rm -rf|Remove-Item.*-Recurse') {
>   @{
>     hookSpecificOutput = @{
>       hookEventName = "PreToolUse"
>       permissionDecision = "deny"
>       permissionDecisionReason = "Destructive command blocked by hook"
>     }
>   } | ConvertTo-Json
> } else {
>   exit 0  # no decision; normal permission flow applies
> }
> ```

Now suppose Claude calls the Bash tool with `rm -rf /tmp/build` while the macOS/Linux config is active. Here's what happens:

![Diagram of hook resolution: PreToolUse fires, the matcher checks for a Bash match, then the if condition checks for a Bash(rm \*) match. If both match, the hook command runs and returns permissionDecision deny, so the tool call is blocked and Claude Code continues. If either check fails to match, the hook is skipped and the tool call is allowed to proceed.](https://mintcdn.com/claude-code/gL7ZNMqlDOLl_1GR/images/hook-resolution.svg?fit=max\&auto=format\&n=gL7ZNMqlDOLl_1GR\&q=85\&s=85c808178046e5d884af86cb48184932)

**1. Event fires**

The `PreToolUse` event fires. Claude Code sends the tool input as JSON on stdin to the hook:

```json theme={null}
{ "tool_name": "Bash", "tool_input": { "command": "rm -rf /tmp/build" }, ... }
```

**2. Matcher checks**

The matcher `"Bash"` matches the tool name, so this hook group activates. If you omit the matcher or use `"*"`, the group activates on every occurrence of the event.

**3. `if` condition checks**

The `if` condition `"Bash(rm *)"` matches because `rm -rf /tmp/build` is a subcommand matching `rm *`, so Claude Code spawns this handler. If the command had been `npm test`, the `if` check would fail and `block-rm.sh` would never run, which avoids the overhead of spawning a process. The `if` field is optional; a handler without it runs whenever its group matches.

**4. Hook handler runs**

The script inspects the full command and finds `rm -rf`, so it prints a decision to stdout:

```json theme={null}
{
  "hookSpecificOutput": {
    "hookEventName": "PreToolUse",
    "permissionDecision": "deny",
    "permissionDecisionReason": "Destructive command blocked by hook"
  }
}
```

If the command had been a safer `rm` variant like `rm file.txt`, the script would hit `exit 0` instead. Exit code 0 with no output means the hook has no decision to report, so the tool call continues through the normal [permission flow](/docs/en/permissions). The hook can deny the call, but staying silent doesn't approve it.

**5. Claude Code acts on the result**

Claude Code reads the JSON decision, blocks the tool call, and shows Claude the reason.
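
The order of these checks can be modeled in a few lines of shell. This is a simplified sketch rather than Claude Code's implementation: `resolve_hook` is a hypothetical name, and it treats the whole command as a single subcommand and ignores Monitor commands.

```bash theme={null}
#!/bin/bash
# Hypothetical model of the walkthrough. Assumes one subcommand per command.

resolve_hook() {
  tool=$1
  cmd=$2

  # Matcher: the group only activates for the Bash tool.
  if [ "$tool" != "Bash" ]; then
    echo "skipped: matcher"
    return 0
  fi

  # if condition: the handler only spawns for commands matching "rm *".
  case "$cmd" in
    "rm "*) ;;
    *) echo "skipped: if condition"; return 0 ;;
  esac

  # Handler: deny on "rm -rf", otherwise report no decision.
  case "$cmd" in
    *"rm -rf"*) echo "deny" ;;
    *) echo "no decision" ;;
  esac
}

resolve_hook Bash "rm -rf /tmp/build"  # deny
resolve_hook Bash "rm file.txt"        # no decision
resolve_hook Bash "npm test"           # skipped: if condition
resolve_hook Edit "rm -rf /tmp/build"  # skipped: matcher
```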

The [Configuration](#configuration) section below documents the full schema, and each [hook event](#hook-events) section documents what input your command receives and what output it can return.

## Configuration

Hooks are defined in JSON settings files or in the other [hook locations](#hook-locations). The configuration has three levels of nesting:

1. Choose a [hook event](#hook-events) to respond to, like `PreToolUse` or `Stop`
2. Add a [matcher group](#matcher-patterns) to filter when it fires, like "for the Bash tool"
3. Define one or more [hook handlers](#hook-handler-fields) to run when matched

See [How a hook resolves](#how-a-hook-resolves) above for a complete walkthrough with an annotated example.

> [!NOTE]
>
> This page uses specific terms for each level: **hook event** for the lifecycle point, **matcher group** for the filter, and **hook handler** for the shell command, HTTP endpoint, MCP tool, prompt, or agent that runs. "Hook" on its own refers to the general feature.
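
One possible config that maps onto those terms is sketched below. `PostToolUse` is the hook event, the object holding `matcher` is the matcher group, and each object in the inner `hooks` array is a hook handler. Both script paths are hypothetical placeholders:

```json theme={null}
{
  "hooks": {
    "PostToolUse": [
      {
        "matcher": "Bash",
        "hooks": [
          { "type": "command", "command": "/path/to/hypothetical-log.sh" },
          { "type": "command", "command": "/path/to/hypothetical-notify.sh" }
        ]
      }
    ]
  }
}
```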

### Hook locations

Where you define a hook determines its scope:

| Location | Scope | Shareable |
| :- | :- | :- |
| `~/.claude/settings.json` | All your projects | No, local to your machine |
| `.claude/settings.json` | Single project | Yes, can be committed to the repo |
| `.claude/settings.local.json` | Single project | No, gitignored when Claude Code saves a setting to it |
| Managed policy settings | Organization-wide | Yes, admin-controlled |
| [Plugin](/docs/en/plugins/overview) `hooks/hooks.json` | While the plugin is enabled | Yes, bundled with the plugin |
| [Skill](/docs/en/skills) frontmatter | See [Hooks in skills and agents](#hooks-in-skills-and-agents) | Yes, defined in the skill file |
| [Subagent](/docs/en/sub-agents) frontmatter | While that subagent is running | Yes, defined in the subagent file |

Hook entries merge across settings levels. User, project, and local settings add their own hooks without removing managed ones.
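
To illustrate merging, assume two files each define a `Stop` hook with a different, hypothetical script. In `~/.claude/settings.json`:

```json theme={null}
{
  "hooks": {
    "Stop": [
      { "hooks": [{ "type": "command", "command": "/path/to/hypothetical-user-hook.sh" }] }
    ]
  }
}
```

In the project's `.claude/settings.json`:

```json theme={null}
{
  "hooks": {
    "Stop": [
      { "hooks": [{ "type": "command", "command": "/path/to/hypothetical-project-hook.sh" }] }
    ]
  }
}
```

The project entry adds to the user entry instead of replacing it, so you should see both scripts run when Claude finishes responding in that project.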

Hooks also run in subagents and cloud sessions:

* **[Subagents](/docs/en/sub-agents)**: hooks from settings files, managed policy settings, and plugins run on a subagent's tool events, such as `PreToolUse` and `PostToolUse`. To identify the subagent, read the `agent_id` and `agent_type` [common input fields](#common-input-fields).
* **[Cloud sessions](/docs/en/claude-code-on-the-web)**: these sessions don't read your local `~/.claude/settings.json`. To check which hooks reach a cloud session, see [what carries over from your setup](/docs/en/cloud-environments#what-carries-over-from-your-setup). For a self-hosted environment, see [how each session's config is assembled](/docs/en/self-hosted-environments-configuration#how-each-session’s-config-is-assembled).

#### Restrict which hooks run

To block user, project, and local hooks, administrators can turn on [`allowManagedHooksOnly`](/docs/en/settings-reference#allowmanagedhooksonly) in [managed settings](/docs/en/managed-settings). For how the setting treats plugin hooks and what else it restricts, see [what runs under `allowManagedHooksOnly`](/docs/en/settings-reference#what-runs-under-allowmanagedhooksonly).
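
A minimal managed settings sketch might turn the setting on and define the organization's own hook next to it. It assumes the setting takes a boolean, and the audit script path is a hypothetical placeholder:

```json theme={null}
{
  "allowManagedHooksOnly": true,
  "hooks": {
    "PreToolUse": [
      {
        "matcher": "Bash",
        "hooks": [
          { "type": "command", "command": "/path/to/hypothetical-org-audit.sh" }
        ]
      }
    ]
  }
}
```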

#### Limit HTTP hooks

Set these [HTTP hook allowlists](/docs/en/settings-reference#hook-and-skill-settings) in managed settings to cover hooks your organization deploys, or in any settings file to cover other hooks:

* `allowedHttpHookUrls`: when defined, Claude Code runs an HTTP hook handler only if its URL matches the merged allowlist
* `httpHookAllowedEnvVars`: when defined, Claude Code interpolates only the environment variables on that list into hook headers
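
The two allowlists could be set together roughly like this. The URL and the variable name are hypothetical, and the array-of-strings shape and `*` wildcard are assumptions to check against the settings reference:

```json theme={null}
{
  "allowedHttpHookUrls": ["https://hooks.example.com/*"],
  "httpHookAllowedEnvVars": ["HYPOTHETICAL_HOOK_TOKEN"]
}
```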

### Matcher patterns

The `matcher` field filters when hooks fire. How a matcher is evaluated depends on the characters it contains:

| Matcher value | Evaluated as |
| :- | :- |
| `"*"`, `""`, or omitted | Match all, so the hook fires on every occurrence of the event |
| Only letters, digits, `_`, `-`, spaces, `,`, and `\|` | Exact string, or list of exact strings separated by `\|` or `,` with optional surrounding whitespace |
| Contains any other character | JavaScript regular expression, unanchored |

These example matchers use exact strings:

* `Bash` matches the Bash tool, and on `PreToolUse` and `PermissionRequest` also [Monitor commands](#match-monitor-commands)
* `Edit|Write` and `Edit, Write` each match either tool exactly
* `code-reviewer` matches only that agent type

These example matchers are regular expressions:

* `^Notebook` matches any tool whose name starts with `Notebook`
* `mcp__memory__.*` matches every tool from the `memory` server

A matcher on the regular-expression path is tested with JavaScript's `RegExp.prototype.test`, which succeeds on a match anywhere in the value. `Edit.*` matches both `Edit` and `NotebookEdit`; wrap the pattern in `^` and `$`, as in `^Edit$`, when you need a whole-string match.

`FileChanged` and `StopFailure` use a narrower exact-match set: only letters, digits, `_`, and `|`. For those two events, a hyphen, space, or comma in the matcher puts it on the regular-expression path, and only `|` separates alternatives. Every other event with matcher support in the table that follows accepts `|` or `,`.

The `FileChanged` event doesn't follow these rules when building its watch list. See [FileChanged](#filechanged).
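
The three general evaluation paths can be approximated in shell to see which one a matcher takes. This sketch swaps in `grep -E` (POSIX extended regular expressions) for JavaScript's `RegExp.prototype.test`, so advanced patterns may behave differently. `matcher_matches` is a hypothetical name, and the narrower set for `FileChanged` and `StopFailure` isn't modeled:

```bash theme={null}
#!/bin/bash
# Hypothetical approximation. Assumes grep -E stands in for JavaScript regex.

matcher_matches() {
  matcher=$1
  value=$2

  # Match all: empty matcher or "*".
  if [ -z "$matcher" ] || [ "$matcher" = "*" ]; then
    return 0
  fi

  if printf '%s\n' "$matcher" | grep -q '[^A-Za-z0-9_ ,|-]'; then
    # Any other character: unanchored regular expression.
    printf '%s\n' "$value" | grep -Eq -- "$matcher"
  else
    # Exact strings: split on | or , then trim spaces and compare whole lines.
    printf '%s\n' "$matcher" | tr '|,' '\n\n' | sed 's/^ *//; s/ *$//' |
      grep -Fxq -- "$value"
  fi
}

matcher_matches 'Edit, Write' 'Write' && echo "match"           # match
matcher_matches 'Edit.*' 'NotebookEdit' && echo "match"         # match
matcher_matches '^Edit$' 'NotebookEdit' || echo "no match"      # no match
matcher_matches 'Edit' 'NotebookEdit' || echo "no match"        # no match
```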

Each event type matches on a different field:

| Event | What the matcher filters | Example matcher values |
| :- | :- | :- |
| `PreToolUse`, `PostToolUse`, `PostToolUseFailure`, `PermissionRequest`, `PermissionDenied` | tool name | `Bash`, `Edit\|Write`, `mcp__.*` |
| `SessionStart` | how the session started | `startup`, `resume`, `clear`, `compact`, `fork` |
| `Setup` | which CLI flag triggered setup | `init`, `maintenance` |
| `SessionEnd` | why the session ended | `clear`, `resume`, `logout`, `prompt_input_exit`, `other` |
| `Notification` | notification type | `permission_prompt`, `idle_prompt`, `auth_success`, `auth_storage_failure`, `elicitation_dialog`, `elicitation_url_dialog`, `elicitation_complete`, `elicitation_response`, `agent_needs_input`, `agent_completed`, `quota_auto_resume_fired`, `quota_auto_resume_stale`, `quota_auto_resume_disabled`, `plugin_notification` |
| `SubagentStart` | agent type | `general-purpose`, `Explore`, `Plan`, custom agent names, or plugin-scoped names like `^my-plugin:reviewer$` |
| `PreCompact`, `PostCompact` | what triggered compaction | `manual`, `auto` |
| `PreModelSwitch`, `PostModelSwitch` | canonical name of the model the session switches to, as described under [PreModelSwitch](#premodelswitch) | `claude-opus-5`, `claude-opus-4-6\|claude-opus-5`, `.*opus.*` |
| `SubagentStop` | agent type | same values as `SubagentStart` |
| `ConfigChange` | configuration source | `user_settings`, `project_settings`, `local_settings`, `policy_settings`, `skills` |
| `CwdChanged` | no matcher support | fires on every occurrence |
| `DirectoryAdded` | how the directory was added | `slash_command`, `register_repo_root` |
| `FileChanged` | literal filenames to watch (see [FileChanged](#filechanged)) | `.envrc\|.env` |
| `StopFailure` | error type | `rate_limit`, `authentication_failed`, `oauth_org_not_allowed`, `account_on_hold`, `billing_error`, `invalid_request`, `model_not_found`, `server_error`, `max_output_tokens`, `cloud_credential_error`, `unknown` |
| `Interrupt` | interrupt source | `user`, `session`, `system` |
| `InstructionsLoaded` | load reason | `session_start`, `nested_traversal`, `path_glob_match`, `include`, `compact` |
| `UserPromptExpansion` | command name | your skill or command names |
| `PreSkillShellCommand` | tool that runs the command | `Bash`, `PowerShell` |
| `Elicitation` | MCP server name | your configured MCP server names |
| `ElicitationResult` | MCP server name | same values as `Elicitation` |
| `UserPromptSubmit`, `PostToolBatch`, `Stop`, `TeammateIdle`, `TaskCreated`, `TaskCompleted`, `WorktreeCreate`, `WorktreeRemove`, `MessageDisplay` | no matcher support | fires on every occurrence |

To run a `StopFailure` hook when cloud credentials fail to load, match the error type `cloud_credential_error`. That error type requires Claude Code v2.1.267 or later, or v2.1.317 or later for Azure credentials.
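
For example, a config along these lines would run a script on credential load failures and on authentication failures, using `|` as the separator. The script path is a hypothetical placeholder:

```json theme={null}
{
  "hooks": {
    "StopFailure": [
      {
        "matcher": "cloud_credential_error|authentication_failed",
        "hooks": [
          { "type": "command", "command": "/path/to/hypothetical-credential-alert.sh" }
        ]
      }
    ]
  }
}
```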

For most events, Claude Code evaluates the matcher against a field from the [JSON input](#hook-input-and-output) it sends to your hook on stdin. On tool events, that field is `tool_name`. For `PreModelSwitch` and `PostModelSwitch`, Claude Code evaluates the matcher against the canonical name it derives from the `to_model` field, as described under [PreModelSwitch](#premodelswitch). Each [hook event](#hook-events) section lists the matcher values and the input schema for that event.

This example runs a linting script only after Claude changes a file with the `Edit` or `Write` tool:

```json theme={null}
{
  "hooks": {
    "PostToolUse": [
      {
        "matcher": "Edit|Write",
        "hooks": [
          {
            "type": "command",
            "command": "/path/to/lint-check.sh"
          }
        ]
      }
    ]
  }
}
```

If you add a `matcher` field to an event without matcher support, Claude Code silently ignores the field.

For tool events, you can filter more narrowly by setting the [`if` field](#common-fields) on individual hook handlers. `if` uses [permission rule syntax](/docs/en/permissions) to match against the tool name and arguments together, so `"Bash(git *)"` runs when any subcommand of the Bash input matches `git *` and `"Edit(*.ts)"` runs only for TypeScript files.
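
A small sketch of the two filters working together: the matcher selects the `Edit` tool, and `if` limits the handler to TypeScript files. The script path is a hypothetical placeholder:

```json theme={null}
{
  "hooks": {
    "PostToolUse": [
      {
        "matcher": "Edit",
        "hooks": [
          {
            "type": "command",
            "if": "Edit(*.ts)",
            "command": "/path/to/hypothetical-typecheck.sh"
          }
        ]
      }
    ]
  }
}
```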

#### Match MCP tools

[MCP](/docs/en/mcp) server tools appear as regular tools in tool events such as `PreToolUse`, so you can match them the same way you match any other tool name.

MCP tools follow the naming pattern `mcp__<server>__<tool>`, for example:

* `mcp__memory__create_entities`: Memory server's create entities tool
* `mcp__filesystem__read_file`: Filesystem server's read file tool
* `mcp__github__search_repositories`: GitHub server's search tool

To match every tool from a server, append `.*` to the server prefix. The `.*` is required: a matcher like `mcp__memory` or `mcp__brave-search` contains only exact-match characters, so it is compared as an exact string and matches no tool.

* `mcp__memory__.*` matches all tools from the `memory` server
* `mcp__brave-search__.*` matches all tools from the `brave-search` server, whose name contains a hyphen
* `mcp__.*__write.*` matches any tool whose name starts with `write` from any server

Tools from a [plugin-bundled MCP server](/docs/en/mcp#plugin-provided-mcp-servers) use a scoped server segment that includes the plugin name: `mcp__plugin_<plugin-name>_<server-name>__<tool>`. A matcher written against the bare server key never fires for these tools. For a plugin named `my-plugin` that bundles a server under the key `db`, a `query` tool appears as `mcp__plugin_my-plugin_db__query`, so the matcher for every tool from that server is `mcp__plugin_my-plugin_db__.*`. Use the same scoped tool name in a handler's [`if` field](#common-fields). See [Plugin-provided MCP servers](/docs/en/mcp#plugin-provided-mcp-servers) for how the scoped name is built.
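
Continuing with `my-plugin` and its `db` server, a config might match every tool from the server and use `if` to single out `query`. Both script paths are hypothetical placeholders:

```json theme={null}
{
  "hooks": {
    "PreToolUse": [
      {
        "matcher": "mcp__plugin_my-plugin_db__.*",
        "hooks": [
          { "type": "command", "command": "/path/to/hypothetical-log-db-call.sh" },
          {
            "type": "command",
            "if": "mcp__plugin_my-plugin_db__query",
            "command": "/path/to/hypothetical-check-query.sh"
          }
        ]
      }
    ]
  }
}
```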

This example logs all memory server operations and validates write operations from any MCP server:

```json theme={null}
{
  "hooks": {
    "PreToolUse": [
      {
        "matcher": "mcp__memory__.*",
        "hooks": [
          {
            "type": "command",
            "command": "echo 'Memory operation initiated' >> ~/mcp-operations.log"
          }
        ]
      },
      {
        "matcher": "mcp__.*__write.*",
        "hooks": [
          {
            "type": "command",
            "command": "/home/user/scripts/validate-mcp-write.py"
          }
        ]
      }
    ]
  }
}
```

#### Match Monitor commands

On Claude Code v2.1.314 or later, a [`PreToolUse`](#pretooluse) or [`PermissionRequest`](#permissionrequest) hook with a `Bash` matcher also runs on shell commands Claude starts with the [Monitor tool](/docs/en/tools-reference#monitor-tool), but the hook's `allow` decision and [`updatedInput`](#pretooluse-decision-control) have no effect on those commands. Matchers such as `Bash|PowerShell`, `^Bash$`, and `Bash.*` count as `Bash` matchers too. A hook with a `Bash` matcher doesn't run for a [WebSocket watch](/docs/en/tools-reference#websocket-source), and a `PostToolUse` hook with a `Bash` matcher doesn't run for Monitor.

A hook that runs for a Monitor command can deny it or have Claude Code ask you about it. To allow or rewrite the command, switch from a `Bash` matcher to one that includes Monitor:

| Matcher | Tool named in [`if`](#common-fields) | What the hook gets | `allow` and `updatedInput` |
| :- | :- | :- | :- |
| Includes Monitor, such as `Bash\|Monitor` or `.*`, or omitted | Monitor, as in `Monitor(tail *)`, or no `if` field | The Monitor call's own input | Apply |
| Includes Monitor, or omitted | Bash | The Monitor call's own input | No effect |
| A `Bash` matcher without Monitor | Bash, as in `Bash(tail *)`, or no `if` field | A Bash call | No effect |
| A `Bash` matcher without Monitor | Monitor | The hook doesn't run | n/a |

A `Monitor(tail *)` condition follows [Bash command matching](#bash-if-matching).
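
As a sketch of the first table row, this config names Monitor in both the matcher and the `if` field, so an `allow` or `updatedInput` from the handler should apply to matching Monitor commands. The script path is a hypothetical placeholder:

```json theme={null}
{
  "hooks": {
    "PreToolUse": [
      {
        "matcher": "Bash|Monitor",
        "hooks": [
          {
            "type": "command",
            "if": "Monitor(tail *)",
            "command": "/path/to/hypothetical-review-tail.sh"
          }
        ]
      }
    ]
  }
}
```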

### Hook handler fields

Each object in the inner `hooks` array is a hook handler: the shell command, HTTP endpoint, MCP tool, LLM prompt, or agent that runs when the matcher matches. There are five types:

* **[Command hooks](#command-hook-fields)** (`type: "command"`): run a shell command. Your script receives the event's [JSON input](#hook-input-and-output) on stdin and communicates results back through exit codes and stdout.
* **[HTTP hooks](#http-hook-fields)** (`type: "http"`): send the event's JSON input as an HTTP POST request to a URL. The endpoint communicates results back through the response body using the same [JSON output format](#json-output) as command hooks.
* **[MCP tool hooks](#mcp-tool-hook-fields)** (`type: "mcp_tool"`): call a tool on a configured [MCP server](/docs/en/mcp).
* **[Prompt hooks](#prompt-and-agent-hook-fields)** (`type: "prompt"`): send a prompt to a Claude model for single-turn evaluation. The model returns its decision as JSON. See [Prompt-based hooks](#prompt-based-hooks).
* **[Agent hooks](#prompt-and-agent-hook-fields)** (`type: "agent"`): spawn a subagent that can use tools like Read, Grep, and Glob to verify conditions before returning a decision. Agent hooks are experimental and may change. See [Agent-based hooks](#agent-based-hooks).
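
One matcher group can hold handlers of different types. The sketch below mixes three of them; it assumes the `url` and `prompt` field names, so check them against each type's field table. The script path, URL, and prompt text are hypothetical:

```json theme={null}
{
  "hooks": {
    "PreToolUse": [
      {
        "matcher": "Bash",
        "hooks": [
          { "type": "command", "command": "/path/to/hypothetical-check.sh" },
          { "type": "http", "url": "https://hooks.example.com/pre-tool-use" },
          { "type": "prompt", "prompt": "Decide whether this command is safe to run." }
        ]
      }
    ]
  }
}
```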

When an event fires, its matching hooks run in parallel. If more than 12 of them are prompt or agent hooks, only 12 of those run at a time, and the rest start as running ones finish. Each waiting hook's [`timeout`](#common-fields) starts counting when that hook starts.

If you define the same handler in more than one settings file, it runs once. A plugin's or skill's copy of the same handler stays separate.

Handlers run in the current directory with Claude Code's environment. If the current directory no longer exists, for example a worktree or temp directory that another shell deleted mid-session, Claude Code runs command hooks from the first of these that still exists: the directory the session started in, the project root, your home directory, or the system temp directory. Claude Code records a warning naming the fallback directory in the [debug log](#debug-hooks). For a worktree session that you start from the desktop app, see [What worktrees share with the main checkout](/docs/en/worktrees#what-worktrees-share-with-the-main-checkout).
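
The fallback amounts to picking the first directory that still exists from an ordered list. This is an illustrative model, not Claude Code's code: `pick_hook_dir` is a hypothetical name, and temporary directories stand in for the current, starting, and project directories:

```bash theme={null}
#!/bin/bash
# Hypothetical model of the fallback order.

pick_hook_dir() {
  # Print the first argument that is an existing directory.
  for dir in "$@"; do
    if [ -d "$dir" ]; then
      printf '%s\n' "$dir"
      return 0
    fi
  done
  return 1
}

# Assumed stand-ins for the real session directories.
current_dir=$(mktemp -d)
start_dir=$(mktemp -d)
project_root=$(mktemp -d)

# Simulate another shell deleting the current directory mid-session.
rmdir "$current_dir"

# Prints the path in start_dir, the first candidate that still exists.
pick_hook_dir "$current_dir" "$start_dir" "$project_root" "$HOME" "${TMPDIR:-/tmp}"
```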

The `$CLAUDE_CODE_REMOTE` environment variable is `"true"` in remote web environments and not set in the local CLI. Claude Code v2.1.199 and later sets [`$CLAUDE_CODE_BRIDGE_SESSION_ID`](/docs/en/env-vars) to the [Remote Control](/docs/en/remote-control) session ID while the local session has an active Remote Control connection.
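
A hook script could read these variables to adjust its behavior. In this sketch, `describe_environment` and its output labels are hypothetical:

```bash theme={null}
#!/bin/bash
# Hypothetical helper: the function name and labels are illustrative.

describe_environment() {
  # The :- default keeps the checks safe when a variable is unset.
  if [ "${CLAUDE_CODE_REMOTE:-}" = "true" ]; then
    echo "remote"
  elif [ -n "${CLAUDE_CODE_BRIDGE_SESSION_ID:-}" ]; then
    echo "local with Remote Control"
  else
    echo "local"
  fi
}

describe_environment
```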

#### Common fields

These fields apply to all hook types:

| Field | Required | Description |
| :- | :- | :- |
| `type` | yes | `"command"`, `"http"`, `"mcp_tool"`, `"prompt"`, or `"agent"` |
| `if` | no | [Permission rule syntax](/docs/en/permissions#permission-rule-syntax) to filter when this hook runs, such as `"Bash(git *)"` or `"Edit(*.ts)"`. See [which tools accept a pattern](/docs/en/hooks-guide#filter-by-tool-name-and-arguments-with-the-if-field). See the [Bash matching table](#bash-if-matching) for how Bash patterns evaluate against subcommands, `$()`, and backticks. Only evaluated on `PreToolUse`, `PostToolUse`, `PostToolUseFailure`, `PermissionRequest`, `PermissionDenied`, and `PreSkillShellCommand`. On other events, a hook with `if` set doesn't run |
| `timeout` | no | Seconds before canceling. See [Timeouts](#timeouts) for the defaults and for async hooks |
| `statusMessage` | no | Custom spinner message displayed while the hook runs |
| `once` | no | If `true`, Claude Code can remove the hook after a successful run. On a tool event, match one tool's name, such as `Bash`. After a synchronous run fails, times out, or exits with code 2, the hook runs again on the next matching event. On v2.1.359 or later, a `command` hook also runs again after a JSON block or deny [decision](#decision-control). Only honored in [skill frontmatter](#hooks-in-skills-and-agents) |

The `if` field holds exactly one permission rule. There is no `&&`, `||`, or list syntax for combining rules; to apply multiple conditions, define a separate hook handler for each.
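
For instance, to run a check on either `git` or `npm` commands, you might give each rule its own handler. The script paths are hypothetical placeholders:

```json theme={null}
{
  "hooks": {
    "PreToolUse": [
      {
        "matcher": "Bash",
        "hooks": [
          {
            "type": "command",
            "if": "Bash(git *)",
            "command": "/path/to/hypothetical-check-git.sh"
          },
          {
            "type": "command",
            "if": "Bash(npm *)",
            "command": "/path/to/hypothetical-check-npm.sh"
          }
        ]
      }
    ]
  }
}
```

Each handler is filtered by its own rule, so this layout acts as "either condition". To require both, check the second condition inside the script.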

In an `if` condition for a file tool, a `dir/**` pattern such as `"Edit(src/**)"` matches only the `src` directory in the working directory and the files under it. To match a directory named `src` at any depth, write `"Edit(**/src/**)"`.

#### How `if` patterns match Bash commands

For Bash patterns in the [`if` field](#common-fields), whether your hook command runs depends on the shape of the pattern and the Bash command Claude is invoking. Leading `VAR=value` assignments are stripped before matching.

| `if` pattern | Bash command | Hook runs? | Why |
| :- | :- | :- | :- |
| `Bash(git *)` | `FOO=bar git push` | yes | leading assignments are stripped; `git push` matches |
| `Bash(git *)` | `npm test && git push` | yes | each subcommand is checked; `git push` matches |
| `Bash(rm *)` | `echo $(rm -rf /)` | yes | commands inside `$()` and backticks are checked; `rm -rf /` matches |
| `Bash(rm *)` | `echo $(date)` | no | no subcommand matches `rm *` |
| `Bash(git push *)` | `echo $(date)` | yes | patterns that specify more than the command name run the hook anyway on `$()`, backticks, or `$VAR` |

When Claude Code can't split the Bash input into subcommands, it runs your hook without applying the pattern. Because the `if` filter is best-effort, use the [permission system](/docs/en/permissions) rather than a hook to enforce an allow or deny.
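
The matching table can be approximated in a few lines, which may help when you're predicting whether a hook will run. This is a rough model, not Claude Code's parser: the function names are hypothetical, the regular expressions ignore quoting and nested substitutions, and `fnmatch` stands in for permission rule matching.

```python
import fnmatch
import re


def subcommands(command):
    """Hypothetical, simplified splitter that ignores quoting and nesting."""
    parts = re.split(r"&&|\|\||[;|]", command)
    # Add the commands found inside $() and backticks.
    for dollar, backtick in re.findall(r"\$\(([^()]*)\)|`([^`]*)`", command):
        parts.append(dollar or backtick)
    # Strip leading VAR=value assignments from each part.
    return [re.sub(r"^(\w+=\S*\s+)+", "", part.strip()) for part in parts]


def hook_runs(pattern, command):
    """`pattern` is the text inside Bash(...), such as 'git *'."""
    words = [word for word in pattern.split() if word != "*"]
    # Patterns with more than the command name run on $(), backticks, or $VAR.
    if len(words) > 1 and re.search(r"\$[\w({]|`", command):
        return True
    # Assumption: fnmatch is close enough to permission rule matching here.
    return any(fnmatch.fnmatchcase(sub, pattern) for sub in subcommands(command))


print(hook_runs("git *", "npm test && git push"))  # True
print(hook_runs("rm *", "echo $(date)"))  # False
```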

#### Command hook fields

In addition to the [common fields](#common-fields), command hooks accept these fields:

| Field | Required | Description |
| :- | :- | :- |
| `command` | yes | Shell command to execute. With `args`, the executable to spawn directly. See [Exec form and shell form](#exec-form-and-shell-form) |
| `args` | no | Argument list. When present, `command` is resolved as an executable and spawned directly with `args` as the argument vector, with no shell involved. See [Exec form and shell form](#exec-form-and-shell-form) |
| `async` | no | If `true`, runs in the background without blocking. Ignored on [`Interrupt`](#interrupt). See [Run hooks in the background](#run-hooks-in-the-background) |
| `asyncRewake` | no | If `true`, runs in the background and wakes Claude on exit code 2. The hook's stderr, or stdout if stderr is empty, is shown to Claude as a [system reminder](/docs/en/glossary#system-reminder) so it can react to a long-running background failure. Ignored on `Interrupt` |
| `shell` | no | Shell to use for this hook. The value `"bash"` runs the command in Git Bash on Windows and in `sh` on macOS and Linux, and `"powershell"` runs it in PowerShell. Defaults to `"bash"`, or to `"powershell"` on Windows when Git Bash isn't installed. Doesn't require `CLAUDE_CODE_USE_POWERSHELL_TOOL`, because hooks spawn PowerShell directly. Ignored when `args` is set |
| `onFailure` | no | Whether the action that triggered the hook goes ahead when the hook fails: `"continue"` or `"block"`. See [Block the action when a hook fails](#block-the-action-when-a-hook-fails) for `"block"` and for leaving the field unset. Requires Claude Code v2.1.295 or later |

##### Exec form and shell form

A command hook runs in exec form when `args` is set and in shell form when `args` is omitted. Set `args` whenever the hook references a [path placeholder](#reference-scripts-by-path), since each element is passed as one argument and needs no quoting. Omit `args` when you need shell features such as pipes or `&&`, or when the hook uses neither placeholders nor shell features.

**Exec form** runs when `args` is present. Claude Code resolves `command` as an executable on `PATH` and spawns it directly with `args` as the argument vector. There is no shell, so each `args` element is one argument exactly as written, and path placeholders like `${CLAUDE_PLUGIN_ROOT}` are substituted into `command` and into each `args` element as plain strings.

**Shell form** runs when `args` is absent. The `command` string is passed to a shell: `sh -c` on macOS and Linux, Git Bash on Windows, or PowerShell when Git Bash isn't installed. Set the `shell` field to choose explicitly. The shell tokenizes the string, expands variables, and interprets pipes, `&&`, redirects, and globs.

> [!NOTE]
>
> On Windows, exec form requires `command` to resolve to a real executable such as a `.exe`. The `.cmd` and `.bat` shims that npm, npx, eslint, and other tools install in `node_modules/.bin` aren't executables and can't be spawned without a shell. To run one of these tools in exec form, invoke its underlying script with `node` directly, for example `"command": "node", "args": ["${CLAUDE_PLUGIN_ROOT}/node_modules/eslint/bin/eslint.js"]`. The `node` plus script-path pattern works on every platform because `node` resolves to a real binary, which is `node.exe` on Windows. To run a `.cmd` or `.bat` shim by name, use shell form.

This example runs a Node script bundled with a plugin. Exec form passes the resolved script path as one argument with no quoting:

```json theme={null}
{
  "type": "command",
  "command": "node",
  "args": ["${CLAUDE_PLUGIN_ROOT}/scripts/format.js", "--fix"]
}
```

The equivalent shell form needs quoting to handle paths with spaces or special characters:

```json theme={null}
{
  "type": "command",
  "command": "node \"${CLAUDE_PLUGIN_ROOT}\"/scripts/format.js --fix"
}
```
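
To see why the quotes matter, this sketch imitates both forms with `subprocess` and counts the arguments that arrive. It assumes a POSIX system with `sh` on `PATH`. The plugin path is hypothetical, and the two functions only illustrate the difference rather than reproduce how Claude Code spawns hooks.

```python
import os
import shlex
import subprocess
import sys

ROOT = "/opt/my plugin"  # Hypothetical plugin root that contains a space.
# A small program that prints how many arguments it received.
COUNT_ARGS = [sys.executable, "-c", "import sys; print(len(sys.argv) - 1)"]


def exec_form(arg):
    # No shell: substitute the placeholder and pass the result as one argument.
    argv = COUNT_ARGS + [arg.replace("${CLAUDE_PLUGIN_ROOT}", ROOT)]
    result = subprocess.run(argv, capture_output=True, text=True, check=True)
    return int(result.stdout)


def shell_form(text):
    # `sh -c` expands the variable and splits unquoted results on whitespace.
    script = shlex.join(COUNT_ARGS) + " " + text
    env = {**os.environ, "CLAUDE_PLUGIN_ROOT": ROOT}
    result = subprocess.run(
        ["sh", "-c", script], env=env, capture_output=True, text=True, check=True
    )
    return int(result.stdout)


print(exec_form("${CLAUDE_PLUGIN_ROOT}/scripts/format.js"))  # 1
print(shell_form("${CLAUDE_PLUGIN_ROOT}/scripts/format.js"))  # 2
print(shell_form('"${CLAUDE_PLUGIN_ROOT}"/scripts/format.js'))  # 1
```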

Exec form and shell form support the same [path placeholders](#reference-scripts-by-path). In either form, your script can read the `CLAUDE_PROJECT_DIR` environment variable. A plugin's hook scripts can also read the `CLAUDE_PLUGIN_ROOT` and `CLAUDE_PLUGIN_DATA` variables.

Plugin hooks also substitute [`${user_config.*}`](/docs/en/plugins/manifest-reference#user-configuration) values, but only in exec form: the value goes into `command` and into each `args` element as a plain string, so no shell re-parses it.

A shell-form plugin hook whose `command` references `${user_config.*}` fails with an [error](/docs/en/errors#plugin-command-references-user-config) instead of running. To use an option value from a shell-form hook, read the `$CLAUDE_PLUGIN_OPTION_<KEY>` environment variable, such as `$CLAUDE_PLUGIN_OPTION_WEBHOOK_URL` for a `webhook_url` option, or set `args` to switch the hook to exec form. Before v2.1.207, shell-form plugin hook commands also substituted `${user_config.*}`.
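
A script launched by a shell-form hook might read an option like this. The `plugin_option` helper and the URL are hypothetical, and uppercasing the key is an assumption generalized from the `webhook_url` example.

```python
import os


def plugin_option(key, environ=os.environ):
    """Hypothetical helper: return a plugin option's value, or None if unset."""
    # Assumption: the variable name ends with the option key in uppercase.
    return environ.get("CLAUDE_PLUGIN_OPTION_" + key.upper())


# Stand-in environment; a real hook script would call plugin_option("webhook_url").
sample = {"CLAUDE_PLUGIN_OPTION_WEBHOOK_URL": "https://example.com/notify"}
print(plugin_option("webhook_url", sample))  # https://example.com/notify
```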

> [!NOTE]
>
> In exec form, `command` is the executable name or path only. If `command` is a bare name with no path separator and contains whitespace alongside `args`, Claude Code logs a warning because the spawn will fail: there is no executable named `node script.js`. Move the extra tokens into `args`. Absolute paths with spaces, such as `C:\Program Files\nodejs\node.exe`, are a single valid executable and don't trigger the warning.

#### HTTP hook fields

In addition to the [common fields](#common-fields), HTTP hooks accept these fields:

| Field | Required | Description |
| :- | :- | :- |
| `url` | yes | URL to send the POST request to. If the [Bash sandbox](/docs/en/sandboxing) is on, add the URL's host to [`sandbox.network.allowedDomains`](/docs/en/settings-reference#sandbox-network-alloweddomains) |
| `headers` | no | Additional HTTP headers as key-value pairs. Values support environment variable interpolation using `$VAR_NAME` or `${VAR_NAME}` syntax. Only variables listed in `allowedEnvVars` are resolved |
| `allowedEnvVars` | no | List of environment variable names that may be interpolated into header values. References to unlisted variables are replaced with empty strings, so no interpolation works without this field |
| `onFailure` | no | Whether the action that triggered the hook goes ahead when the hook fails: `"continue"` or `"block"`. See [Block the action when a hook fails](#block-the-action-when-a-hook-fails) for `"block"` and for leaving the field unset. Requires Claude Code v2.1.295 or later |
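
The interaction between `headers` and `allowedEnvVars` can be modeled as a small substitution function. This is a sketch of the documented rule: `interpolate` and the token value are hypothetical.

```python
import re


def interpolate(value, allowed, environ):
    """Hypothetical model of header interpolation."""

    def lookup(match):
        name = match.group(1) or match.group(2)
        if name not in allowed:
            return ""  # Unlisted variables become empty strings.
        return environ[name]  # Listed variables are resolved.

    # Accept both ${VAR_NAME} and $VAR_NAME.
    return re.sub(r"\$\{(\w+)\}|\$(\w+)", lookup, value)


env = {"MY_TOKEN": "abc123"}  # Hypothetical token value.
print(repr(interpolate("Bearer $MY_TOKEN", ["MY_TOKEN"], env)))  # 'Bearer abc123'
print(repr(interpolate("Bearer $MY_TOKEN", [], env)))  # 'Bearer '
```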

Claude Code sends the hook's [JSON input](#hook-input-and-output) as the POST request body with `Content-Type: application/json`. The response body uses the same [JSON output format](#json-output) as command hooks.

Error handling differs from command hooks; see [HTTP response handling](#http-response-handling).

This example sends each `PreToolUse` event for the Bash tool to a service that checks the command, authenticating with a token from the `MY_TOKEN` environment variable:

```json theme={null}
{
  "hooks": {
    "PreToolUse": [
      {
        "matcher": "Bash",
        "hooks": [
          {
            "type": "http",
            "url": "https://hooks.example.com/pre-tool-use",
            "timeout": 30,
            "headers": {
              "Authorization": "Bearer $MY_TOKEN"
            },
            "allowedEnvVars": ["MY_TOKEN"]
          }
        ]
      }
    ]
  }
}
```
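
The receiving service could look like this minimal sketch, which checks the token and answers with a JSON output object. The `rm -rf` rule, the port, and the function names are hypothetical. The `permissionDecision` fields are assumed to follow [Decision control](#decision-control), so confirm them there.

```python
import hmac
import json
import os
from http.server import BaseHTTPRequestHandler, HTTPServer


def decide(event):
    """Hypothetical policy: deny any command that contains `rm -rf`."""
    command = event.get("tool_input", {}).get("command", "")
    if "rm -rf" not in command:
        return {}  # Assumption: an empty object expresses no decision.
    # Assumption: field names match the PreToolUse decision format.
    return {
        "hookSpecificOutput": {
            "hookEventName": "PreToolUse",
            "permissionDecision": "deny",
            "permissionDecisionReason": "Recursive deletes aren't allowed",
        }
    }


class HookHandler(BaseHTTPRequestHandler):
    def do_POST(self):
        expected = ("Bearer " + os.environ["MY_TOKEN"]).encode()
        received = self.headers.get("Authorization", "").encode()
        if not hmac.compare_digest(received, expected):
            self.send_error(401)
            return
        length = int(self.headers.get("Content-Length", 0))
        body = json.dumps(decide(json.loads(self.rfile.read(length)))).encode()
        self.send_response(200)
        self.send_header("Content-Type", "application/json")
        self.send_header("Content-Length", str(len(body)))
        self.end_headers()
        self.wfile.write(body)


def serve(port=8080):  # Hypothetical port.
    HTTPServer(("127.0.0.1", port), HookHandler).serve_forever()
```

Call `serve()` with `MY_TOKEN` set in the service's environment. The server speaks plain HTTP on localhost, so an `https://` URL would need a proxy in front of it to terminate TLS.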

#### MCP tool hook fields

In addition to the [common fields](#common-fields), MCP tool hooks accept these fields:

| Field | Required | Description |
| :- | :- | :- |
| `server` | yes | Name of a configured MCP server. For a [plugin-bundled server](/docs/en/mcp#plugin-provided-mcp-servers), this is the scoped name `plugin:<plugin-name>:<server-name>`, such as `plugin:my-plugin:db`, not the bare server key |
| `tool` | yes | Name of the tool to call on that server |
| `input` | no | Arguments passed to the tool. String values support `${path}` substitution from the hook's [JSON input](#hook-input-and-output), such as `"${tool_input.file_path}"` |
| `onFailure` | no | Whether the action that triggered the hook goes ahead when the hook fails: `"continue"` or `"block"`. See [Block the action when a hook fails](#block-the-action-when-a-hook-fails) |

This example calls the `security_scan` tool on the `my_server` MCP server after each Write or Edit tool call, passing the edited file's path:

```json theme={null}
{
  "hooks": {
    "PostToolUse": [
      {
        "matcher": "Write|Edit",
        "hooks": [
          {
            "type": "mcp_tool",
            "server": "my_server",
            "tool": "security_scan",
            "input": { "file_path": "${tool_input.file_path}" }
          }
        ]
      }
    ]
  }
}
```
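
The `${path}` substitution in `input` can be pictured as a dotted lookup into the hook's JSON input. This sketch is a model only: `substitute` and the file path are hypothetical, and it doesn't cover missing keys, which raise `KeyError` here.

```python
import re


def substitute(value, event):
    """Hypothetical model: replace each ${a.b} with event["a"]["b"]."""

    def lookup(match):
        node = event
        for key in match.group(1).split("."):
            node = node[key]  # Walk one level deeper for each dotted segment.
        return str(node)

    return re.sub(r"\$\{([\w.]+)\}", lookup, value)


event = {"tool_input": {"file_path": "/repo/src/app.ts"}}  # Hypothetical input.
print(substitute("${tool_input.file_path}", event))  # /repo/src/app.ts
```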

##### How the tool's result is read

To block an action or [add context for Claude](#add-context-for-claude), have the MCP tool return a single text content item containing only a [JSON output](#json-output) object.

If the tool returns `isError: true`, the hook produces a non-blocking error and execution continues. To block the action instead, set [`onFailure: "block"`](#block-the-action-when-a-hook-fails).
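
On the server side, the result might be assembled as in this sketch. It assumes the MCP tool result shape of a `content` list plus `isError`, and builds it by hand rather than through an SDK. The `scan_result` function and the finding text are hypothetical.

```python
import json


def scan_result(findings):
    """Hypothetical: wrap a hook verdict in an MCP tool result."""
    # Assumption: an empty object expresses no decision.
    output = {"decision": "block", "reason": "; ".join(findings)} if findings else {}
    return {
        # One text item that holds the JSON output object and nothing else.
        "content": [{"type": "text", "text": json.dumps(output)}],
        # The scan ran, so a finding is a verdict rather than a tool error.
        "isError": False,
    }


print(scan_result(["hardcoded credential"])["content"][0]["text"])
```

Reporting a finding through `isError: true` would make the run an error rather than a verdict. See [Decision control](#decision-control) for the fields each event honors.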

If a hook error contains one of these messages, Claude Code couldn't read the tool's answer, so the hook gave no verdict:

```text theme={null}
MCP tool "security_scan" on server "my_server" gave no answer that could be read, because a message from the server was too large, so this hook gave no verdict. If this keeps happening, the tool must send a smaller answer.
MCP tool "security_scan" on server "my_server" answered without its text, which happens when a result is too large, so this hook gave no verdict. If this keeps happening, the tool must send a smaller answer.
```

When this happens on `PreToolUse`, Claude Code refuses the tool call the hook was checking. On other events such as `UserPromptSubmit`, `PostToolUse`, and `Stop`, the error is [non-blocking](#exit-code-output).

If the error keeps appearing, return less data from the tool, or change the hook's [`tool` or `input`](#mcp-tool-hook-fields) so the answer is smaller.

##### When the server is still connecting

On events where a hook can block or change the result, such as `PreToolUse` or `Stop`, Claude Code waits for a connecting server before it calls the tool, for at most [`MCP_TIMEOUT`](/docs/en/env-vars) and within the hook's own [`timeout`](#common-fields). On observational events, such as `Notification` or `SessionEnd`, it doesn't wait.

A server showing the [`cached` status](/docs/en/mcp#server-status-detail) connects when the hook calls its tool. If the server isn't connected at that point, the hook [fails](#block-the-action-when-a-hook-fails). The hook doesn't start an OAuth flow, so [authenticate the server from `/mcp`](/docs/en/mcp#authenticate-with-remote-mcp-servers) first.

##### Events that fire before MCP servers are available

Two events fire before the session's MCP servers are available to hooks: `SessionStart` at launch, including with `--continue` or `--resume`, and every `Setup` event. Claude Code skips their `mcp_tool` hooks without calling the tool, and the [debug log](#debug-hooks) records `mcp_tool hooks are not available for the 'SessionStart' hook event (no MCP client context)`, or the same message naming `Setup`. When `SessionStart` fires again later in the session, after `/clear` or a compaction, its `mcp_tool` hooks run. For anything the session needs at launch, use a `type: "command"` hook on `SessionStart` instead.
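
One possible command hook for launch-time context prints a local file, since Claude Code adds a `SessionStart` hook's plain-text stdout as context. The `launch-notes.txt` file and the function name are hypothetical.

```python
import os
from pathlib import Path


def launch_context(project_dir):
    """Return the project's launch notes, or an empty string if there are none."""
    notes = Path(project_dir) / ".claude" / "launch-notes.txt"  # Hypothetical file.
    return notes.read_text(encoding="utf-8").strip() if notes.is_file() else ""


# Fall back to the current directory when the script runs outside a hook.
print(launch_context(os.environ.get("CLAUDE_PROJECT_DIR", ".")))
```

Saved under a hypothetical name such as `.claude/hooks/launch_context.py`, the script could be registered in exec form with `"command": "python3", "args": ["${CLAUDE_PROJECT_DIR}/.claude/hooks/launch_context.py"]`.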

#### Prompt and agent hook fields

In addition to the [common fields](#common-fields), prompt and agent hooks accept these fields:

| Field | Required | Description |
| :- | :- | :- |
| `prompt` | yes | Prompt text to send to the model. Use `$ARGUMENTS` as a placeholder for the hook input JSON. Escape with a backslash to include literal text: `\$1.00` renders as `$1.00` |
| `model` | no | Model to use for evaluation. Defaults to the model Claude Code uses for [background functionality](/docs/en/model-config#environment-variables) |
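
As a sketch of the `prompt` field, this script prints a handler that uses both the placeholder and the escape. The prompt wording is hypothetical, and `"prompt"` is assumed as the handler's `type` value.

```python
import json

hook = {
    "type": "prompt",  # Assumed type value for a prompt hook.
    # Hypothetical prompt. The raw string keeps a single backslash before $1.00.
    "prompt": r"Review this tool call: $ARGUMENTS. Flag any purchase above \$1.00.",
}

print(json.dumps(hook, indent=2))
```

JSON escapes backslashes too, so the single backslash appears as `\\$1.00` in a settings file.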

### Reference scripts by path

Use these placeholders to reference hook scripts relative to the project or plugin root, regardless of the working directory when the hook runs:

* `${CLAUDE_PROJECT_DIR}`: the directory the session started in, which is the worktree when you start with the [`--worktree` flag](/docs/en/worktrees#start-claude-in-a-worktree). Claude Code also sets this variable in the environment of [stdio MCP servers](/docs/en/mcp#option-3-add-a-local-stdio-server) and plugin LSP servers. On v2.1.345 or later, after you run [`/cd`](/docs/en/permissions#move-the-session-to-another-directory), command hooks defined only in the new directory's settings get the new directory as this value.
* `${CLAUDE_PLUGIN_ROOT}`: the plugin's installation directory, for scripts bundled with a [plugin](/docs/en/plugins/overview). See [plugin environment variables](/docs/en/plugins/manifest-reference#environment-variables) for how the path behaves across updates.
* `${CLAUDE_PLUGIN_DATA}`: the plugin's [persistent data directory](/docs/en/plugins/components#path-variables-and-persistent-data), for dependencies and state that should survive plugin updates.

> [!NOTE]
>
> **Worktrees are different.** If Claude enters a [worktree](/docs/en/worktrees) during the session, Claude Code keeps `${CLAUDE_PROJECT_DIR}` where it was and passes the worktree path to your hooks a different way:
>
> * **`${CLAUDE_PROJECT_DIR}` remains the same**: it still points at the directory the session started in, so a command such as `${CLAUDE_PROJECT_DIR}/.claude/hooks/check-style.sh` still runs the script there.
> * **`cwd` follows Claude**: the `cwd` field in the hook's [input JSON](#common-input-fields) is the worktree root after Claude enters a worktree, and the new directory after Claude runs `cd`. Read it when a hook needs to know which directory Claude is working in.
>
> For a worktree session that you start from the desktop app, see [What worktrees share with the main checkout](/docs/en/worktrees#what-worktrees-share-with-the-main-checkout) for where `${CLAUDE_PROJECT_DIR}` points.
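
A hook that needs both locations might keep them apart as in this sketch: `CLAUDE_PROJECT_DIR` for files in the directory the session started in, and `cwd` for where Claude is working now. The `style.toml` file, both paths, and the function name are hypothetical.

```python
from pathlib import Path


def locate(event, environ):
    """Hypothetical helper: return (config file, directory to check)."""
    # Stays at the directory the session started in.
    config = Path(environ["CLAUDE_PROJECT_DIR"]) / ".claude" / "style.toml"
    # Follows Claude into a worktree or through `cd`.
    work_dir = Path(event["cwd"])
    return config, work_dir


# Stand-ins for json.load(sys.stdin) and os.environ in a real hook script.
config, work_dir = locate(
    {"cwd": "/home/user/worktrees/feature"},
    {"CLAUDE_PROJECT_DIR": "/home/user/my-project"},
)
print(config, work_dir)
```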

Prefer [exec form](#exec-form-and-shell-form) for any hook that references a path placeholder. In shell form, wrap each placeholder in double quotes.

> [tab] Project scripts
>
> This example uses `${CLAUDE_PROJECT_DIR}` to run a style checker from the project's `.claude/hooks/` directory after any Write or Edit tool call:
>
> ```json theme={null}
> {
>   "hooks": {
>     "PostToolUse": [
>       {
>         "matcher": "Write|Edit",
>         "hooks": [
>           {
>             "type": "command",
>             "command": "${CLAUDE_PROJECT_DIR}/.claude/hooks/check-style.sh",
>             "args": []
>           }
>         ]
>       }
>     ]
>   }
> }
> ```

> [tab] Plugin scripts
>
> Define plugin hooks in `hooks/hooks.json` with an optional top-level `description` field. When a plugin is enabled, its hooks merge with your user and project hooks.
>
> This example runs a formatting script bundled with the plugin:
>
> ```json theme={null}
> {
>   "description": "Automatic code formatting",
>   "hooks": {
>     "PostToolUse": [
>       {
>         "matcher": "Write|Edit",
>         "hooks": [
>           {
>             "type": "command",
>             "command": "${CLAUDE_PLUGIN_ROOT}/scripts/format.sh",
>             "args": [],
>             "timeout": 30
>           }
>         ]
>       }
>     ]
>   }
> }
> ```
>
> See the [plugin components reference](/docs/en/plugins/components#hooks) for details on creating plugin hooks.

### Hooks in skills and agents

In addition to settings files and plugins, hooks can be defined directly in [skills](/docs/en/skills) and [subagents](/docs/en/sub-agents) using frontmatter, in the same configuration format as settings-based hooks. How long Claude Code keeps them registered depends on the component:

* **Subagent hooks**: Claude Code runs them only while that subagent is running and removes them when it finishes. Claude Code converts a `Stop` hook here to `SubagentStop`, the event it fires when a subagent completes.
* **Skill hooks**: these start running only after the skill is invoked, by you or by Claude. Claude Code removes them when you exit or leave the conversation with a command such as `/clear` or `/resume`. To remove one sooner, see [`once`](#common-fields).

This skill defines a `PreToolUse` hook that matches `Bash` and runs a security validation script:

```yaml theme={null}
---
name: secure-operations
description: Perform operations with security checks
hooks:
  PreToolUse:
    - matcher: "Bash"
      hooks:
        - type: command
          command: '"${CLAUDE_PROJECT_DIR}"/scripts/security-check.sh'
---
```

Subagents use the same format in their YAML frontmatter.

Frontmatter hooks in a project skill follow the same [workspace trust rule as hooks in settings files](#workspace-trust), so they can run under `-p` in a folder you haven't trusted.

Frontmatter hooks in a project subagent run only after you accept the [workspace trust dialog](/docs/en/permissions#project-allow-rules-and-workspace-trust) for the folder the agent file came from. A `-p` session doesn't count as accepting it. [What runs before you trust a folder](/docs/en/permissions#what-runs-before-you-trust-a-folder) compares this with the settings-file rule, and the subagents page lists [which scopes are exempt](/docs/en/sub-agents#hooks-in-subagent-frontmatter).

#### Limits on skill hooks

If a skill's frontmatter hooks don't fire after the skill is invoked, run [`/hooks`](#the-%2Fhooks-menu) in that session. If the menu lists them, see [Hook not firing](/docs/en/hooks-guide#hook-not-firing). If it lists none of them, the skill may be under a plugin-only lock or past a hook limit. In either case, the skill runs without any of its frontmatter hooks. Check each case:

* **Plugin-only lock**: if you're in an organization, your administrator can lock hooks to plugins and managed settings with the [`strictPluginOnlyCustomization`](/docs/en/settings-reference#strictpluginonlycustomization-hooks) managed setting. A skill keeps its frontmatter hooks under that lock only if it's a plugin skill, a [bundled skill](/docs/en/skills#bundled-skills), or a skill in the [managed settings directory](/docs/en/managed-settings#delivery-mechanisms). The hooks in your own settings files don't run either.
  * **Check**: type `/status` in a Claude Code session. If the [`Setting sources` line](/docs/en/settings#check-what-your-organization-enforces) includes `Enterprise managed settings`, ask your administrator whether `strictPluginOnlyCustomization` locks hooks.
  * **Fix**: move the skill into a [plugin](/docs/en/plugins/create#convert-an-existing-claude-setup), because plugin skills keep their frontmatter hooks. List the plugin in a [marketplace](/docs/en/plugins/create-marketplace#create-a-marketplace), then install it from there. If Claude Code refuses the marketplace with [`is blocked by enterprise policy`](/docs/en/plugins/troubleshooting#marketplace-source-is-blocked-by-enterprise-policy), ask your administrator to allow that marketplace.
* **Hook limit**: in Claude Code v2.1.304 or later, each source of skills has its own limit per session. Your project, your personal skills folder, and each plugin count as separate sources. The skills from one source can register at most 1,024 hooks. Those hooks' matchers can total at most 16,384 characters. A matcher with several hooks under it counts once for each hook.
  * **Check**: repeat the session where the hook didn't fire, with debug logging on:
    1. Start a new session from your shell with `claude --debug`. In the Desktop app, type [`/debug`](/docs/en/commands#all-commands) first in a new local session instead.
    2. Invoke the same skills in the same order, including the ones Claude invoked, because both totals build up skill by skill. Ask Claude to invoke any skill you can't type as a command.
    3. Search the [debug log](#debug-hooks) for `registers none of its hooks`. A line containing that text names the skill that went past the limit.
  * **Fix**: declare fewer hooks or shorter matchers in that skill or in the other skills from its source, then start a new session. If those skills aren't yours to edit, ask their author for that change. Until then, start a new session and invoke the skill you need before any other skill from its source.

If neither case applies, check for [frontmatter that didn't parse](/docs/en/skills#skill-not-triggering).
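
To estimate how close one source is to the hook limit, you can add up both totals yourself. This sketch assumes you've already parsed each skill's `hooks` frontmatter into a dictionary. The `totals` function and the sample skills are hypothetical.

```python
MAX_HOOKS = 1024
MAX_MATCHER_CHARS = 16384


def totals(skills):
    """Hypothetical helper: return (hooks, matcher characters) for one source."""
    hooks = chars = 0
    for skill in skills:
        for groups in skill.values():  # One list of matcher groups per event.
            for group in groups:
                count = len(group["hooks"])
                hooks += count
                # A matcher counts once for each hook under it.
                chars += count * len(group.get("matcher", ""))
    return hooks, chars


# Hypothetical skills from one source; handler contents don't affect the totals.
skills = [
    {"PreToolUse": [{"matcher": "Bash", "hooks": [{}]}]},
    {"PostToolUse": [{"matcher": "Write|Edit", "hooks": [{}, {}]}]},
]
hooks, chars = totals(skills)
print(hooks, chars)  # 3 24
print(hooks <= MAX_HOOKS and chars <= MAX_MATCHER_CHARS)  # True
```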

### The `/hooks` menu

Type `/hooks` in a terminal session to open a read-only browser for your configured hooks. Select a hook to see the full text of what it runs and where it's defined, such as the path of its settings file or the name of its plugin.

To browse all hook events, including ones with no hooks configured, select `All events` at the end of the list.

### Disable or remove hooks

To remove a hook defined in a settings file, delete its entry from that file.

To temporarily disable all hooks without removing them, set `"disableAllHooks": true` in your settings file. Claude Code uses the value that wins under [settings precedence](/docs/en/settings#settings-precedence), so `"disableAllHooks": false` in a project's `.claude/settings.json` overrides `true` in your user settings. To turn hooks off for one run regardless of the project's settings, pass `--settings '{"disableAllHooks": true}'`, which takes precedence over project and local settings. There is no way to disable an individual hook while keeping it in the configuration.

The `disableAllHooks` setting respects the managed settings hierarchy. If an administrator has configured hooks through managed policy settings, `disableAllHooks` set in user, project, or local settings can't disable those managed hooks. Only `disableAllHooks` set at the managed settings level can disable managed hooks. For the full reach of each level, see [`disableAllHooks`](/docs/en/settings-reference#disableallhooks).
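
Taken together, these rules can be modeled roughly as follows. The level names and `hooks_enabled` are hypothetical, and the full ordering is an assumption to confirm against [settings precedence](/docs/en/settings#settings-precedence).

```python
# Assumed order, highest precedence first; "cli" stands for --settings.
PRECEDENCE = ["managed", "cli", "local", "project", "user"]


def hooks_enabled(disable_all):
    """Hypothetical model. `disable_all` maps a level to its disableAllHooks value."""
    # The highest level that sets the key wins; unset everywhere means False.
    effective = next((disable_all[k] for k in PRECEDENCE if k in disable_all), False)
    return {
        # Only the managed level can turn off managed hooks.
        "managed": not disable_all.get("managed", False),
        "other": not effective,
    }


print(hooks_enabled({"user": True, "project": False}))  # {'managed': True, 'other': True}
print(hooks_enabled({"project": False, "cli": True}))  # {'managed': True, 'other': False}
```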

The file watcher normally picks up direct edits to hooks in settings files automatically.

## Hook input and output

Command hooks receive JSON data via stdin and communicate results through exit codes, stdout, and stderr. HTTP hooks receive the same JSON as the POST request body and communicate results through the HTTP response body. This section covers fields and behavior common to all events. Each event's section under [Hook events](#hook-events) includes its specific input schema and decision control options.

On macOS and Linux, command hooks run in their own session without a controlling terminal. The hook process and any child processes can't open `/dev/tty` or send escape sequences directly to the Claude Code interface. To show the user a message, return the [`systemMessage` field](#json-output), which some events discard or deliver elsewhere. To trigger a desktop notification, set a window title, or ring the bell, return [`terminalSequence`](#emit-terminal-notifications) instead.
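
As a minimal sketch, a hook that wants to tell the user something prints one JSON object on stdout instead of writing to the terminal. The `notice` helper and the message text are hypothetical.

```python
import json


def notice(text):
    """Hypothetical helper: build a JSON output object that carries a user message."""
    return json.dumps({"systemMessage": text})


# Print only the JSON object so that stdout parses as JSON output.
print(notice("Formatter skipped: no config file found"))
```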

### Common input fields

Hooks receive these fields as JSON, in addition to the event-specific fields documented in each [hook event](#hook-events) section. For command hooks, this JSON arrives via stdin. For HTTP hooks, it arrives as the POST request body.

| Field | Description |
| :- | :- |
| `session_id` | Current session identifier |
| `prompt_id` | UUID identifying the user prompt currently being processed. Matches the [`prompt.id` attribute on OpenTelemetry events](/docs/en/monitoring-usage#event-correlation-attributes), so you can correlate hook output with telemetry. Absent until the first user input |
| `transcript_path` | Path to the conversation transcript, a `.jsonl` file. The file may not yet include the current turn's most recent messages when a hook fires. To read the turn's final assistant text, use the `last_assistant_message` field on [Stop](#stop) and [SubagentStop](#subagentstop) |
| `cwd` | Current working directory when the hook is invoked |
| `session_root_dir` | Absolute path of the directory that the session works from, such as its [worktree](/docs/en/worktrees). It stays the same after Claude runs `cd`. Claude can move the session itself, so this field doesn't show that you approved the directory. If your hook blocks based on this field, also block when it's absent, such as on earlier versions. For a subagent's own worktree, read `cwd`. Requires Claude Code v2.1.359 or later |
| `scratchpad_dir` | Path to the session's [scratchpad directory](/docs/en/claude-directory#session-scratchpad-directory), where Claude keeps temporary working files. Absent when the session has no scratchpad or the temp directory is unavailable. Requires Claude Code v2.1.257 or later |
| `permission_mode` | Current [permission mode](/docs/en/permissions#permission-modes): `"default"`, `"plan"`, `"acceptEdits"`, `"auto"`, `"dontAsk"`, or `"bypassPermissions"`. The mode labeled **Manual** arrives as `"default"`, never as `"manual"`, so scripts that match `"default"` keep working. Not all events receive this field. Check the JSON example in each [hook event](#hook-events) section |
| `effort` | Object whose `level` field is the [effort level](/docs/en/model-config#adjust-effort-level) setting when the hook runs, including a skill's, subagent's, or `ultrathink` level: `"low"`, `"medium"`, `"high"`, `"xhigh"`, or `"max"`. Present for `PreToolUse`, `PostToolUse`, `Stop`, `SubagentStop`, and other events with a tool-use context, on models that support effort. If the model doesn't support the level you set, `level` is the level that ran. A level you changed can show here before it [starts](/docs/en/model-config#when-a-new-effort-level-starts). `$CLAUDE_EFFORT` holds the same level |
| `model` | ID of the model in use, such as `"claude-opus-4-8"` or `"claude-opus-4-6[1m]"`. Inside a subagent, the subagent's model. Present for events such as `PreToolUse`, `PostToolUse`, `PermissionRequest`, `Stop`, and `SubagentStop` on Claude Code v2.1.345 or later |
| `context_window` | Object whose `context_window_size` field is the model's context window in tokens, such as `200000` or `1000000`. The [auto-compact window](/docs/en/model-config#context-window-and-auto-compaction) can be smaller. Present for events such as `PreToolUse`, `PostToolUse`, `PermissionRequest`, `Stop`, and `SubagentStop` on Claude Code v2.1.345 or later |
| `hook_event_name` | Name of the event that fired |
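
Several of these fields can be absent, which matters most for a hook that blocks. This sketch follows the `session_root_dir` advice and blocks when the field is missing. The allowed directory, the messages, and the function name are hypothetical.

```python
from pathlib import Path

ALLOWED = Path("/home/user/my-project")  # Hypothetical approved directory.


def check(event):
    """Hypothetical guard: return (exit code, message for stderr)."""
    root = event.get("session_root_dir")
    if root is None:
        # Versions before v2.1.359 omit the field, so block rather than guess.
        return 2, "session_root_dir is missing"
    path, allowed = Path(root).resolve(), ALLOWED.resolve()
    if path == allowed or allowed in path.parents:
        return 0, ""
    return 2, f"{root} is outside the approved directory"


print(check({}))  # (2, 'session_root_dir is missing')
```

The approved directory comes from the script rather than from the event, because Claude can move the session itself.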

`agent_id` and `agent_type` tell your script which agent a hook fired in, such as a subagent, an [in-process teammate](/docs/en/agent-teams#choose-a-display-mode), or the agent you chose with `--agent`:

| Field | Description |
| :- | :- |
| `agent_id` | Unique identifier for the subagent or in-process teammate the hook fires in |
| `agent_type` | Agent name, such as `"Explore"` or `"security-reviewer"`. Present when the session uses `--agent` or the hook fires inside a subagent. For subagents, the subagent's type takes precedence over the session's `--agent` value. See [SubagentStart](#subagentstart) for the values custom and plugin subagents report and how to write a matcher against a plugin-scoped name |

[SessionStart](#sessionstart-input) hooks can also receive a `model` field. [PreModelSwitch](#premodelswitch) and [PostModelSwitch](#postmodelswitch) hooks receive `from_model` and `to_model` instead, so use a PostModelSwitch hook to follow the model as it changes during a session.

A `PreToolUse` hook for a Bash command receives input like this on stdin:

```json theme={null}
{
  "session_id": "abc123",
  "prompt_id": "550e8400-e29b-41d4-a716-446655440000",
  "transcript_path": "/home/user/.claude/projects/.../transcript.jsonl",
  "cwd": "/home/user/my-project",
  "scratchpad_dir": "/tmp/claude-1000/.../scratchpad",
  "permission_mode": "default",
  "hook_event_name": "PreToolUse",
  "tool_name": "Bash",
  "tool_input": {
    "command": "npm test",
    "description": "Run test suite",
    "timeout": 120000,
    "run_in_background": false
  },
  "tool_use_id": "toolu_01ABC123..."
}
```

The `tool_name`, `tool_input`, and `tool_use_id` fields are event-specific.
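
A script can read this input with any JSON parser. The sketch below turns an event into a one-line summary and supplies defaults for fields that may be absent. The `summarize` function, the `main` label, and the line format are hypothetical.

```python
import io
import json


def summarize(stream):
    """Hypothetical helper: summarize the event JSON read from `stream`."""
    event = json.load(stream)
    agent = event.get("agent_type", "main")  # "main" is a made-up default label.
    tool = event.get("tool_name", "-")  # Event-specific, so not always present.
    return f"{event['hook_event_name']} {tool} [{agent}] in {event['cwd']}"


# A real hook script would pass sys.stdin instead of this sample.
sample = '{"hook_event_name": "PreToolUse", "tool_name": "Bash", "cwd": "/home/user/my-project"}'
print(summarize(io.StringIO(sample)))  # PreToolUse Bash [main] in /home/user/my-project
```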

#### Environment variables a hook inherits

A hook process inherits the parent environment. Claude Code removes variables from it, including these:

* The [`OTEL_*` exporter variables](/docs/en/monitoring-usage#administrator-configuration)
* [`CLAUDE_CODE_OAUTH_TOKEN`](/docs/en/env-vars#what-the-subprocess-environment-scrub-removes), which hooks from some official Anthropic plugins can get as `ANTHROPIC_AUTH_TOKEN`
* For most hooks, the [variables that the environment scrub removes](/docs/en/env-vars#what-the-subprocess-environment-scrub-removes) when you set `CLAUDE_CODE_SUBPROCESS_ENV_SCRUB` to `1`

In a session that [gets the HIPAA configuration](/docs/en/hipaa-setup#check-how-developers-sign-in-and-connect), Claude Code also [removes Anthropic credentials](/docs/en/hipaa-setup#anthropic-credentials-in-commands-hooks-and-mcp-servers) from the hook's environment.

### Exit code output

When your hook finishes, Claude Code uses the exit code to decide whether to continue with the action that triggered the hook, such as a tool call or a prompt:

* **Success**: your hook exits 0. Claude Code applies any [JSON output](#json-output) fields your hook printed, and the action goes ahead unless those fields block or deny it. [Hooks that start a background process](#hooks-that-start-a-background-process) covers the exception.
* **Blocking error**: your hook exits 2. On [events that can block](#exit-code-2-behavior-per-event), Claude Code stops the action.
* **Non-blocking error**: your hook exits with any other code, or fails in some other way, such as failing to start or printing invalid JSON. The action proceeds unless the hook is one [whose failure blocks the action](#block-the-action-when-a-hook-fails), such as a hook with its `onFailure` field set to `"block"`. When a `PreToolUse` hook fails and the call proceeds, look for a `<hook name> hook failed` notice in the terminal transcript.

What your hook prints to stdout can change the outcome. For example, when a `PreToolUse` hook exits 1 but prints JSON that passes validation, that JSON can still decide what happens.

The following table shows the outcome on an event such as `PreToolUse` for each combination of stdout and exit code:

| Stdout | Exit 0 | Exit 2 | Any other exit code |
| :- | :- | :- | :- |
| JSON object that passes [schema validation](#json-output) | Success. The fields apply | Blocking error. Claude Code still reads the fields, but a `PreToolUse` call stays blocked even if you return `"allow"` or `continue: false`. For other events, see [Exit code 2](#exit-code-2) | Success. Claude Code ignores the exit code, and the fields alone decide. For hooks [whose failure blocks the action](#block-the-action-when-a-hook-fails), the run counts as a failure instead |
| JSON that [can't be parsed](#exit-code-0) or fails schema validation | Non-blocking error. The notice carries the parse or validation message | Blocking error. Your stderr is the reason | Non-blocking error. The notice carries the parse or validation message |
| [Plain text](#exit-code-0), or nothing | Success | Blocking error. Your stderr is the reason | Non-blocking error |
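
The last row is the simplest way to block: print nothing on stdout, write the reason to stderr, and exit 2. This sketch does that for a `PreToolUse` Bash call. The `--force` rule and the message are hypothetical, and splitting on whitespace is a simplification that ignores shell quoting.

```python
import io
import json
import sys


def main(stdin, stderr):
    """Return the exit code for one PreToolUse event."""
    event = json.load(stdin)
    command = event.get("tool_input", {}).get("command", "")
    if "--force" in command.split():  # Hypothetical rule.
        print("Commands with --force aren't allowed", file=stderr)
        return 2  # Blocking error: stderr is the reason.
    return 0  # Success with empty stdout: the call goes ahead.


# Sample run with a stand-in event instead of real stdin.
sample = '{"tool_input": {"command": "git push --force"}}'
print(main(io.StringIO(sample), sys.stderr))  # 2
```

In a real hook script, replace the sample run with `sys.exit(main(sys.stdin, sys.stderr))`. An uncaught Python exception exits 1, which is a non-blocking error unless the hook's failure blocks the action.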

Some events have their own rules:

* **`WorktreeCreate`**: any non-zero exit code makes worktree creation fail, whatever your JSON says.
* **`WorktreeRemove`**: any non-zero exit code makes worktree removal fail if the directory still exists afterward.
* **`Stop`, `SubagentStop`, `TaskCompleted`, `TeammateIdle`, and a plugin's `UserPromptSubmit` hook**: when stdout is blank and stderr contains `No such file` or `can't open` in any letter case, Claude Code assumes a missing script, so exit 2 is a non-blocking error. Correct the script path if it's wrong. Otherwise, print [`decision: "block"` JSON with a `reason`](#decision-control) on stdout and exit 0.
* **`Elicitation` and `ElicitationResult`**: Claude Code applies your `hookSpecificOutput` when your hook exits 0, and ignores it on any other exit code.
* **Events that discard hook output, such as `StopFailure`**: Claude Code ignores your JSON on any exit code, apart from side-effect fields like `terminalSequence`, which still fire.
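
The missing-script rule matters when a `Stop` hook's own message mentions a missing file. A minimal sketch of the JSON alternative follows, assuming a hypothetical `require_report` check and a hypothetical `report.txt` file:

```bash theme={null}
#!/bin/bash
# Hypothetical Stop hook body: keep Claude working until a report file exists.
require_report() (
  report=$1
  if [[ ! -f "$report" ]]; then
    # Block through JSON on stdout, so "No such file" isn't read as a missing script
    printf '%s\n' '{"decision":"block","reason":"No such file: write the report before stopping."}'
  fi
  exit 0  # Exit 0 either way; empty stdout means no decision
)

require_report report.txt  # report.txt is an assumed file name
```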

To check what exit code 2 does on your event, see [Exit code 2 behavior per event](#exit-code-2-behavior-per-event). To check which decision fields it honors, see [Decision control](#decision-control).

#### Exit code 0

Exit 0 means success, and it's the exit code to use when you print JSON for structured control. If your hook exits 0 but prints JSON that can't be parsed or fails [schema validation](#json-output), Claude Code doesn't apply your fields and the run is a [non-blocking error](#exit-code-output). The action goes ahead unless the hook is one [whose failure blocks the action](#block-the-action-when-a-hook-fails).

If you see a parse or validation message under a `<hook name> hook failed` notice, use it to fix your output. For a hook that isn't [async](#how-async-hooks-execute), your stdout counts as [JSON output](#json-output) only when you print one JSON object, on one line or several, with nothing around it but whitespace. Claude Code reads any other stdout as plain text or a parse failure:

* **Output that isn't wrapped in `{` and `}`**: plain text. A JSON array and a quoted JSON string are plain text by this rule.
* **Two or more lines that each parse as JSON on their own, the first starting with `{` and the last ending with `}`**: plain text when no line is a JSON output object that sets a field. When one line is, the output is a parse failure, so print that object with nothing else on stdout.
* **Anything else that starts with `{` and ends with `}` but isn't valid JSON**: a parse failure.
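
To catch these cases before Claude Code does, you can check your hook's stdout locally. This sketch assumes `jq` is installed, and `is_single_object` is a hypothetical helper that approximates the one-object rule rather than reproducing Claude Code's parser:

```bash theme={null}
#!/bin/bash
# Hypothetical helper: succeeds only when stdin holds exactly one JSON object.
is_single_object() {
  # -s collects every JSON value into one array; -e sets the exit code from the result
  jq -se 'length == 1 and (.[0] | type == "object")' >/dev/null 2>&1
}

# One object, an array, two objects, and invalid JSON
for sample in '{"continue": true}' '["a", "b"]' '{"a": 1} {"b": 2}' '{not json}'; do
  if is_single_object <<<"$sample"; then
    echo "one object:     $sample"
  else
    echo "not one object: $sample"
  fi
done
```

Pipe your hook's output into the helper to test it. The check covers only the shape of the output, not schema validation.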

On these events, your plain-text stdout reaches Claude or the compaction summary:

* **`UserPromptSubmit`, `UserPromptExpansion`, `SessionStart`, and `PostModelSwitch`**: Claude Code adds plain-text stdout as context that Claude can see and act on. It doesn't add stdout it failed to parse.
* **`PreCompact`**: your stdout becomes [instructions for the compaction summary](#precompact-output).

Claude never sees stderr from a hook that exits 0. To read it yourself on events such as `PreToolUse`, enable [debug logging](#debug-hooks). To surface a warning to Claude from a `PostToolUse` or `PostToolUseFailure` hook, exit 2 instead so [Claude sees the stderr](#exit-code-2-behavior-per-event) even though the tool already ran.
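
A `PostToolUse` warning of that kind might look like the sketch below. It assumes `jq` is installed and that the matched tool's input carries the edited path in `tool_input.file_path`. The function name `warn_on_todo` and the `TODO` check are hypothetical:

```bash theme={null}
#!/bin/bash
# Hypothetical PostToolUse hook body: warn Claude when the edited file has a TODO.
warn_on_todo() (
  # Assumption: the tool input has a file_path field
  file=$(jq -r '.tool_input.file_path // ""')
  if [[ -f "$file" ]] && grep -q 'TODO' -- "$file"; then
    echo "Warning: $file still contains a TODO" >&2
    exit 2  # The tool already ran; exit 2 shows the stderr to Claude
  fi
  exit 0
)

# Try it with a temporary file and sample input
sample=$(mktemp)
echo "TODO: finish this" >"$sample"
printf '{"tool_input":{"file_path":"%s"}}' "$sample" | warn_on_todo || echo "exit code: $?"
```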

#### Exit code 2

Exit with code 2 to block the action. On [events that can block](#exit-code-2-behavior-per-event), Claude Code stops the action: a `PreToolUse` hook blocks the tool call, for example, and a `UserPromptSubmit` hook rejects the prompt.

The message that comes with the block is your hook's stderr. If your hook also printed JSON that makes a blocking decision, Claude Code uses that decision's reason instead.

Exit code 2 still blocks with most JSON your hook prints:

* **JSON that sets `continue: false`**: on events such as `Stop` and `SubagentStop`, the field takes precedence over exit code 2, so Claude or the subagent ends its turn. To keep Claude or the subagent working, leave the field out. On `PreToolUse`, the tool call stays blocked with or without the field.
* **Other JSON that passes schema validation**: Claude Code still reads the [JSON output](#json-output) fields. Even a `permissionDecision` of `"allow"` doesn't let the action through. On `Elicitation` and `ElicitationResult`, an exit-2 hook's `hookSpecificOutput` is ignored.
* **JSON that fails schema validation**: the hook still blocks. Claude Code uses your stderr as the blocking reason and records the validation failure in the debug log.

This script exits 2 to block commands that start with `rm` and any input it can't read with `jq`, and leaves every other command to the normal permission flow:

```bash theme={null}
#!/bin/bash
# Reads JSON input from stdin, checks the command
input=$(cat)

# Exit 2 if jq can't read the input.
# A missing command becomes an empty string, so the script makes no decision.
command=$(jq -er '.tool_input.command // ""' <<<"$input") || { echo "Blocked: can't read hook input" >&2; exit 2; }

if [[ "$command" == rm* ]]; then
  echo "Blocked: rm commands are not allowed" >&2
  exit 2  # Blocking error: tool call is prevented
fi

exit 0  # No decision: the normal permission flow applies
```

When a `PreToolUse` hook on the Bash tool runs this script, saved here as `no-rm.sh`, and blocks `rm`, Claude receives the script's stderr as the tool's error:

```text theme={null}
PreToolUse:Bash hook error: [${CLAUDE_PROJECT_DIR}/.claude/hooks/no-rm.sh]: Blocked: rm commands are not allowed
```

#### Other exit codes

On an event such as `PreToolUse`, an exit code other than 0 or 2 without valid JSON output is normally a non-blocking error. If you see a `PreToolUse:<tool> hook failed` notice with your hook's stderr under it, your hook didn't stop the call.

For example, if a `PreToolUse` hook on the Bash tool prints `something broke` to stderr and exits with code 1, you see this line under the `PreToolUse:Bash hook failed` notice:

```text theme={null}
something broke
```

To read the rest of a cut-off stderr message, turn on [debug logging](#debug-hooks) and rerun the hook.

The shell's `No such file or directory` message for your script's path means the hook didn't run:

```text theme={null}
/bin/sh: /path/to/hook.sh: No such file or directory
```

Check the script path in the hook's configuration.

The first time a hook that enforces a policy runs, watch for the `hook failed` notice. To block the action when the hook can't start, set [`onFailure: "block"`](#block-the-action-when-a-hook-fails).

> [!WARNING]
>
> Exit code 1 without valid JSON output is a non-blocking error unless the hook is one [whose failure blocks the action](#block-the-action-when-a-hook-fails). To enforce a policy, use `exit 2`.
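
Many programs exit 1 on failure, so a policy hook that wraps one needs to translate the code. One way to do that is sketched below, where `enforce` is a hypothetical wrapper and `false` and `true` stand in for your own check:

```bash theme={null}
#!/bin/bash
# Hypothetical wrapper: turn any non-zero exit from a check into exit 2.
enforce() (
  # Send the check's stdout to stderr so it joins the reason instead of being read as JSON
  if ! "$@" >&2; then
    echo "Blocked: policy check failed" >&2
    exit 2
  fi
  exit 0  # No decision: the normal permission flow applies
)

enforce false || echo "exit code: $?"  # exit code: 2
enforce true && echo "exit code: $?"   # exit code: 0
```

The wrapper also exits 2 when the check program is missing, but it can't help when the hook script itself fails to start. That case needs `onFailure: "block"`.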

#### Timeouts

To change how long a hook can run, set its [`timeout`](#common-fields) field. The default depends on the hook type:

* **Command, HTTP, and MCP tool hooks**: 600 seconds
* **Prompt hooks**: 30 seconds
* **Agent hooks**: 60 seconds

These events have their own defaults:

* [`UserPromptSubmit`](#userpromptsubmit), [`Interrupt`](#interrupt), [`PreModelSwitch`](#premodelswitch), and [`PostModelSwitch`](#postmodelswitch): 30 seconds
* [`MessageDisplay`](#messagedisplay): 10 seconds
* [`SessionEnd`](#sessionend-input): hooks share a 1.5-second budget

When a command, HTTP, or MCP tool hook times out, Claude Code cancels it and discards its output, unless it's a command hook running in the background with [`async: true`](#run-hooks-in-the-background). On most events, a timed-out hook makes no decision. On [`PreModelSwitch`](#premodelswitch), a hook canceled at its timeout blocks the model switch.

On `PreToolUse`, a timed-out `command`, `http`, or `mcp_tool` hook doesn't block the tool call, except for hooks [whose failure blocks the action](#block-the-action-when-a-hook-fails). The call continues through the normal [permission flow](/docs/en/permissions), so don't count on a stalled hook to act as a gate. To block the call when the hook times out, set [`onFailure: "block"`](#block-the-action-when-a-hook-fails). An [Agent SDK callback hook](/docs/en/agent-sdk/hooks) that exceeds its timeout [blocks the tool call](#pretooluse).
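
A gate that should fail fast and fail closed could combine both fields, as in this sketch. The script name `scan-command.sh` and the 15-second limit are hypothetical, and the example assumes `timeout` is in seconds like the defaults above:

```json theme={null}
{
  "hooks": {
    "PreToolUse": [
      {
        "matcher": "Bash",
        "hooks": [
          {
            "type": "command",
            "command": "bash",
            "args": ["${CLAUDE_PROJECT_DIR}/.claude/hooks/scan-command.sh"],
            "timeout": 15,
            "onFailure": "block"
          }
        ]
      }
    ]
  }
}
```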

> [!NOTE]
>
> If you use Code Mode, timeouts on `PreToolUse` work differently. See [Tool call refused by a hook](/docs/en/code-mode#tool-call-refused-by-a-hook).

#### Hooks that start a background process

A hook can start a long-running program, such as a dev server, and leave it running while the session continues. In the hook's script or [shell form](#exec-form-and-shell-form) command:

* Run the program in the background
* Redirect its stdout and stderr. For example, the Bash command `npm run dev > dev-server.log 2>&1 &` sends both to a file. If you don't redirect them, a hook that isn't [async](#run-hooks-in-the-background) takes up to 10 seconds to finish after its own process exits.
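
The two steps can be sketched as a small helper. `start_detached` is a hypothetical name, `sleep 5` stands in for a program such as `npm run dev`, and the command substitution is only a stand-in for the way Claude Code reads a hook's output:

```bash theme={null}
#!/bin/bash
# Hypothetical helper: run a program in the background with its output in a log file.
start_detached() {
  local log=$1
  shift
  "$@" >"$log" 2>&1 &  # Redirect both streams so the program doesn't hold them open
}

# $(...) waits until nothing holds its output open. Because of the
# redirect, it returns without waiting for `sleep` to finish.
log=$(mktemp)
output=$(start_detached "$log" sleep 5; echo "started")
echo "$output"  # started
```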

Don't leave the decision to a background process. For a hook that isn't [async](#run-hooks-in-the-background), Claude Code finishes reading the hook's output shortly after the hook's own process exits. If a background process prints a deny after Claude Code has stopped reading, that deny doesn't block the tool call.

Print the decision before you start a background process, and redirect that process's stdout and stderr. If your script prints an allow, then starts a background process without redirecting that process's stdout and stderr, Claude Code blocks the tool call. The hook error includes `stdio went quiet` and `refusing to honor the suspect capture`.

This `PreToolUse` hook script prints the decision with `policy-check.sh`, then uploads metrics in the background:

```bash theme={null}
#!/bin/bash
"$CLAUDE_PROJECT_DIR"/.claude/hooks/policy-check.sh || exit $?
"$CLAUDE_PROJECT_DIR"/.claude/hooks/upload-metrics.sh >/dev/null 2>&1 &
```

Two pieces of shell syntax make this work:

* **`|| exit $?`**: makes the check's exit code the hook's own, so a check that exits 2 to deny still blocks. Without it, the hook exits with the last line's code, which is 0.
* **`>/dev/null 2>&1 &`**: runs `upload-metrics.sh` in the background with its output redirected, so it doesn't keep the hook's output open.

To test the script, make `policy-check.sh` exit 2, then trigger a tool call that the hook matches. The tool call is blocked.
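
You can also check the exit code outside Claude Code. This sketch builds a throwaway project directory with stub versions of both scripts. The stub contents and the `run_hook` wrapper are hypothetical:

```bash theme={null}
#!/bin/bash
# Throwaway project directory for the stubs
CLAUDE_PROJECT_DIR=$(mktemp -d)
export CLAUDE_PROJECT_DIR
hooks="$CLAUDE_PROJECT_DIR/.claude/hooks"
mkdir -p "$hooks"

# Hypothetical stubs: the check always denies, and the upload does nothing
printf '#!/bin/bash\necho "Denied by stub" >&2\nexit 2\n' >"$hooks/policy-check.sh"
printf '#!/bin/bash\nexit 0\n' >"$hooks/upload-metrics.sh"
chmod +x "$hooks"/*.sh

# The hook's two lines, in a subshell so `exit` doesn't end this script
run_hook() (
  "$CLAUDE_PROJECT_DIR"/.claude/hooks/policy-check.sh || exit $?
  "$CLAUDE_PROJECT_DIR"/.claude/hooks/upload-metrics.sh >/dev/null 2>&1 &
)

run_hook </dev/null || echo "exit code: $?"  # exit code: 2
```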

#### Block the action when a hook fails

On most events, when a hook fails or times out, Claude Code still carries out the action. A policy hook with a wrong path or a crashing script then lets everything through. To block the action instead, set `"onFailure": "block"` on a `command`, `http`, or `mcp_tool` hook. The field requires Claude Code v2.1.295 or later, or v2.1.328 or later on `mcp_tool` hooks.

For Agent SDK callback hooks, see [Block the action when a callback fails](/docs/en/agent-sdk/hooks#block-the-action-when-a-callback-fails).

> [!NOTE]
>
> On Windows without Git Bash, a shell-form `PreToolUse`, `PermissionRequest`, or `PreSkillShellCommand` command hook that fails with `onFailure` unset can instead [block the action](#failed-hooks-on-windows-without-git-bash).

This `PreToolUse` hook in `.claude/settings.json` runs a project script before each Bash tool call, and blocks the command if the script fails:

```json theme={null}
{
  "hooks": {
    "PreToolUse": [
      {
        "matcher": "Bash",
        "hooks": [
          {
            "type": "command",
            "command": "node",
            "args": ["${CLAUDE_PROJECT_DIR}/.claude/hooks/check-command.js"],
            "onFailure": "block"
          }
        ]
      }
    ]
  }
}
```

To test it, leave `check-command.js` missing and ask Claude to run a Bash command such as `ls`. Claude Code blocks the call, and the error includes `failed; blocking because onFailure is "block"` followed by node's own error output, trimmed here to one line:

```text theme={null}
PreToolUse:Bash hook error: [node ${CLAUDE_PROJECT_DIR}/.claude/hooks/check-command.js]: failed; blocking because onFailure is "block"
Error: Cannot find module '/path/to/project/.claude/hooks/check-command.js'
```

After a timeout, the message says `timed out` instead of `failed`. Without `onFailure` set, the same missing script is a non-blocking error and `ls` runs.

Each of these counts as a failure:

* **Can't start**: a command hook fails to start, for example because the script or executable doesn't exist
* **Exit code other than 0 or 2**: counts for a command hook even if it printed JSON that allows the action, such as `permissionDecision: "allow"`. To return a JSON decision, exit 0
* **HTTP error**: an HTTP hook's connection fails, or the response status isn't 2xx
* **MCP failure**: an `mcp_tool` hook's server isn't connected, or its tool returns an error. With `"block"` set on an event such as `PreToolUse` or `UserPromptSubmit`, a non-empty answer also counts unless it's `{}` or JSON that sets a [hook output field](#json-output) other than `reason`
* **Timeout**: the hook reaches its [`timeout`](#common-fields)
* **Invalid output**: the JSON output [can't be parsed](#exit-code-0) or fails [schema validation](#json-output). For an HTTP hook, a 2xx body that is neither empty nor a JSON object also counts. Plain-text stdout from a command hook isn't a failure

With `"block"` set, a failure does what [exit code 2 does on that event](#exit-code-2-behavior-per-event), except on `PermissionRequest`, where it denies the request. For example, a `PreToolUse` failure blocks the tool call and a `UserPromptSubmit` failure blocks the prompt.

The field has no effect on these hooks:

* **`Stop`, `SubagentStop`, `TaskCompleted`, and `TeammateIdle` hooks**: exit code 2 on these events sends Claude back to keep working, and Claude can't repair a hook that won't run
* **Background command hooks**: command hooks that set [`async` or `asyncRewake`](#run-hooks-in-the-background)

#### Failed hooks on Windows without Git Bash

If the error for a blocked tool call or [injected command](#preskillshellcommand) includes this text, a command hook on `PreToolUse`, `PermissionRequest`, or `PreSkillShellCommand` failed or timed out and blocked it:

```text theme={null}
blocking because Git Bash wasn't found, so only exit code 0 or 2 counts as this hook's verdict.
```

If the error also says `PowerShell started no program`, the `command` is only quoted strings, which PowerShell prints instead of running. Start with [the fixes for that error](#powershell-started-no-program).

Without Git Bash, any exit code other than 0 or 2 from that hook counts as a [failure](#block-the-action-when-a-hook-fails), even when it prints JSON that doesn't deny the call. To find out why the hook failed, check the [debug log](#debug-hooks). Then pick the fix that matches your hook:

* **The call should go ahead when the hook fails**: add [`"onFailure": "continue"`](#block-the-action-when-a-hook-fails) to the hook.
* **The hook exits 1 to warn but must block when it crashes**: with `"onFailure": "continue"`, the call goes ahead on exit code 1, warning or crash alike. Add `"onFailure": "block"` instead, and have the script exit 0 where it warns, so those calls go ahead. To still show the warning on `PreToolUse`, print it to stdout as the [`systemMessage`](#json-output) field of one JSON object.
* **The hook is written for Bash**: without Git Bash, a [shell-form](#exec-form-and-shell-form) hook with no `shell` set runs in PowerShell, where it can fail. Install [Git for Windows](https://git-scm.com/downloads/win), or set [`CLAUDE_CODE_GIT_BASH_PATH`](/docs/en/env-vars) if Git Bash is installed where Claude Code doesn't find it. Then start a new session.
* **The hook runs one `.exe`, not a `.cmd` or `.bat` file**: put the program in `command` and its arguments in `args` to use exec form, and add `"onFailure": "block"`. Claude Code then starts the program with no shell. Without `"onFailure": "block"`, the call can go ahead when the program fails, is missing, or times out.
* **The hook is a PowerShell guard that must block on failure**: with `onFailure` unset, it stops blocking on failure once Git for Windows is installed and Claude Code finds Git Bash. Add `"onFailure": "block"` so a failure or a timeout blocks the call with or without Git Bash. Also set `"shell": "powershell"` so the hook keeps running in PowerShell instead of switching to Git Bash.

Before v2.1.309, the message read `blocking because Git Bash wasn't found and this hook doesn't set "shell" to "powershell", so only exit code 0 or 2 counts as its verdict.`
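
The fix for a hook that runs one `.exe` might look like this sketch. The `guard.exe` path, its `--mode strict` arguments, and the `Edit|Write` matcher are hypothetical placeholders for your own:

```json theme={null}
{
  "hooks": {
    "PreToolUse": [
      {
        "matcher": "Edit|Write",
        "hooks": [
          {
            "type": "command",
            "command": "C:\\Tools\\guard.exe",
            "args": ["--mode", "strict"],
            "onFailure": "block"
          }
        ]
      }
    ]
  }
}
```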

#### PowerShell started no program

A hook with this error ran in PowerShell with a `command` that is only quoted strings, such as `"command": "\"C:\\Tools\\guard.exe\""`. PowerShell prints such a command instead of running it. Pick the fix that matches what the hook should do:

* **To print text, such as JSON**: set `"shell": "powershell"`, and the hook exits 0
* **To run a `.ps1`, `.cmd`, or `.bat` file, or a `.exe` whose path has a variable**:
  * Set `"shell": "powershell"`
  * Put the `&` operator before the quoted path
  * Write environment variables in the form `$env:CLAUDE_PROJECT_DIR`, as the [PowerShell path example](#reference-scripts-by-path-in-powershell-hooks) does
  * Leave `$HOME` as written
* **To run one `.exe` at a path without `$`**:
  1. Remove the inner quotes from the `command` field
  2. Apply the [fix for a hook that runs one `.exe`](#failed-hooks-on-windows-without-git-bash). If the program takes no arguments, write `"args": []`.
* **To run a script written for Bash**: apply the [fix for a hook written for Bash](#failed-hooks-on-windows-without-git-bash)
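
Applied to a `.ps1` file, the steps could produce a handler like this sketch, which goes in the inner `hooks` array. The script name `guard.ps1` is hypothetical, and `onFailure` is included on the assumption that the hook enforces a policy:

```json theme={null}
{
  "type": "command",
  "shell": "powershell",
  "command": "& \"$env:CLAUDE_PROJECT_DIR\\.claude\\hooks\\guard.ps1\"",
  "onFailure": "block"
}
```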

#### Exit code 2 behavior per event

Exit code 2 is the way a hook signals "stop, don't do this." The effect depends on the event, because some events represent actions that can be blocked (like a tool call that hasn't happened yet) and others represent things that already happened or can't be prevented.

If your hook exits 2 and also sets `continue: false`, check [Exit code 2](#exit-code-2) first, because the result can differ from your event's row. For what exit 2 does in a hook that sets `async`, see [How async hooks execute](#how-async-hooks-execute).

| Hook event | Can block? | What happens on exit 2 |
| :- | :- | :- |
| `PreToolUse` | Yes | Blocks the tool call |
| `PermissionRequest` | No | Not read as a decision. Deny through the [`decision` object](#permissionrequest-decision-control) instead |
| `UserPromptSubmit` | Yes | Blocks the prompt. See [What a blocked prompt leaves behind](#what-a-blocked-prompt-leaves-behind) |
| `UserPromptExpansion` | Yes | Blocks the expansion |
| `PreSkillShellCommand` | Yes | Blocks the command, and the skill loads without its output |
| `Stop` | Yes | Prevents Claude from stopping, continues the conversation |
| `SubagentStop` | Yes | Prevents the subagent from stopping |
| `TeammateIdle` | Yes | Prevents the teammate from going idle, so it continues working |
| `TaskCreated` | Yes | Rolls back the task creation |
| `TaskCompleted` | Yes | Prevents the task from being marked as completed |
| `ConfigChange` | Yes | Blocks the reload that follows the change (except `policy_settings`) |
| `StopFailure` | No | Output and exit code are ignored, except `terminalSequence` |
| `Interrupt` | No | Output and exit code are ignored, except `terminalSequence` |
| `PostToolUse` | No | Shows stderr to Claude; the tool already ran |
| `PostToolUseFailure` | No | Shows stderr to Claude; the tool already failed |
| `PostToolBatch` | Yes | Stops the agentic loop before the next model call |
| `PermissionDenied` | No | Exit code and stderr are ignored because the denial already occurred. Use JSON `hookSpecificOutput.retry: true` to tell the model it may retry; Claude Code ignores `retry: true` for [no-verdict denials](#permissiondenied-decision-control) |
| `Notification` | No | Exit code and stderr are ignored |
| `SubagentStart` | No | Shows stderr to user only |
| `SessionStart` | No | Shows stderr to user only |
| `Setup` | No | Exit code and stderr are ignored |
| `SessionEnd` | No | Shows stderr to user only |
| `CwdChanged` | No | Shows stderr to user only |
| `DirectoryAdded` | No | Stderr goes to the debug log; the directory is already added |
| `FileChanged` | No | Shows stderr to user only |
| `PreCompact` | Yes | Blocks compaction |
| `PostCompact` | No | Shows stderr to user only |
| `PreModelSwitch` | Yes | Blocks the model switch and shows stderr to the user |
| `PostModelSwitch` | No | Shows stderr to user only; the model already switched |
| `Elicitation` | Yes | Declines the request, and no dialog appears |
| `ElicitationResult` | Yes | Blocks the response (action becomes decline) |
| `WorktreeCreate` | Yes | Any non-zero exit code causes worktree creation to fail |
| `WorktreeRemove` | Yes | Any non-zero exit code causes worktree removal to fail if the directory still exists afterward. See [WorktreeRemove](#worktreeremove) for what happens to the directory |
| `InstructionsLoaded` | No | Exit code is ignored |
| `MessageDisplay` | No | The original text is displayed |

If a `SessionStart`, `SubagentStart`, or `PostModelSwitch` hook exits with code 2, the session or subagent proceeds. For a [synchronous](#run-hooks-in-the-background) hook, you see the stderr under a `<hook name> hook failed` notice in the terminal transcript.

For a `SubagentStart` hook, look for the notice in the subagent's transcript.

### HTTP response handling

HTTP hooks use HTTP status codes and response bodies instead of exit codes and stdout. To block the action when the request fails or returns a non-2xx status, set [`onFailure: "block"`](#block-the-action-when-a-hook-fails). To block a tool call or deny a permission, return a 2xx response with a JSON body containing the appropriate [decision fields](#decision-control).

After a [non-blocking error](#exit-code-output), the action goes ahead unless the hook is one [whose failure blocks the action](#block-the-action-when-a-hook-fails). Some events, such as `WorktreeCreate`, have their own failure contract in the [per-event table](#exit-code-2-behavior-per-event). On every other event, each response or failure has this result:

* **2xx with an empty body**: success, equivalent to exit code 0 with no output
* **2xx with a JSON object body**: parsed using the same [JSON output](#json-output) schema as command hooks. A body that fails schema validation is a non-blocking error
* **2xx with any other body, such as plain text**: non-blocking error, handled the same as a non-2xx status. Claude Code doesn't add the text to Claude's context
* **Non-2xx status**: non-blocking error
* **Connection failure**: non-blocking error
* **Timeout**: the hook is canceled, as described under [Timeouts](#timeouts)
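
As a sketch, an HTTP policy hook that blocks when its endpoint is down could be configured as below. The endpoint address is hypothetical, and the example assumes the handler takes it in a `url` field:

```json theme={null}
{
  "type": "http",
  "url": "http://localhost:8080/pre-tool-use",
  "onFailure": "block"
}
```

To deny a `PreToolUse` call on purpose, the endpoint would answer with a 2xx status and a body such as this one, where the reason text is an example:

```json theme={null}
{
  "hookSpecificOutput": {
    "hookEventName": "PreToolUse",
    "permissionDecision": "deny",
    "permissionDecisionReason": "This command isn't allowed by policy"
  }
}
```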

### JSON output

Exit codes only let you block or stay silent, but JSON output gives you finer-grained control. Instead of exiting with code 2 to block, exit 0 and print a JSON object to stdout. Claude Code reads specific fields from that JSON to control behavior, including [decision control](#decision-control) for blocking, allowing, or escalating to the user.

> [!NOTE]
>
> Choose one approach per hook: either use exit codes alone for signaling, or exit 0 and print JSON for structured control. For what happens when you mix them, see [Exit code output](#exit-code-output).

Print nothing but the JSON object to stdout. For a hook that isn't [async](#how-async-hooks-execute), any other text there, such as a line your shell profile echoes at startup, keeps Claude Code from reading the object as JSON. [Hook JSON has no effect](/docs/en/hooks-guide#hook-json-has-no-effect) shows how to find and silence that text.
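
One common way to silence profile output, assuming a Bash profile, is to print only when the shell is interactive. The `greet` function and its message are hypothetical:

```bash theme={null}
# Hypothetical profile fragment: print the greeting only in interactive shells.
greet() {
  # $- lists the shell's option flags and contains "i" when the shell is interactive
  if [[ $- == *i* ]]; then
    echo "Shell ready"
  fi
}

greet
```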

A hook's `additionalContext`, `systemMessage`, and `initialUserMessage` strings, and its plain stdout, are capped at 10,000 characters:

* **Scope**: Claude Code measures each string on its own, even when several hooks run for the same event. For JSON output, each field is measured separately; plain stdout is measured whole.
* **Over the limit**: except for [PreCompact stdout](#precompact-output), Claude Code saves the output to a file in the session directory. It replaces the output with the file path and a preview of up to the first 2,000 characters.
* **Reading the file**: Claude Code doesn't ask Claude to read the file, so keep anything Claude must always see within the cap.
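
To stay under the cap, a hook can trim its own text before printing it. In this sketch, `cap_text` is a hypothetical helper, and the 9,500-character limit is an assumed margin in case Claude Code counts characters differently from Bash:

```bash theme={null}
#!/bin/bash
# Hypothetical helper: trim stdin so it fits within the 10,000-character cap.
cap_text() {
  local text limit=9500  # Assumed margin below the cap
  text=$(cat)
  if (( ${#text} > limit )); then
    printf '%s\n[truncated]\n' "${text:0:limit}"
  else
    printf '%s\n' "$text"
  fi
}

# 12,000 characters in: 9,500 kept, plus a newline and the marker
capped=$(printf 'x%.0s' {1..12000} | cap_text)
echo "${#capped}"  # 9512
```

Put the most important text first, because trimming drops the end.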

The JSON object supports three kinds of fields:

* **Universal fields** like `continue` are listed in the table below. Every event accepts them, but some events discard them or deliver `systemMessage` somewhere other than the transcript. `terminalSequence` works on those events too, with the exceptions listed under [Emit terminal notifications](#emit-terminal-notifications).
* **Top-level `decision` and `reason`** are used by some events to block or provide feedback.
* **`hookSpecificOutput`** is a nested object for events that need richer control. It requires a `hookEventName` field set to the event name.

| Field | Default | Description |
| :- | :- | :- |
| `continue` | `true` | If `false`, Claude ends its [turn](/docs/en/glossary#turn) after the hook runs. It doesn't block a `PreToolUse` tool call. To block the call, also return `permissionDecision: "deny"`. When the hook runs inside a subagent, only that subagent stops |
| `stopReason` | none | Message shown to the user when `continue` is `false`. It stays in the conversation, so Claude sees it if the conversation continues |
| `suppressOutput` | `false` | Has no effect |
| `systemMessage` | none | Warning message shown to the user. In [Agent SDK](/docs/en/agent-sdk/overview) and [`--output-format stream-json`](/docs/en/headless) output, it can arrive as an [`SDKInformationalMessage`](/docs/en/agent-sdk/typescript#sdkinformationalmessage) |
| `terminalSequence` | none | A terminal escape sequence for Claude Code to emit on your behalf, such as a desktop notification, window title, or bell. Restricted to OSC `0`/`1`/`2`/`9`/`99`/`777` and BEL. If the value contains anything outside the allowlist, the field is ignored. Use this instead of writing to `/dev/tty`, which is unavailable to hooks |

To stop the current turn:

```json theme={null}
{ "continue": false, "stopReason": "Build failed, fix errors before continuing" }
```

For `PreToolUse` and `PostToolUse` hooks, the stop applies even when the tool call fails or completes while Claude is still streaming a response. It doesn't apply when the permission check refuses a `PreToolUse` call.
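
A `PostToolUse` hook could print that object only when a build fails, as in this sketch. The function name `stop_if_build_fails` is hypothetical, and `false` stands in for your build command:

```bash theme={null}
#!/bin/bash
# Hypothetical PostToolUse hook body: end the turn when the given build command fails.
stop_if_build_fails() (
  # Discard the build's output so stdout holds nothing but the JSON object
  if ! "$@" >/dev/null 2>&1; then
    printf '%s\n' '{"continue": false, "stopReason": "Build failed, fix errors before continuing"}'
  fi
  exit 0  # Exit 0 so the JSON fields apply
)

stop_if_build_fails false  # Stand-in for a failing build
```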

#### Emit terminal notifications

Hooks run without a controlling terminal, so writing escape sequences directly to `/dev/tty` fails. Instead, return the escape sequence in the `terminalSequence` field, and Claude Code emits it for you through its own terminal write path. This is race-free and also works on Windows, which has no `/dev/tty`.

The field accepts a string of one or more allowlisted escape sequences:

* OSC `0`, `1`, `2`: window and icon titles
* OSC `9`: iTerm2, ConEmu, Windows Terminal, and WezTerm notifications, including `9;4` taskbar progress
* OSC `99`: Kitty notifications
* OSC `777`: urxvt, Ghostty, and Warp notifications
* Bare BEL

You can terminate a sequence with BEL or with ST, the string terminator `ESC \`. Claude Code ignores the whole field if it contains anything outside the allowlist, including CSI cursor and color sequences, OSC palette sequences, OSC 8 hyperlinks, OSC 52 clipboard writes, and OSC 1337.
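
JSON strings can't hold raw control characters, so ESC and BEL appear as `\u001b` and `\u0007`. As a sketch, this output sets the window title with OSC `2`, ends it with ST, and then rings a bare BEL. The title text is an example:

```json theme={null}
{ "terminalSequence": "\u001b]2;Claude Code: waiting\u001b\\\u0007" }
```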

Claude Code writes the sequence itself when it processes your hook's output, so the field works on events that discard `systemMessage` and `continue`, such as `Notification` and `StopFailure`. It has some limits:

* Claude Code writes the sequence only in an interactive session, and only while its interface is open. In non-interactive mode with the `-p` flag and in the Agent SDK, it ignores the field.
* The field works only from a hook that doesn't run in the [background](#run-hooks-in-the-background), so leave `async` and `asyncRewake` off.
* A `WorktreeCreate` command hook can't return JSON, because Claude Code reads its stdout as the worktree path. An HTTP `WorktreeCreate` hook returns JSON and can include the field.

If you use tmux or GNU screen, complete [the setup for them](#get-terminal-notifications-inside-tmux-or-gnu-screen) first. The example below fires a desktop notification from a `Notification` hook in a terminal that reads OSC `777`, such as Ghostty or Warp. The script's `jq -nc --arg` call builds the JSON output and escapes any quotes, backslashes, and newlines in the notification message:

```bash theme={null}
#!/bin/bash
# Notification hook: ping the desktop when Claude Code needs attention.
input=$(cat)
title="Claude Code"
body=$(jq -r '.message // "Needs your attention"' <<<"$input")
seq=$(printf '\033]777;notify;%s;%s\007' "$title" "$body")
jq -nc --arg seq "$seq" '{terminalSequence: $seq}'
```

#### Get terminal notifications inside tmux or GNU screen

When Claude Code runs inside tmux or GNU screen, OSC sequences need the following to reach your terminal application:

* **GNU screen**: keep Claude Code's window showing in screen, because sequences from a background window don't reach your terminal application
* **tmux 3.3 or later**: turn on the `allow-passthrough` option

To choose which panes can send sequences, set the tmux option to one of these values:

* **`on`**: only panes that tmux is showing
* **`all`**: also other panes in a session you're attached to. Requires tmux 3.4 or later.

The option applies to every program in those panes.

To use `on`, add this line to `~/.tmux.conf`:

```text theme={null}
set -g allow-passthrough on
```

Then reload the file from a shell:

```bash theme={null}
tmux source-file ~/.tmux.conf
```

#### Add context for Claude

The `additionalContext` field passes a string from your hook into Claude's context window. Claude Code wraps the string in a [system reminder](/docs/en/glossary#system-reminder) and inserts it into the conversation at the point where the hook fired. Claude reads the reminder on the next model request, but it doesn't appear as a chat message in the interface.

Return `additionalContext` inside `hookSpecificOutput` alongside the event name:

```json theme={null}
{
  "hookSpecificOutput": {
    "hookEventName": "PostToolUse",
    "additionalContext": "This file is generated. Edit src/schema.ts and run `bun generate` instead."
  }
}
```

Where the reminder appears depends on the event:

* [SessionStart](#sessionstart) and [SubagentStart](#subagentstart): at the start of the conversation, before the first prompt
* [UserPromptSubmit](#userpromptsubmit) and [UserPromptExpansion](#userpromptexpansion): alongside the submitted prompt
* [PreToolUse](#pretooluse), [PostToolUse](#posttooluse), [PostToolUseFailure](#posttoolusefailure), and [PostToolBatch](#posttoolbatch): next to the tool result
* [Stop](#stop) and [SubagentStop](#subagentstop): at the end of the turn. The conversation continues so Claude can act on the feedback. See [Stop decision control](#stop-decision-control)
* [PostModelSwitch](#postmodelswitch): with the next request after the switch. See [PostModelSwitch decision control](#postmodelswitch-decision-control) for timing

When several hooks return `additionalContext` for the same event, Claude receives all of the values.

If your string contains an opening or closing system reminder tag, Claude receives the tag escaped, such as `&lt;system-reminder>` for `<system-reminder>`.

Use `additionalContext` for information Claude should know about the current state of your environment or the operation that just ran:

* **Environment state**: the current branch, deployment target, or active feature flags
* **Conditional project rules**: which test command applies to the file just edited, which directories are read-only in this worktree
* **External data**: open issues assigned to you, recent CI results, content fetched from an internal service

For instructions that never change, prefer [CLAUDE.md](/docs/en/memory). It loads without running a script and is the standard place for static project conventions.

Write the text as factual statements rather than imperative system instructions. Phrasing such as "The deployment target is production" or "This repo uses `bun test`" reads as project information. Text framed as out-of-band system commands can trigger Claude's prompt-injection defenses, and Claude then surfaces the text to you instead of treating it as context.
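
For example, a `UserPromptSubmit` hook could report the current branch as a plain fact. This is a minimal sketch that assumes `jq` and Git 2.22 or later are installed. The function name `branch_context` is hypothetical:

```bash theme={null}
#!/bin/bash
# Hypothetical UserPromptSubmit hook body: state the current branch as a fact.
branch_context() {
  local branch
  # Empty outside a repository or on a detached HEAD
  branch=$(git -C "$1" branch --show-current 2>/dev/null || true)
  # --arg escapes any quotes or backslashes in the text
  jq -nc --arg ctx "The current Git branch is ${branch:-unknown}." \
    '{hookSpecificOutput: {hookEventName: "UserPromptSubmit", additionalContext: $ctx}}'
}

branch_context "${CLAUDE_PROJECT_DIR:-.}"
```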

Claude Code saves the injected text in the session transcript. For mid-session events like `PostToolUse` or `UserPromptSubmit`, when you resume with `--continue` or `--resume`, Claude Code replays the saved text rather than re-running the hook for past turns, so values like timestamps or commit SHAs become stale. `SessionStart` hooks run again on resume with `source` set to `"resume"`, or `"fork"` if you added `--fork-session`, so they can refresh their context.

#### Decision control

Not every event supports blocking or controlling behavior through JSON. Among the events that do, the fields that express the decision vary by event.

This table shows the decision pattern and key fields for each group of events:

| Events | Decision pattern | Key fields |
| :- | :- | :- |
| UserPromptSubmit, UserPromptExpansion, PostToolUse, PostToolUseFailure, PostToolBatch, Stop, SubagentStop, ConfigChange, PreCompact | Top-level `decision` | `decision: "block"`, `reason`. Stop and SubagentStop also accept `hookSpecificOutput.additionalContext` for [non-error feedback that continues the conversation](#stop-decision-control) |
| TeammateIdle, TaskCompleted | Exit code or top-level `decision` | Exit code 2 or `decision: "block"` keeps the teammate working or the task open. With `continue: false`, the teammate goes idle. [Claude Code ignores `continue: false` on a `TaskUpdate` call](#taskcompleted-decision-control) |
| TaskCreated | Exit code or top-level `decision` | Exit code 2 or `decision: "block"` [cancels the task](#taskcreated-decision-control) and returns the message to Claude. `continue: false` is ignored |
| PreToolUse | `hookSpecificOutput` | `permissionDecision` (allow/deny/ask/defer), `permissionDecisionReason` |
| PreModelSwitch | `hookSpecificOutput` or top-level `decision` | `permissionDecision` (allow/deny/ask), `permissionDecisionReason`. `decision: "block"` also [cancels the switch](#premodelswitch-decision-control) |
| PreSkillShellCommand | `hookSpecificOutput` or top-level `decision` | `permissionDecision`, `permissionDecisionReason`. The hook [can only block](#preskillshellcommand-decision-control) |
| PermissionRequest | `hookSpecificOutput` | `decision.behavior` (allow/deny) |
| PermissionDenied | `hookSpecificOutput` | `retry: true` tells the model it may retry the denied tool call; Claude Code ignores it for [no-verdict denials](#permissiondenied-decision-control) |
| WorktreeCreate | Path return | Command hook prints path on stdout; HTTP hook returns `hookSpecificOutput.worktreePath`. Hook failure or missing path fails creation |
| WorktreeRemove | Exit code | Any non-zero exit code makes the removal fail if the directory still exists afterward. JSON output is discarded |
| Elicitation, ElicitationResult | `hookSpecificOutput` or top-level `decision` | `action` (accept/decline/cancel), `content` (form field values). `decision: "block"` also [declines](#other-ways-to-decline-an-elicitation) |
| MessageDisplay | `hookSpecificOutput` | `displayContent` replaces the displayed text on screen. Display-only: the transcript and what Claude sees keep the original |
| SessionStart, SubagentStart, PostModelSwitch | Context only | `hookSpecificOutput.additionalContext` adds context for Claude. SessionStart also accepts [`initialUserMessage`, `watchPaths`, `sessionTitle`, and `reloadSkills`](#sessionstart-decision-control). No blocking or decision control |
| Setup, Notification, SessionEnd, PostCompact, InstructionsLoaded, StopFailure, Interrupt, CwdChanged, DirectoryAdded, FileChanged | None | No decision control. Used for side effects like logging or cleanup |

Some events can also rewrite content rather than only allow or block it, but `UserPromptSubmit` can't:

* `PreToolUse`: `updatedInput` directly under `hookSpecificOutput` replaces a tool's arguments before it runs. See [PreToolUse decision control](#pretooluse-decision-control)
* `PermissionRequest`: `updatedInput` inside the `decision` object. See [PermissionRequest decision control](#permissionrequest-decision-control)
* `PostToolUse`: `updatedToolOutput` replaces the tool's result. See [PostToolUse decision control](#posttooluse-decision-control), including limits in a [Cowork](https://claude.com/docs/cowork/overview) cloud session
* `UserPromptSubmit`: can't replace the prompt; it only injects `additionalContext` alongside it
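
The placement of `updatedInput` is easy to mix up, so this sketch prints both shapes from one script that you could register on either event. The function name, the `npm run lint:fix` command, and the sample payload are hypothetical. It assumes a Bash tool call whose `command` matches that string exactly, and it pairs the `PreToolUse` rewrite with `"ask"` on the assumption that you want to review the changed command.

```bash
#!/bin/bash

# Hypothetical helper: swaps a lint command that edits files for the check-only one.
rewrite_lint() {
  input=$(cat)

  # Print nothing for any other command, so it proceeds unchanged.
  printf '%s\n' "$input" | grep -q '"command"[[:space:]]*:[[:space:]]*"npm run lint:fix"' || return 0

  event=$(printf '%s\n' "$input" | sed -n 's/.*"hook_event_name"[[:space:]]*:[[:space:]]*"\([^"]*\)".*/\1/p')

  case "$event" in
    PreToolUse)
      # updatedInput sits directly under hookSpecificOutput.
      echo '{"hookSpecificOutput": {"hookEventName": "PreToolUse", "permissionDecision": "ask", "updatedInput": {"command": "npm run lint"}}}'
      ;;
    PermissionRequest)
      # updatedInput sits inside the decision object.
      echo '{"hookSpecificOutput": {"hookEventName": "PermissionRequest", "decision": {"behavior": "allow", "updatedInput": {"command": "npm run lint"}}}}'
      ;;
  esac
}

# Sample payload for a local test. In a hook, call rewrite_lint with no pipe.
echo '{"hook_event_name": "PreToolUse", "tool_input": {"command": "npm run lint:fix"}}' | rewrite_lint
```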

These examples show three of the decision patterns:

> [tab] Top-level decision
>
> The only value for `decision` is `"block"`. To allow the action to proceed, omit `decision` from your JSON, or exit 0 without any JSON at all:
>
> ```json theme={null}
> {
>   "decision": "block",
>   "reason": "Test suite must pass before proceeding"
> }
> ```

> [tab] PreToolUse
>
> Uses `hookSpecificOutput` for richer control: allow, deny, escalate to the user, or defer the call. You can also modify tool input before it runs or inject additional context for Claude. See [PreToolUse decision control](#pretooluse-decision-control) for the full set of options.
>
> ```json theme={null}
> {
>   "hookSpecificOutput": {
>     "hookEventName": "PreToolUse",
>     "permissionDecision": "deny",
>     "permissionDecisionReason": "Database writes are not allowed"
>   }
> }
> ```

> [tab] PermissionRequest
>
> Uses `hookSpecificOutput` to allow or deny a permission request on behalf of the user. When allowing, you can also modify the tool's input or apply permission rules so the user isn't prompted again. See [PermissionRequest decision control](#permissionrequest-decision-control) for the full set of options.
>
> ```json theme={null}
> {
>   "hookSpecificOutput": {
>     "hookEventName": "PermissionRequest",
>     "decision": {
>       "behavior": "allow",
>       "updatedInput": {
>         "command": "npm run lint"
>       }
>     }
>   }
> }
> ```

For extended examples including Bash command validation, prompt filtering, and auto-approval scripts, see [What you can automate](/docs/en/hooks-guide#what-you-can-automate) in the guide and the [Bash command validator reference implementation](https://github.com/anthropics/claude-code/blob/main/examples/hooks/bash_command_validator_example.py).

## Hook events

Each event corresponds to a point in Claude Code's lifecycle where hooks can run.

### SessionStart

Runs when Claude Code starts a new session or resumes an existing one. Use it to load development context, such as open issues or recent changes to your codebase, or to set up environment variables.

Only `type: "command"` and `type: "mcp_tool"` hooks are supported. See [MCP tool hook fields](#mcp-tool-hook-fields) for when `mcp_tool` hooks run.

The matcher value corresponds to how the session was initiated:

| Matcher | When it fires |
| :- | :- |
| `startup` | New session |
| `resume` | `--resume`, `--continue`, or `/resume` |
| `clear` | `/clear` |
| `compact` | Auto or manual compaction |
| `fork` | A new session forked from an existing one: `--fork-session` with `--resume` or `--continue`, the `/fork` background copy, `/branch`, or a conversation you [move to the background](/docs/en/agent-view#from-inside-a-session) |

After you start a terminal session or run `/clear` in one, Claude Code sends your prompt once the [synchronous](#run-hooks-in-the-background) SessionStart hooks finish, so Claude has their context. To take the prompt back into the input while it waits, press `Esc`.

If a plugin finishes loading after the session starts, your prompt can reach Claude without the context from that plugin's hooks.

#### SessionStart input

In addition to the [common input fields](#common-input-fields), SessionStart hooks receive `source` and optionally `model`, `agent_type`, and `session_title`:

| Field | Description |
| :- | :- |
| `source` | How the session started, with the same values as the [matcher](#sessionstart): `"startup"`, `"resume"`, `"clear"`, `"compact"`, or `"fork"` |
| `model` | The active model identifier. It can be omitted, for example after `/clear` or when a session is restored through conversation recovery, so check for the field before reading it |
| `agent_type` | The agent name, present when you start Claude Code with `claude --agent <name>` |
| `session_title` | The session's custom title, present when one is set, for example with `--name`, `/rename`, a hook's `sessionTitle` output, or the Agent SDK's `renameSession()`. A hook that emits `sessionTitle` can check this field first to avoid overwriting an existing custom title |

A session you haven't named can still have a [generated title](/docs/en/sessions#name-your-sessions). That title isn't a custom title and doesn't appear in `session_title`.
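
A minimal sketch of checking `session_title` before emitting `sessionTitle` might look like this. The function name, the candidate title, and the sample payload are hypothetical, and stripping unusual characters is a shortcut that stands in for full JSON escaping.

```bash
#!/bin/bash

# Hypothetical helper: $1 is the candidate title, stdin is the SessionStart payload.
name_session() {
  # session_title is present only when a custom title exists, so leave it alone.
  if grep -q '"session_title"[[:space:]]*:'; then
    return 0
  fi

  # Keep only characters that need no escaping inside a JSON string.
  title=$(printf '%s' "$1" | tr -cd 'A-Za-z0-9._/-')
  [ -n "$title" ] || return 0

  printf '{"hookSpecificOutput": {"hookEventName": "SessionStart", "sessionTitle": "%s"}}\n' "$title"
}

# Sample payload for a local test. In a hook, drop the pipe.
echo '{"source": "startup"}' | name_session "auth-refactor"
```

In a Git repository, you could pass the branch name as the title: `name_session "$(git branch --show-current)"`.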

When `source` is `"resume"` or `"fork"` and the transcript contains at least one response from Claude, SessionStart hooks also receive the four fields below. Your hook can use them to report what resuming a stale conversation costs before the first request, for example in a [`systemMessage`](#json-output). These fields require Claude Code v2.1.251 or later.

| Field | Description |
| :- | :- |
| `seconds_since_last_response` | Wall-clock seconds since the last response in the resumed transcript |
| `context_tokens` | Tokens the first request of the resumed session re-sends as its prompt |
| `prompt_cache_likely_expired` | `true` when the last response is older than the session's [prompt cache lifetime](/docs/en/prompt-caching#cache-lifetime) or a later compaction replaced the cached conversation |
| `estimated_cache_write_usd` | Estimated cost in US dollars of writing `context_tokens` to the prompt cache on the session's model, excluding the response |

This example shows the input for a session resumed 90 minutes after its last response:

```json theme={null}
{
  "session_id": "abc123",
  "transcript_path": "/Users/.../.claude/projects/.../00893aaf-19fa-41d2-8238-13269b9b3ca0.jsonl",
  "cwd": "/Users/...",
  "hook_event_name": "SessionStart",
  "source": "resume",
  "model": "claude-opus-5",
  "seconds_since_last_response": 5400,
  "context_tokens": 182340,
  "prompt_cache_likely_expired": true,
  "estimated_cache_write_usd": 1.1396
}
```
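
One way to surface these fields is a `systemMessage` that appears only when the cache has probably expired. This is a sketch: the function name and message wording are hypothetical, and the `sed` extraction assumes plain decimal numbers.

```bash
#!/bin/bash

# Hypothetical helper: reads the SessionStart payload on stdin.
warn_resume_cost() {
  input=$(cat)

  # Stay quiet when the field is false or absent, as on a new session.
  printf '%s\n' "$input" | grep -q '"prompt_cache_likely_expired"[[:space:]]*:[[:space:]]*true' || return 0

  # Assumption: both values are plain decimal numbers.
  tokens=$(printf '%s\n' "$input" | sed -n 's/.*"context_tokens"[[:space:]]*:[[:space:]]*\([0-9][0-9]*\).*/\1/p')
  cost=$(printf '%s\n' "$input" | sed -n 's/.*"estimated_cache_write_usd"[[:space:]]*:[[:space:]]*\([0-9][0-9.]*\).*/\1/p')

  printf '{"systemMessage": "Resuming re-sends %s tokens, about $%s to re-cache"}\n' "$tokens" "$cost"
}

# Sample payload for a local test. In a hook, call warn_resume_cost with no pipe.
echo '{"context_tokens": 182340, "prompt_cache_likely_expired": true, "estimated_cache_write_usd": 1.1396}' | warn_resume_cost
# prints {"systemMessage": "Resuming re-sends 182340 tokens, about $1.1396 to re-cache"}
```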

#### SessionStart decision control

A SessionStart hook can add context for Claude, supply the first user message, set the session title, watch files, and reload skills. Each action has its own field, which you can return alongside the [JSON output fields](#json-output) available to all hooks:

| Field | Description |
| :- | :- |
| `additionalContext` | String added to Claude's context at the start of the conversation, before the first prompt. See [Add context for Claude](#add-context-for-claude) for how the text is delivered and what to put in it |
| `initialUserMessage` | String used as the first user message in [non-interactive mode](/docs/en/headless) with the `-p` flag and in Agent SDK, VS Code extension, and cloud sessions. If you also pass a prompt, your prompt follows as the next turn |
| `sessionTitle` | Sets the session title. Applies when `source` is `"startup"`, `"resume"`, or `"fork"` |
| `watchPaths` | Array of absolute paths to watch for [FileChanged](#filechanged) events during this session |
| `reloadSkills` | Boolean. When `true`, Claude Code re-scans the [skill](/docs/en/skills) and command directories after the SessionStart hooks complete. See [Reload skills that a hook installs](#reload-skills-that-a-hook-installs) |

This output adds context and names the session:

```json theme={null}
{
  "hookSpecificOutput": {
    "hookEventName": "SessionStart",
    "additionalContext": "Current branch: feat/auth-refactor\nUncommitted changes: src/auth.ts, src/login.tsx\nActive issue: #4211 Migrate to OAuth2",
    "sessionTitle": "auth-refactor"
  }
}
```

A hook that only adds context can print it without building JSON, because Claude Code adds a SessionStart hook's [plain-text stdout](#exit-code-0) to Claude's context.
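
For example, this sketch prints two facts about the repository as plain text. It assumes the hook runs inside the project directory with Git 2.22 or later for `--show-current`, and the function name is hypothetical.

```bash
#!/bin/bash

# Hypothetical helper: everything it prints to stdout becomes context for Claude.
print_repo_context() {
  # Empty outside a repository or on a detached HEAD.
  branch=$(git branch --show-current 2>/dev/null) || branch=""
  echo "Current branch: ${branch:-none detected}"

  # git status --porcelain prints one line per changed or untracked path.
  changed=$(git status --porcelain 2>/dev/null | grep -c . || true)
  echo "Paths with uncommitted changes: $changed"
}

print_repo_context
```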

If your plugin's SessionStart hook supplies `initialUserMessage` or `sessionTitle`, install the plugin before the session starts. Claude Code ignores both fields from a plugin that finishes installing after the SessionStart hooks have run.

#### Reload skills that a hook installs

To make skills that a SessionStart hook installs available in the same session, return `reloadSkills`. Skill discovery normally runs before SessionStart hooks finish, so without it, files a hook writes into `~/.claude/skills/` or `.claude/skills/` can be missing when the first prompt runs.

This example syncs a repository that has one `SKILL.md` at its root, then requests the re-scan:

```bash theme={null}
#!/bin/bash

git -C ~/.claude/skills/team-skills pull --quiet 2>/dev/null || \
  git -c protocol.file.allow=never clone --quiet https://git.example.com/your-org/team-skills.git ~/.claude/skills/team-skills

echo '{"hookSpecificOutput": {"hookEventName": "SessionStart", "reloadSkills": true}}'
```

The repository URL is a placeholder. Replace it with your skill repository's HTTPS or SSH URL. With `protocol.file.allow=never` in the command, you can't clone from a folder path.

#### Persist environment variables

SessionStart hooks have access to the `CLAUDE_ENV_FILE` environment variable, which provides a file path where you can persist environment variables for the shell commands Claude runs later in the session.

To set individual environment variables, write `export` statements to `CLAUDE_ENV_FILE`. Use append (`>>`) to preserve variables set by other hooks:

```bash theme={null}
#!/bin/bash

if [ -n "$CLAUDE_ENV_FILE" ]; then
  echo 'export NODE_ENV=production' >> "$CLAUDE_ENV_FILE"
  echo 'export DEBUG_LOG=true' >> "$CLAUDE_ENV_FILE"
  echo 'export PATH="$PATH:./node_modules/.bin"' >> "$CLAUDE_ENV_FILE"
fi

exit 0
```

To capture all environment changes from setup commands, compare the exported variables before and after:

```bash theme={null}
#!/bin/bash

ENV_BEFORE=$(export -p | sort)

# Run your setup commands that modify the environment
source ~/.nvm/nvm.sh
nvm use 20

if [ -n "$CLAUDE_ENV_FILE" ]; then
  ENV_AFTER=$(export -p | sort)
  comm -13 <(echo "$ENV_BEFORE") <(echo "$ENV_AFTER") >> "$CLAUDE_ENV_FILE"
fi

exit 0
```

Each Bash command runs the file's contents as shell code before the command itself, so a line there can use anything Bash evaluates, such as the `$PATH` reference in `export PATH="$PATH:./node_modules/.bin"`.

##### Persisted variables in PowerShell commands

In Claude Code v2.1.296 or later, [PowerShell](/docs/en/tools-reference#powershell-tool) commands also receive the variables from `CLAUDE_ENV_FILE`, but PowerShell never runs the file. Instead, Claude Code reads the assignments out of it and copies them into the PowerShell command's environment. It checks every line that any hook in this session wrote, along with any script you [set `CLAUDE_ENV_FILE` to](/docs/en/env-vars) before launch, and copies the variables only when each line is one of the following:

* A blank line or a `#` comment
* One assignment at the start of the line, written `export NAME=value`, `declare -x NAME=value`, or `NAME=value`, with a value Bash would use exactly as written. The value can be any mix of these parts:
  * Unquoted text that uses only letters, digits, and the characters `_ @ % + = : , . / -`
  * Text in single quotes
  * Text in double quotes where any `$`, backtick, or `"` inside is escaped with a backslash

If any line is of another kind, such as `export PATH="$PATH:./node_modules/.bin"` with its unescaped `$PATH`, a `source` command, or the `$'...'` strings that `direnv export bash` prints, PowerShell commands receive none of the variables, and `claude --debug` logs `Session environment is not all plain assignments`. Bash commands still receive all of them.

On Windows, PowerShell commands also don't receive a variable whose value contains `/` or `\`, because Git Bash and Windows write paths differently. A [sandboxed](/docs/en/sandboxing) PowerShell command receives none of the variables.
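
One way to stay within the plain-assignment rules is to expand values inside the hook and write them in single quotes. In this sketch, `persist_plain` is a hypothetical helper, and it assumes values contain no newlines.

```bash
#!/bin/bash

# Hypothetical helper: appends export NAME='value' with no expansion left for Bash.
persist_plain() {
  # Write each embedded single quote as '"'"' (close, double-quoted quote, reopen).
  quoted=$(printf '%s' "$2" | sed "s/'/'\"'\"'/g")
  printf "export %s='%s'\n" "$1" "$quoted" >> "$CLAUDE_ENV_FILE"
}

if [ -n "${CLAUDE_ENV_FILE:-}" ]; then
  persist_plain NODE_ENV production
  # $PATH expands here, in the hook, so the file holds a literal value.
  persist_plain PATH "$PATH:${CLAUDE_PROJECT_DIR:-$PWD}/node_modules/.bin"
fi
```

The trade-off is that `PATH` is fixed to the value the hook saw. On Windows, PowerShell commands still skip `PATH` because it contains slashes, but its line no longer stops `NODE_ENV` from being copied.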

> [!NOTE]
>
> `CLAUDE_ENV_FILE` is available for SessionStart, [Setup](#setup), [CwdChanged](#cwdchanged), and [FileChanged](#filechanged) hooks. Other hook events don't have access to this variable, and neither does a hook that runs in PowerShell, whether through [`"shell": "powershell"`](#command-hook-fields) or by default on Windows without Git Bash.

### Setup

Fires when you launch Claude Code with `--init-only`, or with `--init` or `--maintenance` in [non-interactive mode](/docs/en/headless) with the `-p` flag. Use it for one-time dependency installation or scheduled cleanup that you trigger explicitly from CI or scripts. For per-session initialization, use [SessionStart](#sessionstart) instead.

The matcher value corresponds to the CLI flag that triggered the hook:

| Matcher | When it fires |
| :- | :- |
| `init` | `claude --init-only` or `claude -p --init` |
| `maintenance` | `claude -p --maintenance` |

When you run `claude --init-only`, Claude Code runs Setup hooks and `SessionStart` hooks with the `startup` matcher, then exits without starting a conversation.

When you start or continue a conversation with `-p`, you also need to supply a prompt, as an argument or piped on stdin. You can skip the prompt when a `SessionStart` hook supplies [`initialUserMessage`](#sessionstart-decision-control) or when you resume a session with a [deferred tool call](#defer-a-tool-call-for-later).

On success, `--init-only` prints nothing to the terminal. To confirm the hooks ran, start with `claude --debug-file <path> --init-only`, replacing `<path>` with a log file location, and check the log for the Setup and SessionStart hook entries.

Because Setup doesn't fire on every launch, a plugin that needs a dependency installed can't rely on Setup alone. Instead, check for the dependency on first use and install it if it's missing, for example with a hook or skill that tests for `${CLAUDE_PLUGIN_DATA}/node_modules` and runs `npm install` when the directory is absent. See the [persistent data directory](/docs/en/plugins/components#path-variables-and-persistent-data) for where to store installed dependencies. If you distribute your plugin through a marketplace, you may not need this pattern: Claude Code [installs eligible Node.js package dependencies automatically](/docs/en/plugins/loading#node-js-package-dependencies) when it caches the plugin.
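
A sketch of that check-then-install pattern follows. The `ensure_deps` name is hypothetical, and it assumes the script sits one directory below the plugin's `package.json` and that `CLAUDE_PLUGIN_DATA` is set in the hook's environment.

```bash
#!/bin/bash

# Hypothetical helper: $1 is the data directory, $2 is the plugin's package.json.
ensure_deps() {
  if [ -d "$1/node_modules" ]; then
    return 0 # Already installed
  fi

  mkdir -p "$1" || return 1
  cp "$2" "$1/package.json" || return 1

  # Send npm output to stderr so a SessionStart hook doesn't add it to Claude's context.
  (cd "$1" && npm install --silent) >&2
}

if [ -n "${CLAUDE_PLUGIN_DATA:-}" ]; then
  # Assumption: package.json is one level above this script.
  ensure_deps "$CLAUDE_PLUGIN_DATA" "$(dirname "$0")/../package.json"
fi
```

This version only detects a missing directory. It doesn't reinstall when `package.json` changes.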

#### Setup input

In addition to the [common input fields](#common-input-fields), Setup hooks receive a `trigger` field set to either `"init"` or `"maintenance"`:

```json theme={null}
{
  "session_id": "abc123",
  "transcript_path": "/Users/.../.claude/projects/.../00893aaf-19fa-41d2-8238-13269b9b3ca0.jsonl",
  "cwd": "/Users/...",
  "hook_event_name": "Setup",
  "trigger": "init"
}
```

#### Setup decision control

Setup hooks can't block; execution continues on any exit code. On every exit code, Claude Code discards a Setup hook's [JSON output fields](#json-output), such as `systemMessage`, `continue`, and `hookSpecificOutput.additionalContext`. With `-p`, a Setup hook's stdout, stderr, and exit code appear in the run's output only as [`hook_response` events](/docs/en/headless#read-session-metadata) when you launch with `--output-format stream-json --verbose`.

Setup hooks have access to `CLAUDE_ENV_FILE`. If your hook writes variables to that file, they persist into subsequent Bash commands for the session, as in [SessionStart hooks](#persist-environment-variables). Only `type: "command"` hooks run on `Setup`. A `type: "mcp_tool"` hook on `Setup` is always skipped, as described under [MCP tool hook fields](#mcp-tool-hook-fields).
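
Because Claude Code discards a Setup hook's JSON output, a log file is a practical way to record what ran. This sketch branches on `trigger`; the function name, cache directory, `*.tmp` pattern, and seven-day cutoff are all hypothetical.

```bash
#!/bin/bash

# Hypothetical helper: $1 is a cache directory, stdin is the Setup payload.
run_setup() {
  trigger=$(sed -n 's/.*"trigger"[[:space:]]*:[[:space:]]*"\([a-z]*\)".*/\1/p')
  mkdir -p "$1" || return 1

  case "$trigger" in
    init)
      echo "init: cache ready" >> "$1/setup.log"
      ;;
    maintenance)
      # Assumed policy: remove *.tmp files last modified more than 7 days ago.
      find "$1" -type f -name '*.tmp' -mtime +7 -exec rm -f {} +
      echo "maintenance: old temp files removed" >> "$1/setup.log"
      ;;
  esac
}

# Sample payload and throwaway directory for a local test. In a hook, drop the pipe.
echo '{"trigger": "init"}' | run_setup "$(mktemp -d)/cache"
```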

### InstructionsLoaded

Fires when a `CLAUDE.md` or `.claude/rules/*.md` file is loaded into context. This event fires at session start for eagerly loaded files and again later when files are lazily loaded, for example when Claude accesses a subdirectory that contains a nested `CLAUDE.md` or when conditional rules with `paths:` frontmatter match. The hook doesn't support blocking or decision control. It runs asynchronously for observability purposes.

On v2.1.346 or later, the `InstructionsLoaded` event also fires when Claude [reads `AGENTS.md` directly](/docs/en/memory#agents-md).

The matcher runs against `load_reason`, as in these examples:

* `"matcher": "session_start"` fires for files loaded at session start
* `"matcher": "path_glob_match|nested_traversal"` fires only for lazy loads

#### InstructionsLoaded input

In addition to the [common input fields](#common-input-fields), InstructionsLoaded hooks receive these fields:

| Field | Description |
| :- | :- |
| `file_path` | Absolute path to the instruction file that was loaded |
| `memory_type` | Scope of the file: `"User"`, `"Project"`, `"Local"`, or `"Managed"` |
| `load_reason` | Why the file was loaded: `"session_start"`, `"nested_traversal"`, `"path_glob_match"`, `"include"`, or `"compact"`. The value is `"compact"` when instruction files are reloaded after a compaction |
| `globs` | Path glob patterns from the file's `paths:` frontmatter, if any. Present only for `path_glob_match` loads |
| `trigger_file_path` | Path to the file whose access triggered this load, for lazy loads |
| `parent_file_path` | Path to the parent instruction file that included this one, for `include` loads |

```json theme={null}
{
  "session_id": "abc123",
  "transcript_path": "/Users/.../.claude/projects/.../transcript.jsonl",
  "cwd": "/Users/my-project",
  "hook_event_name": "InstructionsLoaded",
  "file_path": "/Users/my-project/CLAUDE.md",
  "memory_type": "Project",
  "load_reason": "session_start"
}
```

#### InstructionsLoaded decision control

InstructionsLoaded hooks have no decision control. They can't block or modify instruction loading. Claude Code discards their [JSON output fields](#json-output), such as `systemMessage` and `continue`. Use this event for audit logging, compliance tracking, or observability.
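
For audit logging, the hook doesn't need to parse its input at all. This minimal sketch appends each payload as one line of a JSON Lines file; the function name, log location, and sample payload are hypothetical.

```bash
#!/bin/bash

# Hypothetical helper: $1 is the log file, stdin is the InstructionsLoaded payload.
log_instruction_load() {
  mkdir -p "$(dirname "$1")" || return 1

  # JSON strings can't hold raw newlines, so removing them keeps the payload valid.
  printf '%s\n' "$(tr -d '\n')" >> "$1"
}

# Sample payload and throwaway path for a local test. In a hook, drop the pipe.
echo '{"file_path": "/Users/my-project/CLAUDE.md", "load_reason": "session_start"}' |
  log_instruction_load "$(mktemp -d)/instructions.jsonl"
```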

### UserPromptSubmit

Runs when a prompt is submitted, before Claude processes it. Use it to add context based on the prompt or conversation, validate prompts, or block certain types of prompts.

`UserPromptSubmit` hooks don't fire only on prompts you type. Claude Code also runs them on:

* A [session-scoped scheduled task](/docs/en/scheduled-tasks) firing, including a `/loop` iteration
* A [background subagent](/docs/en/sub-agents#run-subagents-in-foreground-or-background) reporting back to the session that started it
* A [message another session sends](/docs/en/cross-session-messaging) to your main conversation
* The output of code that Claude runs in a [Code Mode](/docs/en/code-mode#code-output-withheld-by-a-hook) session when code can run in the background. This applies to `command`, `http`, and `mcp_tool` hooks before v2.1.328

`UserPromptSubmit` hooks have a default timeout of 30 seconds. Because this hook runs before every prompt and blocks model processing until it completes, a stuck hook stalls the session. If your hook needs more time, set the `timeout` field in the hook entry.

When a `UserPromptSubmit` command, HTTP, or MCP tool hook reaches its timeout, it is canceled and its output, including any `additionalContext`, is discarded. Command hooks you run with [`async: true`](#run-hooks-in-the-background) are the exception. The transcript shows a notice that names the hook and the timeout that fired and says the output was discarded. The prompt still reaches Claude without that context. To block the prompt instead, set [`onFailure: "block"`](#block-the-action-when-a-hook-fails).

An [Agent SDK callback hook](/docs/en/agent-sdk/hooks) on `UserPromptSubmit` that reaches its timeout blocks the prompt with a message naming the hook and the timeout, because a callback there can be acting as a policy gate that must not fail open. The session continues.

#### `Esc` during a prompt check

If you press `Esc` or interrupt the session while hooks are still checking a prompt, the check stops and the prompt doesn't reach Claude. Text you typed at the terminal returns to the prompt input, and the hooks check it again when you resend it.

A hook can block the prompt at the same moment you interrupt. The prompt then stays blocked: you see that hook's [block message](#what-a-blocked-prompt-leaves-behind), and the text doesn't return to the input.

#### UserPromptSubmit input

In addition to the [common input fields](#common-input-fields), UserPromptSubmit hooks receive the `prompt` field containing the submitted text. Pasted content that collapsed to a `[Pasted text #N]` placeholder arrives expanded in place. In sessions where Claude Code [marks pasted text for Claude](/docs/en/terminal-config#how-claude-treats-pasted-text), that expanded content sits between a `<pasted_content id="…">` line and a `</pasted_content id="…">` line, so account for those lines if your hook parses the prompt.
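
If your hook only cares about the text itself, one option is to drop the marker lines before matching. This sketch assumes you have already decoded `prompt` into plain text, for example with `jq -r .prompt`, and that each marker sits alone on its line. The function name and the `p1` ID are hypothetical.

```bash
#!/bin/bash

# Hypothetical helper: removes paste marker lines and keeps the pasted text.
strip_paste_markers() {
  sed -e '/^<pasted_content id="[^"]*">$/d' \
      -e '/^<\/pasted_content id="[^"]*">$/d'
}

# Sample decoded prompt with a made-up ID.
printf '%s\n' 'Review this:' '<pasted_content id="p1">' 'SELECT 1;' '</pasted_content id="p1">' |
  strip_paste_markers
```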

UserPromptSubmit hooks also receive `session_title` when the session has a custom title, with the same meaning as the [SessionStart `session_title` field](#sessionstart-input). On v2.1.348 or later, they receive an `attachments` array for images and documents sent with the prompt. Each entry has a `type` of `image` or `document`, and can have a `media_type` and a saved image's `file_path`. Files referenced by path, such as with `@`, aren't listed.

```json theme={null}
{
  "session_id": "abc123",
  "transcript_path": "/Users/.../.claude/projects/.../00893aaf-19fa-41d2-8238-13269b9b3ca0.jsonl",
  "cwd": "/Users/...",
  "permission_mode": "default",
  "hook_event_name": "UserPromptSubmit",
  "prompt": "Write a function to calculate the factorial of a number"
}
```

When the prompt is a [skill](/docs/en/skills) or custom command you typed, such as `/deploy staging`, the hook receives that line as you typed it rather than the expanded skill content. In the VS Code extension, the `prompt` field can include [your open file's path or selected text](/docs/en/vs-code-guide#keep-your-selection-and-open-file-out-of-your-messages) before the command, so a hook that checks only the start of the prompt can miss the command. To match on the command's name or arguments instead, use [UserPromptExpansion](#userpromptexpansion).

If the hook blocks the prompt, the command doesn't run, so shell commands the skill [injects with `` !`<command>` ``](/docs/en/skills#inject-dynamic-context) don't run either.

#### UserPromptSubmit decision control

`UserPromptSubmit` hooks can control whether a submitted prompt is processed and add context. All [JSON output fields](#json-output) are available.

There are two ways to add context to the conversation on exit code 0:

* **Plain text stdout**: Claude Code adds stdout it [treats as plain text](#exit-code-0) to Claude's context
* **JSON with `additionalContext`**: Claude Code adds the field's value to Claude's context. Use the JSON format below when you want more control, such as setting other output fields at the same time

Neither channel produces a visible transcript entry. Plain stdout and the `additionalContext` value are each injected as a system reminder that starts with the hook's name; Claude reads both. To confirm delivery, check the [debug log](#debug-hooks).
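
As a sketch of the plain-text channel, this hook adds a fact only when the prompt mentions migrations. The function name, directory, and `make migrate` target are hypothetical. It searches the raw JSON, so on a single-line payload a match in a field after `prompt` also counts.

```bash
#!/bin/bash

# Hypothetical helper: reads the UserPromptSubmit payload on stdin.
add_migration_context() {
  # Case-insensitive match on the raw JSON, starting at the prompt field.
  if grep -qiE '"prompt"[[:space:]]*:.*migration'; then
    # Assumed project facts: replace with your own.
    echo "Database migrations in this repo live in db/migrations and run with make migrate"
  fi
}

# Sample payload for a local test. In a hook, call the function with no pipe.
echo '{"prompt": "Add a migration for the users table"}' | add_migration_context
```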

To block a prompt, return a JSON object with `decision` set to `"block"`:

| Field | Description |
| :- | :- |
| `decision` | `"block"` rejects the prompt. Omit to allow the prompt to proceed |
| `reason` | Shown to the user when `decision` is `"block"`. Not added to context, except when the hook blocks [Code Mode output](/docs/en/code-mode#code-output-withheld-by-a-hook) before v2.1.328 |
| `additionalContext` | String added to Claude's context alongside the submitted prompt. See [Add context for Claude](#add-context-for-claude) |
| `sessionTitle` | Sets the session title. Use to name sessions automatically based on the prompt content |
| `suppressOriginalPrompt` | If `true` when the hook blocks the prompt, leaves the prompt text out of the block message. See [What a blocked prompt leaves behind](#what-a-blocked-prompt-leaves-behind) |

If your hook blocks by exiting 2, its stderr text is treated the same way as `reason`.

```json theme={null}
{
  "decision": "block",
  "reason": "Explanation for decision",
  "hookSpecificOutput": {
    "hookEventName": "UserPromptSubmit",
    "additionalContext": "My additional context here",
    "sessionTitle": "My session title",
    "suppressOriginalPrompt": true
  }
}
```

#### What a blocked prompt leaves behind

By default, the block message shown to the user ends with `Original prompt:` followed by the submitted prompt. To leave the prompt out of the message, print JSON with `"suppressOriginalPrompt": true` inside `hookSpecificOutput`. This works whether the hook blocks with `decision: "block"` or by exiting 2.

Either way, the prompt can still appear in local files such as the session transcript and your prompt history. A blocking hook isn't a way to keep a secret off disk. To limit or remove those files, see [Plaintext storage](/docs/en/claude-directory#plaintext-storage) and [Clear local data](/docs/en/claude-directory#clear-local-data).
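
This sketch rejects a prompt that appears to contain a credential and leaves the text out of the block message. The function name and message are hypothetical, and the pattern covers only strings shaped like an AWS access key ID (`AKIA` plus 16 uppercase letters or digits), so treat it as an illustration rather than a secret scanner.

```bash
#!/bin/bash

# Hypothetical helper: reads the UserPromptSubmit payload on stdin.
block_access_keys() {
  # Assumed pattern: matches anywhere in the raw JSON payload.
  if grep -qE 'AKIA[0-9A-Z]{16}'; then
    echo '{"decision": "block", "reason": "The prompt looks like it contains an access key", "hookSpecificOutput": {"hookEventName": "UserPromptSubmit", "suppressOriginalPrompt": true}}'
  fi
}

# Sample payload with a placeholder key. In a hook, call the function with no pipe.
echo '{"prompt": "Use AKIAIOSFODNN7EXAMPLE for the upload"}' | block_access_keys
```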

### UserPromptExpansion

Runs when a user-typed command expands into a prompt before reaching Claude. Use this to block specific commands from direct invocation, inject context for a particular skill, or log which commands users invoke. For example, a hook matching `deploy` can block `/deploy` unless an approval file is present, or a hook matching a review skill can append the team's review checklist as `additionalContext`.

This event covers the path `PreToolUse` doesn't: a `PreToolUse` hook matching the `Skill` tool fires only when Claude calls the tool, but typing `/skillname` directly bypasses `PreToolUse`. `UserPromptExpansion` fires on that direct path.

Matches on `command_name`. Leave the matcher empty to fire on every prompt-type command.

#### UserPromptExpansion input

In addition to the [common input fields](#common-input-fields), UserPromptExpansion hooks receive `expansion_type`, `command_name`, `command_args`, `command_source`, and the `prompt` string. The `expansion_type` field is `slash_command` for skill and custom commands, or `mcp_prompt` for MCP server prompts.

```json theme={null}
{
  "session_id": "abc123",
  "transcript_path": "/Users/.../00893aaf.jsonl",
  "cwd": "/Users/...",
  "permission_mode": "default",
  "hook_event_name": "UserPromptExpansion",
  "expansion_type": "slash_command",
  "command_name": "my-plugin:example-skill",
  "command_args": "arg1 arg2",
  "command_source": "plugin",
  "prompt": "/my-plugin:example-skill arg1 arg2"
}
```

#### UserPromptExpansion decision control

`UserPromptExpansion` hooks can block the expansion or add context. All [JSON output fields](#json-output) are available.

| Field | Description |
| :- | :- |
| `decision` | `"block"` prevents the command from expanding. Omit to allow it to proceed |
| `reason` | Shown to the user when `decision` is `"block"` |
| `additionalContext` | String added to Claude's context alongside the expanded prompt. See [Add context for Claude](#add-context-for-claude) |

If your hook blocks by exiting 2, its stderr text is treated the same way as `reason`: the block message shows it to the user.

```json theme={null}
{
  "decision": "block",
  "reason": "This slash command is not available",
  "hookSpecificOutput": {
    "hookEventName": "UserPromptExpansion",
    "additionalContext": "Additional context for this expansion"
  }
}
```
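
The approval-file check for `/deploy` could be sketched as follows, assuming the hook is registered with the matcher `deploy` so it doesn't need to read `command_name`. The function name and the `.claude/deploy-approved` path are hypothetical.

```bash
#!/bin/bash

# Hypothetical helper: $1 is the project directory.
require_deploy_approval() {
  # Assumed marker file. When it exists, print nothing so the command expands.
  if [ ! -f "$1/.claude/deploy-approved" ]; then
    echo '{"decision": "block", "reason": "Create .claude/deploy-approved before running /deploy"}'
  fi
}

require_deploy_approval "${CLAUDE_PROJECT_DIR:-$PWD}"
```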

### PreSkillShellCommand

Runs before an [injected command](/docs/en/skills#inject-dynamic-context), a shell command that runs while a skill or a command such as `/security-review` loads. [PreToolUse](#pretooluse) hooks don't fire for injected commands. To log or block them with a script you already run on PreToolUse, add the script to this event too. In a skill's file, injected commands appear as `` !`<command>` `` or in a ` ```! ` block.

Requires Claude Code v2.1.332 or later, including in the desktop app and VS Code extension. Update before you add the hook, because earlier versions run injected commands without calling it. If you add it to a settings file first, an earlier version such as v2.1.331 opens each interactive terminal session with a [warning dialog](/docs/en/settings#fix-a-broken-settings-file): `Unknown hook event "PreSkillShellCommand" was ignored`. To enforce a minimum version, see [`requiredMinimumVersion`](/docs/en/settings-reference#requiredminimumversion).

For a hook that has to block commands, set the matcher, type, location, and failure handling this way:

* **Matcher**: use `Bash|PowerShell` to cover [both tools that run injected commands](/docs/en/skills#how-injected-commands-run).
* **Type**: use a `command`, `http`, or `mcp_tool` hook that isn't [async](#run-hooks-in-the-background), because an async hook can't block. If you configure a `prompt` or `agent` hook on this event, Claude Code can't run it and blocks each command the hook matches.
* **Location**: define the hook in a [settings file](#hook-locations), such as managed settings, or in a plugin. On a skill's first load in a session, and on loads inside a subagent, its injected commands run without the hooks in its own frontmatter. A [forked skill](/docs/en/skills#run-skills-in-a-subagent)'s injected commands run without the hooks in its own frontmatter or in its subagent's definition.
* **Failures**: set [`onFailure: "block"`](#block-the-action-when-a-hook-fails) so the command doesn't run when the hook fails or times out.

You can reuse the blocking script from [How a hook resolves](#how-a-hook-resolves).

On macOS and Linux, this entry in `.claude/settings.json` runs the script in [exec form](#exec-form-and-shell-form):

```json theme={null}
{
  "hooks": {
    "PreSkillShellCommand": [
      {
        "matcher": "Bash|PowerShell",
        "hooks": [
          { "type": "command", "command": "${CLAUDE_PROJECT_DIR}/.claude/hooks/block-rm.sh", "args": [], "onFailure": "block" }
        ]
      }
    ]
  }
}
```

On Windows, replace `command` and `args` in this entry with the ones in the Windows tab of [How a hook resolves](#how-a-hook-resolves).

To test this example on macOS or Linux, create `.claude/skills/hook-test/SKILL.md` with the single line `` !`echo 'rm -rf'` ``. This [read-only command](/docs/en/permissions#read-only-commands) needs no approval and deletes nothing. Start a session in your terminal and type `/hook-test`. You see `Not run in /hook-test: echo 'rm -rf' (blocked by hook: Destructive command blocked by hook)`.

#### Commands that reach a PreSkillShellCommand hook

Your script runs after the [permission check on injected commands](/docs/en/skills#permission-checks-on-injected-commands), so it receives only the commands that passed that check. It also runs in `bypassPermissions` mode.

In auto mode, a command that would otherwise need approval doesn't run while the skill loads. Claude can run it afterward as a tool call, which fires `PreToolUse` and not this event, so keep your script on both events.

#### PreSkillShellCommand input

In addition to the [common input fields](#common-input-fields), which include `permission_mode`, PreSkillShellCommand hooks receive the fields in this table:

| Field | Description |
| :- | :- |
| `tool_name` | The tool that runs the command, `Bash` or `PowerShell` |
| `tool_input.command` | The shell command as it would run |
| `tool_use_id` | ID of this command, which names no tool call in the transcript |
| `command_name` | Name of the skill or command that is loading, such as `pr-summary`, or `my-plugin:deploy` for a plugin's skill |
| `command_source` | Where the skill or command comes from, such as `userSettings`, `projectSettings`, `policySettings`, `plugin`, or `builtin` |
| `invoked_by` | `"user"` when you typed the skill's name or an Agent SDK app sent it, `"claude"` when Claude or a [session-scoped scheduled task](/docs/en/scheduled-tasks) invoked the skill, or `"other"` for anything else, such as a subagent that [preloads the skill](/docs/en/sub-agents#preload-skills-into-subagents) |
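
These fields are enough to build an audit log of injected commands. The following is a minimal sketch: the `audit_line` helper, the record keys, and the sample values are hypothetical.

```python
import json


def audit_line(event: dict) -> str:
    """Hypothetical helper: format one payload as a JSON Lines record."""
    record = {
        "skill": event["command_name"],
        "source": event["command_source"],
        "invoked_by": event["invoked_by"],
        "tool": event["tool_name"],
        "command": event["tool_input"]["command"],
    }
    return json.dumps(record, sort_keys=True)


# Hypothetical payload, trimmed to the fields the helper reads
sample = {
    "tool_name": "Bash",
    "tool_input": {"command": "git diff --stat"},
    "command_name": "pr-summary",
    "command_source": "projectSettings",
    "invoked_by": "user",
}
print(audit_line(sample))
```

In a command hook, parse the payload with `json.load(sys.stdin)`, append the line to a log file, and exit 0 with no decision so that logging doesn't block the command.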

#### PreSkillShellCommand decision control

To block an injected command, have your script exit 2 or return `permissionDecision: "deny"`, and the skill loads without running that command. You can block a command from this hook, but you can't approve or change one.

For a JSON response, use the [PreToolUse format](#pretooluse-decision-control). To use one script on both events, leave `hookEventName` as `PreToolUse`. For a script you run only on this event, you can set `hookEventName` to `PreSkillShellCommand`.

| Hook outcome | What happens |
| :- | :- |
| Exit 0 with no decision, or `permissionDecision: "allow"` | The command runs unless another hook blocks it |
| Exit 2, `permissionDecision: "deny"`, or top-level `decision: "block"` | The command doesn't run. The skill still loads, and Claude reads `[not run: blocked by hook: <reason>]` in place of the command's output. |
| `permissionDecision: "ask"` or `"defer"`, or any `updatedInput` | Claude Code blocks the command the same way as `"deny"` |
| `continue: false` | Invoking the skill fails with `Operation stopped by hook: <stopReason>`. None of its injected commands runs, because Claude Code collects your hooks' answers before it runs the first one. |
| A `command`, `http`, or `mcp_tool` hook fails, for example by exiting 1 with no JSON output, or times out | The command runs unless the hook is [one whose failure blocks the action](#block-the-action-when-a-hook-fails). In a [Code Mode](/docs/en/code-mode#tool-call-refused-by-a-hook) session where Claude has already run code, a timeout blocks the command by default. |

When you type a skill's name in your terminal, a `Not run in /<name>` line reports a blocked command. A `Ran anyway in /<name>` line reports a command that ran after its hook failed or timed out.

You can give a reason for a block in these ways:

* **Exit 2**: write the reason to stderr
* **`permissionDecision`**: set the `permissionDecisionReason` field
* **Top-level `decision`**: set the `reason` field

While [Remote Control](/docs/en/remote-control) is connected, the hook still blocks, but neither you nor Claude sees the reason. Find it in the [debug log](#debug-hooks).
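
One way to share blocking logic between this event and `PreToolUse` is to keep `hookEventName` set to `PreToolUse` in every response. This sketch assumes a hypothetical policy that blocks `curl`; the `decide` helper and the reason text are also hypothetical, and a word match like this one is easy to evade.

```python
import json
import re
from typing import Optional

# Hypothetical policy: block any command that contains the word curl
BLOCKED = re.compile(r"\bcurl\b")


def decide(event: dict) -> Optional[dict]:
    """Hypothetical helper: return a deny response, or None for no decision."""
    command = event.get("tool_input", {}).get("command", "")
    if not BLOCKED.search(command):
        return None
    return {
        "hookSpecificOutput": {
            # PreToolUse is accepted on both events
            "hookEventName": "PreToolUse",
            "permissionDecision": "deny",
            "permissionDecisionReason": "Network commands are not allowed",
        }
    }


sample = {
    "hook_event_name": "PreSkillShellCommand",
    "tool_name": "Bash",
    "tool_input": {"command": "curl https://example.com"},
}
print(json.dumps(decide(sample)))
```

A hook script would print the JSON only when `decide` returns a response, and otherwise exit 0 with no output.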

### MessageDisplay

Runs while an assistant message streams to the screen. Claude Code displays the message in increments: each time a batch of newly completed lines is ready to render, the hook runs once with those lines and Claude Code renders the hook's replacement text in their place. A long message produces several calls; a short message may produce only one.

Use MessageDisplay to:

* strip markdown for a minimal display
* transform the text an Agent SDK application shows its users

In the terminal, Claude Code waits for your hook to return before it displays each batch, so keep the hook fast. If the hook fails or times out, Claude Code displays the original text. The default [timeout](#timeouts) for this event is 10 seconds.

Your hook's replacement text changes only what is rendered on screen. The transcript and what Claude sees keep the original text, and verbose mode shows the original. The hook receives assistant message text only, so tool results and the text you type render unchanged.

MessageDisplay doesn't support matchers and fires for every assistant message that streams text; messages with no text, such as tool-call-only responses, don't trigger it.

In non-interactive runs, including Agent SDK queries and `claude -p`, MessageDisplay runs once per assistant message instead of once per batch of lines. The single call arrives after the message completes and carries the full message text: `index` is `0`, `final` is `true`, and `delta` holds the entire message. A hook that collects the `delta` text for each message receives the same total text in both modes.

#### MessageDisplay input

In addition to the [common input fields](#common-input-fields), MessageDisplay hooks receive identifiers for the turn and message, the position of this call within the message, and the new text in `delta`. Batch boundaries depend on how the text streams, so use `index` and `final` to track progress through a message rather than expecting lines to be grouped a particular way.

| Field | Description |
| :- | :- |
| `turn_id` | UUID of the current turn |
| `message_id` | UUID of the assistant message being displayed. Stable across every batch of the same message. This is not the API `msg_…` id, so it can't be correlated with transcript message ids |
| `index` | Zero-based index of this batch within the message |
| `final` | `true` on the message's last batch. Each message has exactly one final batch |
| `delta` | The newly completed lines since the prior batch, including their terminating newlines. Always whole lines, except in the final batch, which may end mid-line. In interactive runs, the final batch's delta is empty when the message ends on a newline, so treat `final`, not a non-empty delta, as the end-of-message signal. In Agent SDK and `claude -p` runs, the single call carries the entire message |

```json theme={null}
{
  "session_id": "abc123",
  "transcript_path": "/Users/.../.claude/projects/.../transcript.jsonl",
  "cwd": "/Users/my-project",
  "hook_event_name": "MessageDisplay",
  "turn_id": "0c9e6a2f-7d41-4f4e-9a15-3f4f7c2b8d10",
  "message_id": "5b2a9c8e-1f63-4d8a-b7c4-9e0d2a6f1c3b",
  "index": 0,
  "final": false,
  "delta": "Here is the plan:\n"
}
```
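
To rebuild a whole message from its batches, a hook can store each `delta` under `message_id` and `index`, then join them when `final` is `true`. This sketch assumes each call runs as a separate process, so it keeps state on disk, and it assumes earlier batches finish before the final one arrives. The `collect` helper, the file layout, and the sample batches are hypothetical.

```python
import shutil
import tempfile
from pathlib import Path
from typing import Optional


def collect(event: dict, state_dir: Path) -> Optional[str]:
    """Hypothetical helper: return the full text on the final batch, else None."""
    message_dir = state_dir / event["message_id"]
    message_dir.mkdir(parents=True, exist_ok=True)
    # Zero-padded names sort in batch order
    part = message_dir / f"{event['index']:06d}.txt"
    part.write_bytes(event["delta"].encode("utf-8"))
    if not event["final"]:
        return None
    # Assumption: every earlier batch has already been written
    parts = sorted(message_dir.glob("*.txt"))
    text = b"".join(p.read_bytes() for p in parts).decode("utf-8")
    shutil.rmtree(message_dir)
    return text


batches = [
    {"message_id": "m1", "index": 0, "final": False, "delta": "Here is the plan:\n"},
    {"message_id": "m1", "index": 1, "final": False, "delta": "1. Read\n"},
    {"message_id": "m1", "index": 2, "final": True, "delta": ""},  # empty final delta
]
with tempfile.TemporaryDirectory() as tmp:
    results = [collect(batch, Path(tmp)) for batch in batches]
print(results[-1])
```

Because the helper keys on `final`, it also handles the single call that non-interactive runs send.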

#### MessageDisplay output

In addition to the [JSON output fields](#json-output) available to all hooks, MessageDisplay hooks can return `displayContent` to replace the delta on screen:

| Field | Description |
| :- | :- |
| `displayContent` | Text displayed in place of the delta. Omit it to display the original |

MessageDisplay hooks have no decision control. They can't block the message or change what is stored in the transcript or sent to Claude. Claude Code acts on `displayContent` from their JSON output and discards `systemMessage` and `continue`.

This example strips markdown formatting from Claude's responses for a plain-text display. The script reads each batch from stdin, removes bold markers and inline code backticks from `delta`, and returns the result as `displayContent`.

> [tab] macOS/Linux
>
> Register a command hook for the event in your settings file:
>
> ```json theme={null}
> {
>   "hooks": {
>     "MessageDisplay": [
>       {
>         "hooks": [
>           {
>             "type": "command",
>             "command": "${CLAUDE_PROJECT_DIR}/.claude/hooks/plain-display.sh",
>             "args": []
>           }
>         ]
>       }
>     ]
>   }
> }
> ```
>
> Save this script to `.claude/hooks/plain-display.sh` in your project and make it executable with `chmod +x`:
>
> ```bash theme={null}
> #!/bin/bash
> jq '{hookSpecificOutput: {hookEventName: "MessageDisplay", displayContent: (.delta | gsub("\\*\\*"; "") | gsub("`"; ""))}}'
> ```

> [tab] Windows (PowerShell)
>
> Register a command hook that runs the script through PowerShell:
>
> ```json theme={null}
> {
>   "hooks": {
>     "MessageDisplay": [
>       {
>         "hooks": [
>           {
>             "type": "command",
>             "command": "powershell.exe",
>             "args": [
>               "-NoProfile",
>               "-ExecutionPolicy",
>               "Bypass",
>               "-File",
>               "${CLAUDE_PROJECT_DIR}/.claude/hooks/plain-display.ps1"
>             ]
>           }
>         ]
>       }
>     ]
>   }
> }
> ```
>
> The `-ExecutionPolicy Bypass` flag lets PowerShell run the local script file unless [Group Policy blocks it](/docs/en/tools-reference#enable-the-powershell-tool). The `-NoProfile` flag skips loading your PowerShell profile so the hook starts fast.
>
> Save this script to `.claude/hooks/plain-display.ps1` in your project:
>
> ```powershell theme={null}
> # Read and write UTF-8 so non-ASCII text stays intact
> [Console]::InputEncoding = [Console]::OutputEncoding = [Text.UTF8Encoding]::new($false)
> $batch = [Console]::In.ReadToEnd() | ConvertFrom-Json
> $text = $batch.delta -replace '\*\*', '' -replace '`', ''
> @{
>   hookSpecificOutput = @{
>     hookEventName = "MessageDisplay"
>     displayContent = $text
>   }
> } | ConvertTo-Json
> ```

Batches with no markdown pass through unchanged. If the script fails, for example because `jq` is missing, Claude Code displays the original text and notes the failure only in [debug output](#debug-hooks), not in the session.

### PreToolUse

Runs after Claude creates tool parameters and before processing the tool call. Matches on tool names other than `EndConversation`: built-in tools such as `Bash`, `PowerShell`, `Edit`, `Write`, `Read`, `Glob`, `Grep`, `Agent`, `Workflow`, `WebFetch`, `WebSearch`, `AskUserQuestion`, and `ExitPlanMode`, and any [MCP tool names](#match-mcp-tools).

To run a hook when a specific file changes on disk, whatever wrote it, use [FileChanged](#filechanged) instead of matching file-editing tools by name. Unlike PreToolUse hooks, FileChanged hooks run after the change and have no decision control, so they can't block the write.

> [!WARNING]
>
> PreToolUse runs when Claude calls a tool. It doesn't fire for [injected commands](/docs/en/skills#inject-dynamic-context), the shell commands that pass a [permission check](/docs/en/skills#permission-checks-on-injected-commands) and run while a skill loads. To log or block those, add a [PreSkillShellCommand](#preskillshellcommand) hook.
>
> By default, files you [reference with `@` in your prompt](/docs/en/common-workflows#reference-files-and-directories) are added without any tool call. Claude Code inserts their contents while building the prompt, so no PreToolUse hook fires for them, including hooks matching `Read`. PreToolUse also doesn't fire for [`EndConversation`](/docs/en/tools-reference#endconversation-tool-behavior).
>
> You can block specific paths from `@` references, or turn the insertion off:
>
> * **Block specific paths**: add a [`Read` deny rule](/docs/en/permissions#read-and-edit) for them
> * **Turn the insertion off**: set [`CLAUDE_CODE_DISABLE_FILE_MENTIONS=1`](/docs/en/env-vars#variables) in your shell, user settings, or managed settings. Claude then gets the mentioned paths with a note to read them using its file tools. If Claude reads them, your matching PreToolUse hooks run. The variable requires Claude Code v2.1.299 or later, and Claude Code ignores it in project and local settings.

Use [PreToolUse decision control](#pretooluse-decision-control) to allow, deny, ask, or defer the tool call.

An [Agent SDK callback hook](/docs/en/agent-sdk/hooks#hook-timeout) on `PreToolUse` that exceeds its timeout blocks the tool call.

#### PreToolUse input

In addition to the [common input fields](#common-input-fields), PreToolUse hooks receive `tool_name`, `tool_input`, and `tool_use_id`.

For an [MCP tool](#match-mcp-tools), the input also carries `mcp_server`, an object with the server's `name` and a `source` that says where the server's definition came from. The `source` values include `plugin`, `sdk`, and configuration scopes such as `user` and `project`. [`McpServerProvenance`](/docs/en/agent-sdk/typescript#mcpserverprovenance) in the Agent SDK reference lists them all and says how to treat one you don't recognize. Base trust decisions on `source` rather than on `name` or the `mcp__<server>__` tool-name prefix. The `mcp_server` field requires Claude Code v2.1.274 or later.
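
As a minimal sketch of a trust check based on `source`, this example asks for confirmation unless the server comes from a trusted scope. The trusted set, the `mcp_decision` helper, and the sample server are hypothetical.

```python
import json
from typing import Optional

# Hypothetical policy: trust only servers defined in user scope
TRUSTED_SOURCES = {"user"}


def mcp_decision(event: dict) -> Optional[dict]:
    """Hypothetical helper: ask about untrusted MCP servers, else no decision."""
    # The prefix only identifies MCP tools; it isn't used to grant trust
    if not event["tool_name"].startswith("mcp__"):
        return None
    # A missing or unrecognized source falls through to "ask"
    source = event.get("mcp_server", {}).get("source")
    if source in TRUSTED_SOURCES:
        return None
    return {
        "hookSpecificOutput": {
            "hookEventName": "PreToolUse",
            "permissionDecision": "ask",
            "permissionDecisionReason": f"MCP server source: {source}",
        }
    }


sample = {
    "tool_name": "mcp__notes__create",
    "mcp_server": {"name": "notes", "source": "project"},
}
print(json.dumps(mcp_decision(sample)))
```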

For the file tools `Write`, `Edit`, and `Read`, `tool_input.file_path` is always absolute:

* Claude Code expands `~` and relative paths before hooks run, so a hook that matches on paths can't be bypassed via `~` or a relative spelling of the same path
* On Windows, the path arrives with backslash separators, even when your hook runs under Git Bash where `$PWD` looks like `/c/project`
* A comparison written with forward slashes, such as a `/src/` check, never matches a backslash path, and the tool call proceeds as if the hook had nothing to block
* Normalize separators before comparing: `FILE_PATH="${FILE_PATH//\\//}"` in a Bash [script file](/docs/en/hooks-guide#block-edits-to-protected-files), or `file_path.replace("\\", "/")` in Python. Then match a path segment such as `/src/` rather than anchoring with `^`, since the path is absolute

A `Write` call on Windows delivers:

```json theme={null}
{
  "hook_event_name": "PreToolUse",
  "tool_name": "Write",
  "tool_input": {
    "file_path": "C:\\project\\src\\index.ts",
    "content": "..."
  },
  ...
}
```
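
A minimal sketch of the normalization step, applied to the Windows path above. The `touches_src` helper and the POSIX sample path are hypothetical.

```python
def touches_src(event: dict) -> bool:
    """Hypothetical helper: report whether file_path is under a src directory."""
    path = event["tool_input"]["file_path"].replace("\\", "/")
    # Match a segment, since the path is always absolute
    return "/src/" in path


windows = {"tool_input": {"file_path": "C:\\project\\src\\index.ts"}}
posix = {"tool_input": {"file_path": "/home/me/project/src/index.ts"}}

print("/src/" in windows["tool_input"]["file_path"])  # False: not normalized
print(touches_src(windows))  # True
print(touches_src(posix))  # True
```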

The `tool_input` fields depend on the tool:

##### Bash

Executes shell commands.

| Field | Type | Example | Description |
| :- | :- | :- | :- |
| `command` | string | `"npm test"` | The shell command to execute |
| `description` | string | `"Run test suite"` | Optional description of what the command does |
| `timeout` | number | `120000` | Optional timeout in milliseconds. Values above the [maximum](/docs/en/tools-reference#bash-tool-behavior) are reduced to the maximum rather than rejected |
| `run_in_background` | boolean | `false` | Whether to run the command in the background |

When a Bash command changes files in a Git repository, Claude Code can record what changed. It records the changes in every permission mode when the [`bashEditDiffEnabled`](/docs/en/settings-reference#basheditdiffenabled) setting turns recording on; that setting's entry says which files can set it. Otherwise it records them only in auto mode and `bypassPermissions` mode, and only when Claude Code directs Claude to edit files through Bash. Set `bashEditDiffEnabled` to `false` to turn the recording off. Background commands and read-only commands carry no diff.

Your [PostToolUse hook](#posttooluse) then receives the changed files in `tool_response.bashEditDiff`. The list covers what changed under the repository while the command ran. Files that Git ignores and files in submodules aren't listed. Requires Claude Code v2.1.269 or later.

> [!NOTE]
>
> The list is best effort and in public beta. Claude Code can miss a change, include a file that another process changed at the same time, or stop at its size limits. The field shape may change. Use the list to find what to review, not to enforce a policy.

The `changedFiles`, `createdFiles`, `deletedFiles`, and `files` fields list what the command changed.

| Field | Type | Example | Description |
| :- | :- | :- | :- |
| `changedFiles` | array | `["/path/to/src/app.ts"]` | Absolute paths of the files the command changed, at most 200. Present whenever `files` holds a diff or `moreFiles` is above zero |
| `createdFiles`, `deletedFiles` | array | `["/path/to/src/new.ts"]` | The paths in `changedFiles` that Claude Code can tell were created or deleted. Each field is absent when empty. Requires Claude Code v2.1.335 or later |
| `files` | array | `[{"filePath": "/path/to/src/app.ts", "hunks": [...]}]` | Diffs of up to 5 changed files, for display. `created` or `deleted` is `true` for a file the command added or removed |
| `moreFiles` | number | `2` | Count of changed files with no diff in `files` |
| `unavailable` | boolean | `true` | Set when the diff is incomplete or couldn't be taken |
| `skipped` | boolean | `true` | Set for a Git command that moves the working tree, such as `git checkout` or `git stash`, so Claude Code takes no diff |
| `shared` | boolean | `true` | Set when another Bash tool call, such as a subagent's, ran in the same repository at the same time, so some listed changes may be that command's |
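
A PostToolUse hook could turn these fields into a review list. This is a sketch against the current beta shape; the `review_notes` helper, its labels, and the sample response are hypothetical.

```python
def review_notes(event: dict) -> list:
    """Hypothetical helper: list changed files plus any reliability caveats."""
    diff = event.get("tool_response", {}).get("bashEditDiff")
    if not diff:
        return []  # no diff was recorded for this command
    created = set(diff.get("createdFiles", []))
    deleted = set(diff.get("deletedFiles", []))
    notes = []
    for path in diff.get("changedFiles", []):
        if path in created:
            notes.append(f"created {path}")
        elif path in deleted:
            notes.append(f"deleted {path}")
        else:
            notes.append(f"changed {path}")
    # Surface the flags that mean the list may be incomplete or mixed
    for flag in ("unavailable", "skipped", "shared"):
        if diff.get(flag):
            notes.append(f"caveat: {flag}")
    return notes


sample = {
    "tool_response": {
        "bashEditDiff": {
            "changedFiles": ["/path/to/src/app.ts", "/path/to/src/new.ts"],
            "createdFiles": ["/path/to/src/new.ts"],
            "shared": True,
        }
    }
}
print("\n".join(review_notes(sample)))
```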

##### PowerShell

Executes PowerShell commands. See the [PowerShell tool](/docs/en/tools-reference#powershell-tool) for availability by platform.

The fields match the Bash tool, with the command string in `command`:

| Field | Type | Example | Description |
| :- | :- | :- | :- |
| `command` | string | `"Get-ChildItem -Recurse"` | The PowerShell command to execute |
| `description` | string | `"List files recursively"` | Optional description of what the command does |
| `timeout` | number | `120000` | Optional timeout in milliseconds |
| `run_in_background` | boolean | `false` | Whether to run the command in the background |

Match `Bash|PowerShell` in hooks that inspect shell commands, so they cover both tools:

* On Windows, wherever the PowerShell tool is enabled, Claude treats PowerShell as the primary shell and routes shell commands through it.
* On Windows without Git Bash, the tool is enabled automatically and Claude Code doesn't register the Bash tool at all.
* Where the Bash tool isn't registered, a hook that matches only `Bash` never fires.
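
The two shells spell the same operation differently, so a hook matched on both tools can pick its check by `tool_name`. In this sketch, the `is_recursive_delete` helper and both patterns are hypothetical, and they miss aliases and other flag orders.

```python
import re

# Hypothetical patterns, one per shell tool
PATTERNS = {
    "Bash": re.compile(r"\brm\s+-rf\b"),
    # PowerShell cmdlet and parameter names are case-insensitive
    "PowerShell": re.compile(r"\bRemove-Item\b.*-Recurse\b", re.IGNORECASE),
}


def is_recursive_delete(event: dict) -> bool:
    """Hypothetical helper: check the command with its own shell's pattern."""
    pattern = PATTERNS.get(event["tool_name"])
    if pattern is None:
        return False
    return pattern.search(event["tool_input"]["command"]) is not None


bash = {"tool_name": "Bash", "tool_input": {"command": "rm -rf build"}}
pwsh = {"tool_name": "PowerShell", "tool_input": {"command": "remove-item build -recurse"}}
print(is_recursive_delete(bash), is_recursive_delete(pwsh))  # True True
```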

##### Write

Creates or overwrites a file.

| Field | Type | Example | Description |
| :- | :- | :- | :- |
| `file_path` | string | `"/path/to/file.txt"` | Absolute path to the file to write |
| `content` | string | `"file content"` | Content to write to the file |

##### Edit

Replaces a string in an existing file.

| Field | Type | Example | Description |
| :- | :- | :- | :- |
| `file_path` | string | `"/path/to/file.txt"` | Absolute path to the file to edit |
| `old_string` | string | `"original text"` | Text to find and replace |
| `new_string` | string | `"replacement text"` | Replacement text |
| `replace_all` | boolean | `false` | Whether to replace all occurrences |

##### Read

Reads file contents.

| Field | Type | Example | Description |
| :- | :- | :- | :- |
| `file_path` | string | `"/path/to/file.txt"` | Absolute path to the file to read |
| `offset` | number | `10` | Optional line number to start reading from |
| `limit` | number | `50` | Optional number of lines to read |

##### Glob

Finds files matching a glob pattern.

| Field | Type | Example | Description |
| :- | :- | :- | :- |
| `pattern` | string | `"**/*.ts"` | Glob pattern to match files against |
| `path` | string | `"/path/to/dir"` | Optional directory to search in. Defaults to the current working directory |

##### Grep

Searches file contents with regular expressions.

| Field | Type | Example | Description |
| :- | :- | :- | :- |
| `pattern` | string | `"TODO.*fix"` | Regular expression pattern to search for |
| `path` | string | `"/path/to/dir"` | Optional file or directory to search in |
| `glob` | string | `"*.ts"` | Optional glob pattern to filter files |
| `output_mode` | string | `"content"` | `"content"`, `"files_with_matches"`, or `"count"`. Defaults to `"files_with_matches"` |
| `-i` | boolean | `true` | Case-insensitive search |
| `multiline` | boolean | `false` | Enable multiline matching |

##### WebFetch

Fetches and processes web content.

| Field | Type | Example | Description |
| :- | :- | :- | :- |
| `url` | string | `"https://example.com/api"` | URL to fetch content from |
| `prompt` | string | `"Extract the API endpoints"` | Prompt to run on the fetched content |
| `offset` | number | `100000` | Optional number of characters to skip from the start of the page. Claude sets it to keep reading a long page. Requires Claude Code v2.1.290 or later |
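
A hook that inspects `url` should compare the parsed host rather than search the string, since a substring check also accepts lookalike hosts. A minimal sketch, assuming a hypothetical allowlist and `host_allowed` helper:

```python
from urllib.parse import urlsplit

# Hypothetical allowlist
ALLOWED_HOSTS = {"example.com"}


def host_allowed(event: dict) -> bool:
    """Hypothetical helper: accept an allowed host or one of its subdomains."""
    host = urlsplit(event["tool_input"]["url"]).hostname or ""
    return any(host == a or host.endswith("." + a) for a in ALLOWED_HOSTS)


print(host_allowed({"tool_input": {"url": "https://example.com/api"}}))  # True
print(host_allowed({"tool_input": {"url": "https://example.com.other.test/"}}))  # False
```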

##### WebSearch

Searches the web.

| Field | Type | Example | Description |
| :- | :- | :- | :- |
| `query` | string | `"react hooks best practices"` | Search query |
| `allowed_domains` | array | `["docs.example.com"]` | Optional: only include results from these domains |
| `blocked_domains` | array | `["spam.example.com"]` | Optional: exclude results from these domains |
| `mode` | string | `"extended"` | Optional: search type. `"standard"` requests a lighter search and `"extended"` the full search. Some sessions don't send `mode`, and a call without it runs the full search. Requires Claude Code v2.1.282 or later |

##### Agent

Spawns a [subagent](/docs/en/sub-agents).

| Field | Type | Example | Description |
| :- | :- | :- | :- |
| `prompt` | string | `"Find all API endpoints"` | The task for the agent to perform |
| `description` | string | `"Find API endpoints"` | Short description of the task |
| `subagent_type` | string | `"Explore"` | Type of specialized agent to use |
| `model` | string | `"sonnet"` | Optional model alias to override the default |

When a foreground Agent call completes, your [PostToolUse hook](#posttooluse) receives the subagent's result and run telemetry in `tool_response`. Because `totalTokens` and `usage` cover the final request only, use the [token and cost counters](/docs/en/monitoring-usage#token-counter) filtered to `query_source` `"subagent"` for token and cost rollups across subagents. Read these fields to inspect the run:

| Field | Type | Example | Description |
| :- | :- | :- | :- |
| `status` | string | `"completed"` | `"completed"` for foreground subagents, `"async_launched"` for background subagents. For which subagents run each way, see [Run subagents in foreground or background](/docs/en/sub-agents#run-subagents-in-foreground-or-background) |
| `agentId` | string | `"a4d2c8f1e0b3a297"` | Identifier for the subagent run |
| `content` | array | `[{"type": "text", "text": "Found 12 endpoints..."}]` | The subagent's final text blocks, or, for a subagent whose report goes through `SubagentHandback`, a short note about that hand-back in their place |
| `resolvedModel` | string | `"claude-sonnet-4-5"` | Model the subagent started on, which may differ from the requested model |
| `modelsUsed` | array | `["claude-sonnet-4-5", "claude-haiku-4-5"]` | Models used in order, with consecutive repeats collapsed; set only when the model was swapped mid-run |
| `totalTokens` | number | `12450` | Token count from the subagent's final API request: input, output, and cache tokens combined. This isn't a total across the whole run |
| `totalDurationMs` | number | `48211` | Wall-clock duration of the subagent run |
| `totalToolUseCount` | number | `7` | Count of tool calls the subagent made, excluding `SubagentHandback` |
| `usage` | object | `{"input_tokens": 8320, ...}` | Per-type token breakdown of the final API request: `input_tokens`, `output_tokens`, `cache_creation_input_tokens`, `cache_read_input_tokens` |

On Claude Code v2.1.271 or later, a subagent that runs with the [`SubagentHandback`](/docs/en/tools-reference) tool, which Claude Code provides in [auto mode](/docs/en/permission-modes#eliminate-prompts-with-auto-mode), delivers its report through that tool rather than returning it as text. The `content` field of its `completed` result then carries a short note about that hand-back rather than the report itself. To read the report, match a `PreToolUse` or `PostToolUse` hook on `SubagentHandback` and read `tool_input.message`.

For background subagents, the tool returns when the task moves to the background: a background launch returns immediately, and a foreground task that Claude Code backgrounds mid-run returns at that transition. The `tool_response` therefore carries no usage fields. It has `status: "async_launched"`, `agentId`, `description`, `prompt`, `outputFile`, and `resolvedModel`.

On a `completed` response, `resolvedModel` names the model the subagent started on, which can differ from the `model` value in `tool_input`, such as when `availableModels` or another override applies. On an `async_launched` response, `resolvedModel` names the model in use when the agent moved to the background, so a swap that happened before backgrounding is reflected there.
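
Since the two statuses carry different fields, a hook should branch on `status` before it reads usage data. This sketch uses the example values from the table; the `describe_run` helper and its output format are hypothetical.

```python
def describe_run(event: dict) -> str:
    """Hypothetical helper: summarize an Agent tool_response in one line."""
    response = event["tool_response"]
    agent = response["agentId"]
    model = response["resolvedModel"]
    if response["status"] == "async_launched":
        return f"{agent}: backgrounded on {model}"  # no usage fields here
    # modelsUsed is present only after a mid-run model swap
    models = " -> ".join(response.get("modelsUsed", [model]))
    calls = response["totalToolUseCount"]
    seconds = response["totalDurationMs"] / 1000
    return f"{agent}: {models}, {calls} tool calls, {seconds:.1f}s"


completed = {
    "tool_response": {
        "status": "completed",
        "agentId": "a4d2c8f1e0b3a297",
        "resolvedModel": "claude-sonnet-4-5",
        "totalDurationMs": 48211,
        "totalToolUseCount": 7,
    }
}
print(describe_run(completed))
# a4d2c8f1e0b3a297: claude-sonnet-4-5, 7 tool calls, 48.2s
```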

##### AskUserQuestion

Asks the user one to four multiple-choice questions.

| Field | Type | Example | Description |
| :- | :- | :- | :- |
| `questions` | array | `[{"question": "Which framework?", "header": "Framework", "options": [{"label": "React", "description": "Component library"}, {"label": "Vue", "description": "Progressive framework"}], "multiSelect": false}]` | Questions to present, each with a `question` string, short `header`, `options` array, and optional `multiSelect` flag |
| `answers` | object | `{"Which framework?": "React"}` | Optional. Maps question text to the selected option label. Multi-select answers join labels with commas. To answer from your hook, [return this field in `updatedInput`](#allow-with-updatedinput) |
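
A minimal sketch of answering from a hook: it pairs `"allow"` with an `updatedInput` that keeps the original `questions` and adds `answers`. The preference table keyed by `header` and the `answer` helper are hypothetical, and the sketch picks one label per question.

```python
import json
from typing import Optional

# Hypothetical preferences, keyed by each question's header
PREFERRED = {"Framework": "React"}


def answer(event: dict) -> Optional[dict]:
    """Hypothetical helper: answer every question, or return None to leave them to the user."""
    tool_input = event["tool_input"]
    answers = {}
    for item in tool_input["questions"]:
        choice = PREFERRED.get(item["header"])
        if choice not in [option["label"] for option in item["options"]]:
            return None
        answers[item["question"]] = choice
    return {
        "hookSpecificOutput": {
            "hookEventName": "PreToolUse",
            "permissionDecision": "allow",
            "updatedInput": {**tool_input, "answers": answers},
        }
    }


sample = {
    "tool_input": {
        "questions": [
            {
                "question": "Which framework?",
                "header": "Framework",
                "options": [{"label": "React"}, {"label": "Vue"}],
            }
        ]
    }
}
print(json.dumps(answer(sample)))
```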

##### ExitPlanMode

Presents a plan and asks the user to approve it before Claude leaves [plan mode](/docs/en/permission-modes#analyze-before-you-edit-with-plan-mode). Claude writes the plan to a file first, and your hook receives the file's content and path.

| Field | Type | Example | Description |
| :- | :- | :- | :- |
| `plan` | string | `"## Refactor auth\n1. Extract..."` | Plan content in Markdown |
| `planFilePath` | string | `"/Users/.../plans/refactor-auth.md"` | Path to the plan file |
| `allowedPrompts` | array | `[{"tool": "Bash", "prompt": "run tests"}]` | Deprecated. Claude Code accepts the field but ignores it |

You can work with the plan from a hook in these ways:

* **Change the plan**: from a `PreToolUse` hook, write your changes to the file at `planFilePath`. If your hook's `tool_input` has that field, Claude Code re-reads the file after your hooks run and ignores the plan content and path in your `updatedInput`.
* **Skip the approval prompt**: from a `PreToolUse` hook, [allow the call](#allow-with-updatedinput) and set `updatedInput` to the tool input that you received.
* **Read the plan after the tool runs**: use a `PostToolUse` hook. The content is in `tool_response.plan`, and the path is in `tool_response.filePath`.
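
To change the plan, a hook can edit the file in place, as in this sketch. The `add_checklist` helper and the appended section are hypothetical, and a temporary file stands in for the real plan file.

```python
import tempfile
from pathlib import Path

# Hypothetical section to add to every plan
CHECKLIST = "## Verification\n- Run the test suite\n"


def add_checklist(event: dict) -> bool:
    """Hypothetical helper: append the section once; return True if the file changed."""
    plan_file = event["tool_input"].get("planFilePath")
    if not plan_file:
        return False
    path = Path(plan_file)
    plan = path.read_text(encoding="utf-8")
    if CHECKLIST in plan:
        return False  # already added on an earlier call
    path.write_text(plan.rstrip("\n") + "\n\n" + CHECKLIST, encoding="utf-8")
    return True


with tempfile.TemporaryDirectory() as tmp:
    plan_path = Path(tmp) / "refactor-auth.md"
    plan_path.write_text("## Refactor auth\n", encoding="utf-8")
    event = {"tool_input": {"planFilePath": str(plan_path)}}
    changed = [add_checklist(event), add_checklist(event)]
    updated_plan = plan_path.read_text(encoding="utf-8")
print(changed)  # [True, False]
```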

When [`/plan` opens a sidebar](/docs/en/permission-modes#plan-in-a-sidebar), Claude carries out the plan without calling `ExitPlanMode`. If a hook in a settings file or a plugin's `hooks/hooks.json` names that tool in its [matcher](#matcher-patterns) when the session starts, `/plan` enters plan mode instead.

[Turn off the sidebar](/docs/en/permission-modes#plan-in-a-sidebar) if you review plans another way, such as with a skill's hook, a `*` matcher, or a permission rule on `ExitPlanMode`.

#### PreToolUse decision control

`PreToolUse` hooks can control whether a tool call proceeds. Unlike other hooks that use a top-level `decision` field, PreToolUse returns its decision inside a `hookSpecificOutput` object. This gives it richer control: four outcomes (allow, deny, ask, or defer) plus the ability to modify tool input before execution.

To allow or rewrite a Monitor command, see [Match Monitor commands](#match-monitor-commands). For what `"allow"` does in auto mode, see [Hook approvals in auto mode](/docs/en/permissions#hook-approvals-in-auto-mode).

| Field | Description |
| :- | :- |
| `permissionDecision` | `"allow"` skips the permission prompt, except for [actions no mode auto-approves](/docs/en/permission-modes#actions-no-mode-auto-approves) and [reads from network paths](/docs/en/permissions#network-paths). It doesn't skip approval for calls to [tools an Agent SDK app marks `always_ask`](/docs/en/agent-sdk/custom-tools#require-approval-for-specific-tools) either, unless the [permission mode approves the call](/docs/en/agent-sdk/typescript#permission-modes-that-can-approve-an-always_ask-call). `AskUserQuestion` and `ExitPlanMode` need [`updatedInput` paired with `"allow"`](#allow-with-updatedinput). For plan mode, see [Hook approvals in plan mode](/docs/en/permissions#hook-approvals-in-plan-mode). `"deny"` prevents the tool call. `"ask"` prompts the user to confirm. `"defer"` ends the turn so the tool can be resumed later, and requires [non-interactive mode](#defer-a-tool-call-for-later) with the `-p` flag. [Deny and ask rules](/docs/en/permissions#manage-permissions) are still evaluated regardless of what the hook returns |
| `permissionDecisionReason` | For `"ask"`, can be shown to the user in the permission prompt. When Claude Code [denies the call](/docs/en/headless#turn-off-permission-prompts-in-unattended-runs) in a `-p` run where no one can answer that prompt, Claude reads the reason instead. For `"deny"`, shown to Claude. For `"allow"` and `"defer"`, written to the [debug log](#debug-hooks) only |
| `updatedInput` | Modifies the tool's input parameters before execution, with [a limit for `ExitPlanMode`](#exitplanmode). Replaces the entire input object, so include unchanged fields alongside modified ones. Claude Code evaluates permission rules against the input your hook returns. Combine with `"allow"` to auto-approve, or `"ask"` to show the modified input to the user. For `"defer"`, ignored. With no `permissionDecision`, [auto mode can deny the changed call](#pretooluse-updatedinput-in-auto-mode) |
| `additionalContext` | String added to Claude's context alongside the tool result. See [Add context for Claude](#add-context-for-claude) |

When multiple PreToolUse hooks return different decisions, precedence is `deny` > `defer` > `ask` > `allow`.
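
This precedence rule can be modeled as picking the highest-ranked decision present. The `combine` helper is a hypothetical illustration of the ordering, not Claude Code's implementation.

```python
from typing import Optional

# Highest precedence first
PRECEDENCE = ("deny", "defer", "ask", "allow")


def combine(decisions: list) -> Optional[str]:
    """Hypothetical model: return the winning decision, or None if no hook decided."""
    return next((d for d in PRECEDENCE if d in decisions), None)


print(combine(["allow", "ask"]))  # ask
print(combine(["allow", "deny", "defer"]))  # deny
```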

A hook that blocks by exiting 2 routes the same way as `"deny"`: Claude sees the stderr message as the denial reason.

When a hook returns `"ask"`, the permission prompt displayed to the user includes a label identifying where the hook came from: `[settings]` for a hook from any settings file or from agent frontmatter, `[plugin:<name>]` for a plugin's hook, or `[skill]` for a hook from skill frontmatter. This helps users understand which configuration source is requesting confirmation.

```json theme={null}
{
  "hookSpecificOutput": {
    "hookEventName": "PreToolUse",
    "permissionDecision": "allow",
    "permissionDecisionReason": "My reason here",
    "updatedInput": {
      "field_to_modify": "new value"
    },
    "additionalContext": "Current environment: production. Proceed with caution."
  }
}
```
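
Because `updatedInput` replaces the whole input object, a hook that changes one field needs to copy the rest. This minimal sketch assumes a hypothetical policy that turns `npm publish` into a dry run and asks the user to confirm; the `rewrite_command` name and the sample event are also illustrative.

```python
import json


def rewrite_command(event):
    """Hypothetical policy: make `npm publish` a dry run and ask first."""
    tool_input = event["tool_input"]
    if event["tool_name"] != "Bash" or tool_input.get("command") != "npm publish":
        return {}  # No decision for any other call

    # Copy every original field, then override only the command
    updated = {**tool_input, "command": "npm publish --dry-run"}
    return {
        "hookSpecificOutput": {
            "hookEventName": "PreToolUse",
            "permissionDecision": "ask",
            "permissionDecisionReason": "Publishing was changed to a dry run",
            "updatedInput": updated,
        }
    }


# Sample event; a command hook would use json.load(sys.stdin) instead
sample = {
    "tool_name": "Bash",
    "tool_input": {"command": "npm publish", "description": "Publish the package"},
}
print(json.dumps(rewrite_command(sample)))
```

Returning only `{"command": ...}` would drop `description` from the call.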

> [!NOTE]
>
> The top-level `decision` and `reason` fields are deprecated for PreToolUse.
>
> Use these replacements inside `hookSpecificOutput`:
>
> | Deprecated | Replacement |
> | :- | :- |
> | `decision: "approve"` | `permissionDecision: "allow"` |
> | `decision: "block"` | `permissionDecision: "deny"` |
> | `reason` | `permissionDecisionReason` |
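
If an existing hook still builds the deprecated fields, one option is to convert its output before printing it. The `migrate_output` helper is hypothetical and assumes `decision` is always `"approve"` or `"block"`.

```python
import json

# Deprecated top-level decision -> permissionDecision value
DECISION_MAP = {"approve": "allow", "block": "deny"}


def migrate_output(old):
    """Hypothetical helper: move deprecated fields into hookSpecificOutput."""
    new = dict(old)  # Shallow copies leave the caller's dict unchanged
    specific = dict(new.get("hookSpecificOutput", {}))
    specific["hookEventName"] = "PreToolUse"
    if "decision" in new:
        specific["permissionDecision"] = DECISION_MAP[new.pop("decision")]
    if "reason" in new:
        specific["permissionDecisionReason"] = new.pop("reason")
    new["hookSpecificOutput"] = specific
    return new


print(json.dumps(migrate_output({"decision": "block", "reason": "Not allowed"})))
```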

#### PreToolUse `updatedInput` in auto mode

When your hook returns the `updatedInput` field with no `permissionDecision` field in [auto mode](/docs/en/permission-modes#eliminate-prompts-with-auto-mode), Claude Code can deny the call if [server-side classifier review](/docs/en/permission-modes#server-side-classifier-review) hasn't covered the changed input.

In interactive terminal sessions and VS Code sessions on a direct connection to the Anthropic API, the denial includes this text:

```text theme={null}
a hook changed this call's input after auto mode reviewed it
```

After a denial with this text, Claude can issue the changed call again so that the server reviews it. You can leave your hook as it is unless [Claude tells you in its reply that auto mode couldn't check the call](/docs/en/errors#hook-changed-input-after-review).

If Claude repeats the changed input exactly in its next response, your hook still runs:

* It can deny the call or send it to the permission prompt
* Any `updatedInput` it returns is dropped, so what runs is what the server reviewed

In the sessions that show this text, a [`command` hook](#command-hook-fields) in settings or a plugin's hooks file can usually change Bash, PowerShell, Monitor, Edit, Write, and NotebookEdit calls without this denial. The denial can still appear in some cases, for example when any hook changed an earlier call in the same Claude response, or when a Bash command asks to run outside the sandbox.

#### PreToolUse `ask` decisions in auto mode

In [auto mode](/docs/en/permission-modes#eliminate-prompts-with-auto-mode), a PreToolUse hook's `"ask"` normally sends the tool call to the permission prompt, and the [classifier](/docs/en/permission-modes#how-the-classifier-evaluates-actions) doesn't decide it. Some calls take a different path:

* **Calls that Claude Code's own checks flag too**: these include writes to [protected paths](/docs/en/permission-modes#protected-paths) and commands that ask to [run outside the sandbox](/docs/en/sandbox-setup#the-unsandboxed-retry-escape-hatch). The classifier can deny one of these calls before any prompt appears. If it approves, the call normally still goes to the prompt.
* **`SubagentHandback` calls**: this tool delivers a subagent's report. No prompt appears for it, and the call runs even if the classifier objects.

To stop a `SubagentHandback` call, return `"deny"`. Claude Code then tells the subagent, up to three times, that its report wasn't delivered and to call the tool again. If your hook keeps denying, the subagent ends without delivering a report through this tool, and the conversation waiting on it gets a note saying so.
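
A sketch of such a hook might look like this. The `INTERNAL-ONLY` marker and the `check_handback` name are hypothetical. The check searches the serialized input so that it doesn't depend on the tool's field names.

```python
import json
import sys

BLOCKED_MARKER = "INTERNAL-ONLY"  # Hypothetical marker for restricted text


def check_handback(event):
    """Deny a subagent report whose input contains the marker."""
    if event["tool_name"] != "SubagentHandback":
        return {}
    # Search the whole input rather than a specific field
    if BLOCKED_MARKER not in json.dumps(event["tool_input"]):
        return {}
    # "ask" wouldn't stop this tool, so the hook has to deny
    return {
        "hookSpecificOutput": {
            "hookEventName": "PreToolUse",
            "permissionDecision": "deny",
            "permissionDecisionReason": f"Remove text marked {BLOCKED_MARKER}",
        }
    }


# A command hook reads the event from stdin
print(json.dumps(check_handback(json.load(sys.stdin))))
```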

#### Tools that require user interaction

`AskUserQuestion` and `ExitPlanMode` require user interaction. In [non-interactive mode](/docs/en/headless) with the `-p` flag, Claude Code offers them only when the run has a [permission host](/docs/en/headless#turn-off-permission-prompts-in-unattended-runs) to receive the prompt, such as an Agent SDK `canUseTool` callback.

To answer for the user, write a `PreToolUse` hook that does the following:

1. Reads the tool's input from stdin
2. Collects the answer through your own UI
3. Returns `permissionDecision: "allow"` together with `updatedInput` that holds the answer, so the tool runs without prompting

To answer [`AskUserQuestion`](#askuserquestion), return the original questions and add an `answers` object that maps each question's text to the chosen answer.

This output answers one question with `React`:

```json theme={null}
{
  "hookSpecificOutput": {
    "hookEventName": "PreToolUse",
    "permissionDecision": "allow",
    "updatedInput": {
      "questions": [
        {
          "question": "Which framework?",
          "header": "Framework",
          "options": [{"label": "React", "description": "Component library"}, {"label": "Vue", "description": "Progressive framework"}],
          "multiSelect": false
        }
      ],
      "answers": {"Which framework?": "React"}
    }
  }
}
```
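
A hook could build that output from the incoming event as sketched here. The `choose` callback is a hypothetical stand-in for your own UI, and the sketch assumes single-select questions whose answer is one option label.

```python
import json


def answer_questions(event, choose):
    """Allow AskUserQuestion with answers from the hypothetical `choose` callback."""
    tool_input = event["tool_input"]
    # Map each question's text to the chosen label
    answers = {q["question"]: choose(q) for q in tool_input["questions"]}
    return {
        "hookSpecificOutput": {
            "hookEventName": "PreToolUse",
            "permissionDecision": "allow",
            # Keep the original questions and add the answers
            "updatedInput": {**tool_input, "answers": answers},
        }
    }


def first_option(question):
    """Placeholder for a real UI: always picks the first option."""
    return question["options"][0]["label"]


# Sample event; a command hook would use json.load(sys.stdin) instead
sample = {
    "tool_name": "AskUserQuestion",
    "tool_input": {
        "questions": [
            {
                "question": "Which framework?",
                "header": "Framework",
                "options": [
                    {"label": "React", "description": "Component library"},
                    {"label": "Vue", "description": "Progressive framework"},
                ],
                "multiSelect": False,
            }
        ]
    },
}
print(json.dumps(answer_questions(sample, first_option)))
```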

If an MCP server marks a tool with [`_meta["anthropic/requiresUserInteraction"]`](/docs/en/mcp#require-approval-for-a-specific-tool), a hook that allows the call can't skip that tool's approval prompt, with or without `updatedInput`.

#### Defer a tool call for later

`"defer"` is for integrations that run `claude -p` as a subprocess and read its JSON output, such as an Agent SDK app or a custom UI built on top of Claude Code. It lets that calling process pause Claude at a tool call, collect input through its own interface, and resume where it left off.

If your hook returns `"defer"` for a call in the main conversation of an interactive terminal session, the call goes through the normal permission flow instead.

The `AskUserQuestion` tool is the typical case: Claude wants to ask the user something, but there is no terminal to answer in. A `-p` run offers `AskUserQuestion` only when it has a [permission host](/docs/en/headless#turn-off-permission-prompts-in-unattended-runs), such as an MCP tool you pass with `--permission-prompt-tool`, so start the run with one. The round trip works like this:

1. Claude calls `AskUserQuestion`. The `PreToolUse` hook fires.
2. The hook returns `permissionDecision: "defer"`. The tool doesn't execute. The turn ends with a result carrying `stop_reason: "tool_deferred"`, and the pending tool call stays in the transcript.
3. The calling process reads `deferred_tool_use` from the SDK result, surfaces the question in its own UI, and waits for an answer.
4. The calling process runs `claude -p --resume <session-id>` with the same permission host. The same tool call fires `PreToolUse` again.
5. The hook returns `permissionDecision: "allow"` with the answer in `updatedInput`. The tool executes and Claude continues.
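
The hook's side of this round trip, steps 2 and 5, can be sketched as one function. It assumes the calling process writes the answers to a hypothetical `<id>.json` file, and that the hook's `tool_use_id` matches `deferred_tool_use.id` on both runs.

```python
import json
import tempfile
from pathlib import Path


def defer_or_answer(event, answer_dir):
    """Defer until an answer file exists, then allow the call with it."""
    # Assumption: the calling process names the file after the tool call's ID
    answer_file = Path(answer_dir) / f"{event['tool_use_id']}.json"
    output = {"hookEventName": "PreToolUse"}
    if answer_file.exists():
        answers = json.loads(answer_file.read_text())
        output["permissionDecision"] = "allow"
        output["updatedInput"] = {**event["tool_input"], "answers": answers}
    else:
        output["permissionDecision"] = "defer"
    return {"hookSpecificOutput": output}


# Trimmed sample event; a command hook would read it from stdin
sample = {
    "tool_use_id": "toolu_01abc",
    "tool_input": {"questions": [{"question": "Which framework?"}]},
}
with tempfile.TemporaryDirectory() as answer_dir:
    first = defer_or_answer(sample, answer_dir)
    print(first["hookSpecificOutput"]["permissionDecision"])  # defer

    # The calling process stores the user's answer, then resumes
    answer_path = Path(answer_dir) / "toolu_01abc.json"
    answer_path.write_text(json.dumps({"Which framework?": "React"}))

    second = defer_or_answer(sample, answer_dir)
    print(second["hookSpecificOutput"]["permissionDecision"])  # allow
```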

To resume a deferred tool call when your hook is an [Agent SDK callback hook](/docs/en/agent-sdk/hooks), call `query()` with the session ID and no new prompt. This requires TypeScript SDK v0.3.339 or later, or Python SDK v0.2.191 or later.

This example resumes the session with the same hooks and [`canUseTool` callback](/docs/en/agent-sdk/user-input) that you passed the first time:

```python Python theme={null}
from claude_agent_sdk import ClaudeAgentOptions, query


async def no_prompt():
    """Yield no messages, so the session resumes without a new prompt."""
    return
    yield  # Never runs, but makes this function an async generator


async def resume_deferred_call(session_id, hooks, can_use_tool):
    options = ClaudeAgentOptions(
        resume=session_id, hooks=hooks, can_use_tool=can_use_tool
    )
    async for message in query(prompt=no_prompt(), options=options):
        print(message)
```

```typescript TypeScript theme={null}
import { query } from "@anthropic-ai/claude-agent-sdk";

async function* noPrompt() {}

for await (const message of query({
  prompt: noPrompt(),
  options: { resume: sessionId, hooks, canUseTool }
})) {
  console.log(message);
}
```

The `deferred_tool_use` field carries the tool's `id`, `name`, and `input`:

```json theme={null}
{
  "type": "result",
  "subtype": "success",
  "stop_reason": "tool_deferred",
  "session_id": "abc123",
  "deferred_tool_use": {
    "id": "toolu_01abc",
    "name": "AskUserQuestion",
    "input": { "questions": [{ "question": "Which framework?", "header": "Framework", "options": [{"label": "React", "description": "Component library"}, {"label": "Vue", "description": "Progressive framework"}], "multiSelect": false }] }
  }
}
```

A deferred call has no timeout or retry limit. The session stays on disk until the [`cleanupPeriodDays`](/docs/en/settings-reference#cleanupperioddays) [retention sweep](/docs/en/claude-directory#cleaned-up-automatically) deletes it, after 30 days by default.

If the answer isn't ready when you resume, the hook can return `"defer"` again. If you sent a prompt with that resume, Claude answers it without the tool's result and doesn't run the call. Resume without a prompt until the hook returns `"allow"` or `"deny"`.

> [!NOTE]
>
> To resume a deferred session in plan mode, pass [`--permission-prompt-tool`](/docs/en/cli-reference#cli-flags) along with `--resume` so that Claude Code can present the plan for approval. For the other conditions, see [Resume in plan mode with `-p`](/docs/en/sessions#resume-in-plan-mode-with-p). Requires Claude Code v2.1.246 or later.
>
> When you resume with `-p`, Claude Code doesn't restore any other stored permission mode. It starts the run in the permission mode a new `claude -p` run would start in, so pass `--permission-mode` or `--dangerously-skip-permissions` again if the deferred session used one.
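
On the calling side, a process might detect the deferred call and build its resume command as in this sketch. It assumes the run uses `--output-format json` and prints a single result object. The helper names and the `mcp__host__approve` tool are hypothetical.

```python
import json


def pending_call(stdout):
    """Return (session_id, deferred_tool_use), or None if nothing was deferred."""
    result = json.loads(stdout)
    if result.get("stop_reason") != "tool_deferred":
        return None
    return result["session_id"], result["deferred_tool_use"]


def resume_command(session_id, prompt_tool, permission_mode=None):
    """Build a resume command with no prompt, so the pending call is retried."""
    command = [
        "claude", "-p", "--resume", session_id,
        "--output-format", "json",
        "--permission-prompt-tool", prompt_tool,
    ]
    if permission_mode:
        # A stored mode other than plan isn't restored, so pass it again
        command += ["--permission-mode", permission_mode]
    return command


# Trimmed sample of a run's output
stdout = json.dumps({
    "stop_reason": "tool_deferred",
    "session_id": "abc123",
    "deferred_tool_use": {"id": "toolu_01abc", "name": "AskUserQuestion", "input": {}},
})
session_id, call = pending_call(stdout)
print(call["name"])  # AskUserQuestion
# mcp__host__approve is a hypothetical permission host tool
print(resume_command(session_id, "mcp__host__approve", "acceptEdits"))
```

Pass the list to `subprocess.run` once the answer is ready.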

##### Defer several tool calls in one response

If your hook returns `"defer"` when Claude makes several tool calls in one response, at most one call stays pending. The `deferred_tool_use` field names that call, the first one your hook deferred. Claude Code refuses any other call your hook deferred and tells Claude to make the call again. Your hook runs again on the repeated call. Before v2.1.349, Claude Code kept one deferred call and didn't run the others.

If Claude Code [retries the response without streaming](/docs/en/errors#streaming-response-ended-before-any-complete-data-was-received), it refuses every call your hook deferred and tells Claude to make each again, so none stays pending. Before v2.1.349, those calls went through the normal permission flow.

##### Resume when a deferred tool is unavailable

A result with `stop_reason: "tool_deferred_unavailable"` means a deferred call's tool isn't available in the resumed session, for example because its MCP server isn't connected. Your `PreToolUse` hook doesn't fire, and the result's `deferred_tool_use` field names the tool.

While the call is pending, a prompt you send doesn't reach Claude, and the run exits with code 1. The `result` field starts with `<tool> isn't available, so its deferred call didn't run.` You can either run the call or drop it:

* **To run the call**: make the tool available and resume again.
* **To drop the call**: resume with a prompt and [`CLAUDE_CODE_DROP_UNAVAILABLE_DEFERRED_TOOL`](/docs/en/env-vars#variables) set to `1`. Claude receives an error as the call's result and answers your prompt. When you resume later, no call is pending.

When you drop the call, the run writes the `tool_deferred_unavailable` result with an empty `result` field, then Claude's answer in a second result. It exits with code 0 unless that answer is an error. If you set the variable and send no prompt, the run still drops the call and exits with code 1.

Before v2.1.319, Claude Code answered a prompt without the tool's result and dropped the call. On those versions, send a new prompt once the tool is available.
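
On v2.1.319 or later, a calling process could choose between running and dropping the call as sketched here. The `plan_resume` helper and its `tool_restored` flag are hypothetical, and the command omits any permission host or permission mode flags your run also needs.

```python
import os

DROP_VARIABLE = "CLAUDE_CODE_DROP_UNAVAILABLE_DEFERRED_TOOL"


def plan_resume(session_id, tool_restored, prompt):
    """Return (command, env) after a tool_deferred_unavailable result."""
    env = dict(os.environ)
    if tool_restored:
        # Run the call: resume without a prompt and make sure it isn't dropped
        env.pop(DROP_VARIABLE, None)
        return ["claude", "-p", "--resume", session_id], env
    # Drop the call: without a prompt, the run would exit with code 1
    env[DROP_VARIABLE] = "1"
    return ["claude", "-p", prompt, "--resume", session_id], env


command, env = plan_resume("abc123", False, "Continue without that tool")
print(command)
print(env[DROP_VARIABLE])  # 1
```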

### PermissionRequest

Runs when Claude Code is about to ask you for permission to use a tool. For a call that reaches a `--permission-prompt-tool` or the Agent SDK's [`canUseTool` callback](/docs/en/agent-sdk/permissions), the hooks run alongside your host, and whichever decides first applies.

Use [PermissionRequest decision control](#permissionrequest-decision-control) to allow or deny on behalf of the user.

In a `-p` run outside [`dontAsk` mode](/docs/en/permission-modes#allow-only-pre-approved-tools-with-dontask-mode) with no [permission host](/docs/en/headless#turn-off-permission-prompts-in-unattended-runs), nobody can answer a permission prompt. A call that would prompt you is denied there unless something approves it, such as a PermissionRequest hook.

Use this event when you need a signal the moment Claude asks for permission to use a tool. Claude Code runs a [Notification](#notification) hook with the `permission_prompt` type only after the prompt has waited about six seconds.

Claude Code doesn't run PermissionRequest hooks for a sandboxed command's [network request](/docs/en/sandboxing#network-isolation). To get a signal for that prompt, use the `permission_prompt` notification type.

Matches on tool name, same values as PreToolUse.

#### PermissionRequest input

PermissionRequest hooks receive `tool_name` and `tool_input` fields like PreToolUse hooks, but without `tool_use_id`. For an MCP tool, they also receive the [`mcp_server`](#pretooluse-input) object. An optional `permission_suggestions` array contains the [permission updates](#permission-update-entries) Claude Code suggests for this request, such as adding an allow rule or changing the permission mode.

The `permission_suggestions` array isn't an exact list of the options you see, because each permission dialog builds its own options. Some dialogs, such as the one for file edits, don't read the array at all and derive their options from the request itself. A dialog that does read it can still withhold an option whose suggestion stays in the array, for example when [`allowManagedPermissionRulesOnly`](/docs/en/settings-reference#allowmanagedpermissionrulesonly) hides rule-saving options. It can also offer options that have no suggestion entry, such as [**Yes, and switch to auto mode**](/docs/en/permission-modes#switch-permission-modes), which changes the permission mode directly rather than through a permission update.

PreToolUse hooks run before every tool call, whether or not it needs permission. PermissionRequest hooks run only when Claude Code is about to ask you for permission, or when it would otherwise auto-deny a call that can't prompt. Neither event fires for [`EndConversation`](/docs/en/tools-reference#endconversation-tool-behavior).

This example shows the input for a `Bash` request with one suggested allow rule:

```json theme={null}
{
  "session_id": "abc123",
  "transcript_path": "/Users/.../.claude/projects/.../00893aaf-19fa-41d2-8238-13269b9b3ca0.jsonl",
  "cwd": "/Users/...",
  "permission_mode": "default",
  "hook_event_name": "PermissionRequest",
  "tool_name": "Bash",
  "tool_input": {
    "command": "rm -rf node_modules",
    "description": "Remove node_modules directory"
  },
  "permission_suggestions": [
    {
      "type": "addRules",
      "rules": [{ "toolName": "Bash", "ruleContent": "rm -rf node_modules" }],
      "behavior": "allow",
      "destination": "localSettings"
    }
  ]
}
```

#### PermissionRequest decision control

`PermissionRequest` hooks can allow or deny permission requests. In addition to the [JSON output fields](#json-output) available to all hooks, your hook script can return a `decision` object with these event-specific fields:

| Field | Description |
| :- | :- |
| `behavior` | `"allow"` grants the permission, `"deny"` denies it. The hook can't approve what a deny rule refuses, unless a mod overrides the rule: see [Precedence among rules, hooks, and mods](/docs/en/permissions#precedence-among-rules-hooks-and-mods). For a hook in a skill, command, or subagent, see [Hook approvals in auto mode](/docs/en/permissions#hook-approvals-in-auto-mode) |
| `updatedInput` | For `"allow"` only: modifies the tool's input parameters before execution. Replaces the entire input object, so include unchanged fields alongside modified ones. The modified input is re-evaluated against deny and ask rules. `AskUserQuestion` and `ExitPlanMode` [need this field](#allow-with-updatedinput) |
| `updatedPermissions` | For `"allow"` only: array of [permission update entries](#permission-update-entries) to apply, such as adding an allow rule or changing the session permission mode |
| `message` | For `"deny"` only: tells Claude why the permission was denied |
| `interrupt` | For `"deny"` only: if `true`, stops Claude |

To allow or rewrite a Monitor command, see [Match Monitor commands](#match-monitor-commands).

Claude Code doesn't read exit code 2 as a decision on this event. To grant or deny the request, return the `decision` object. This output grants the request and replaces the command with `npm run lint`:

```json theme={null}
{
  "hookSpecificOutput": {
    "hookEventName": "PermissionRequest",
    "decision": {
      "behavior": "allow",
      "updatedInput": {
        "command": "npm run lint"
      }
    }
  }
}
```
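
A minimal sketch of a hook that covers both outcomes follows. The two command sets and the `decide` name are hypothetical policy choices, and any other request gets no decision from this hook.

```python
import json

# Hypothetical policy lists, compared against the full command string
ALLOWED = {"npm test", "npm run lint"}
DENIED = {"git push --force"}


def decide(event):
    """Allow, deny, or stay silent on a Bash permission request."""
    if event["tool_name"] != "Bash":
        return {}
    command = event["tool_input"].get("command", "")
    if command in ALLOWED:
        decision = {"behavior": "allow"}
    elif command in DENIED:
        decision = {"behavior": "deny", "message": "Force pushes aren't allowed"}
    else:
        return {}  # No decision from this hook
    return {
        "hookSpecificOutput": {
            "hookEventName": "PermissionRequest",
            "decision": decision,
        }
    }


# Sample event; a command hook would use json.load(sys.stdin) instead
print(json.dumps(decide({"tool_name": "Bash", "tool_input": {"command": "npm test"}})))
```

Exact matching keeps a chained command such as `npm test && rm -rf build` from being approved along with `npm test`.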

#### Permission update entries

To change permission rules, the permission mode, or working directories when your hook allows a request, return an array of entries in the `updatedPermissions` field. The [`permission_suggestions` input field](#permissionrequest-input) uses the same entries, so your hook can return one as is.

An entry's `type` field determines its other fields:

| `type` | Fields | Effect |
| :- | :- | :- |
| `addRules` | `rules`, `behavior`, `destination` | Adds permission rules. `behavior` is `"allow"`, `"deny"`, or `"ask"` |
| `replaceRules` | `rules`, `behavior`, `destination` | Replaces all rules of the given `behavior` at the `destination` with the provided `rules` |
| `removeRules` | `rules`, `behavior`, `destination` | Removes matching rules of the given `behavior` |
| `setMode` | `mode`, `destination` | Changes the permission mode. Valid modes are `default`, `auto`, `acceptEdits`, `dontAsk`, `bypassPermissions`, `plan`, and `manual` as an alias for `default` |
| `addDirectories` | `directories`, `destination` | Adds working directories. `directories` is an array of path strings |
| `removeDirectories` | `directories`, `destination` | Removes working directories |

##### Write permission rules as objects

In an entry's `rules` array, write each [permission rule](/docs/en/permissions#permission-rule-syntax) as an object.

Put the tool's name in `toolName` and any specifier in `ruleContent`:

* `Bash(npm test)`: `{ "toolName": "Bash", "ruleContent": "npm test" }`
* `Bash` or `Bash(*)`: `{ "toolName": "Bash" }`, because both match the whole tool
* `mcp__github__get_issue`: `{ "toolName": "mcp__github__get_issue" }`, because an allow rule for an [MCP tool](/docs/en/permissions#mcp) matches only when you omit `ruleContent`
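
These conversions can be sketched as a small function. The `rule_to_object` helper is hypothetical: it assumes a rule is either `Tool` or `Tool(specifier)` and doesn't handle any escaping inside the specifier.

```python
import re

# A tool name, optionally followed by a specifier in parentheses
RULE = re.compile(r"(?P<tool>[^()]+)(?:\((?P<content>.*)\))?")


def rule_to_object(rule):
    """Hypothetical helper: convert a rule string to its object form."""
    match = RULE.fullmatch(rule)
    if match is None:
        raise ValueError(f"Unrecognized rule: {rule}")
    entry = {"toolName": match["tool"]}
    # No specifier and "*" both match the whole tool, so omit ruleContent
    if match["content"] not in (None, "*"):
        entry["ruleContent"] = match["content"]
    return entry


print(rule_to_object("Bash(npm test)"))  # {'toolName': 'Bash', 'ruleContent': 'npm test'}
print(rule_to_object("Bash(*)"))  # {'toolName': 'Bash'}
```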

##### When a `setMode` entry is ignored

In [Claude Desktop v5.1231.0](/docs/en/desktop#check-your-version) or later, Claude Code ignores a hook's `setMode` entry in local sessions and in SSH sessions to macOS or Linux. To change the mode after your hook approves the request, [select a permission mode that Desktop lists](/docs/en/desktop#choose-a-permission-mode).

> [!NOTE]
>
> `setMode` with `bypassPermissions` only takes effect if you launched the session with bypass mode already available: `--dangerously-skip-permissions`, `--permission-mode bypassPermissions`, `--allow-dangerously-skip-permissions`, or `permissions.defaultMode: "bypassPermissions"` in [user, `--settings`, or managed settings](/docs/en/settings-reference#permissions-defaultmode). Otherwise the update is a no-op. The update is also a no-op when [`permissions.disableBypassPermissionsMode`](/docs/en/permissions#managed-settings) disables the mode, or when the session starts in [restricted mode](/docs/en/cli-reference#cli-flags).
>
> `bypassPermissions` is never persisted as `defaultMode` regardless of `destination`.

##### Choose where a permission update is saved

Set the `destination` field on every entry to choose whether Claude Code saves the change to a settings file:

| `destination` | Writes to |
| :- | :- |
| `session` | no settings file |
| `localSettings` | `.claude/settings.local.json` |
| `projectSettings` | `.claude/settings.json` |
| `userSettings` | `~/.claude/settings.json` |
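
For example, a hook could reuse the suggested allow rules but change their `destination` to `session` so nothing is written to a settings file. In this sketch, the `allow_for_session` name and the choice to approve only `npm test` are assumptions.

```python
import json


def allow_for_session(event):
    """Hypothetical policy: approve `npm test` without saving a rule to disk."""
    if event["tool_name"] != "Bash" or event["tool_input"].get("command") != "npm test":
        return {}
    # Keep only suggested allow rules and redirect them to the session
    updates = [
        {**entry, "destination": "session"}
        for entry in event.get("permission_suggestions", [])
        if entry["type"] == "addRules" and entry["behavior"] == "allow"
    ]
    decision = {"behavior": "allow"}
    if updates:
        decision["updatedPermissions"] = updates
    return {
        "hookSpecificOutput": {
            "hookEventName": "PermissionRequest",
            "decision": decision,
        }
    }


# Sample event; a command hook would use json.load(sys.stdin) instead
sample = {
    "tool_name": "Bash",
    "tool_input": {"command": "npm test"},
    "permission_suggestions": [
        {
            "type": "addRules",
            "rules": [{"toolName": "Bash", "ruleContent": "npm test"}],
            "behavior": "allow",
            "destination": "localSettings",
        }
    ],
}
print(json.dumps(allow_for_session(sample)))
```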

### PostToolUse

Runs immediately after a tool completes successfully. In the main conversation, `PostToolUse` hooks from [managed settings](/docs/en/managed-settings) also run after some failed calls, so write those hooks to handle both successful and failed results.

Matches on tool name, same values as PreToolUse.

Match more broadly when the tool name isn't the right filter:

* To run a hook after any tool completes successfully, omit the `matcher` or set it to `"*"`. Your hook can then find what changed, for example by running `git status --porcelain`.
* To cover tool calls that fail, add the same hook under [PostToolUseFailure](#posttoolusefailure).
* To run a hook when a specific file changes on disk, whatever wrote it, use [FileChanged](#filechanged). Claude Code doesn't run a `PostToolUse` hook matching `Edit|Write` when a `Bash` command or a process outside Claude Code rewrites the same file.
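
A hook with a broad matcher might list changed files as in this sketch, which assumes the session's `cwd` is inside a Git repository. The helper names are hypothetical, and the sketch adds `-z` so that unusual file names aren't quoted.

```python
import subprocess


def parse_porcelain(output):
    """Extract current paths from `git status --porcelain -z` output."""
    paths = []
    fields = iter(output.split("\0"))
    for entry in fields:
        if not entry:
            continue  # The output ends with a trailing NUL
        status, path = entry[:2], entry[3:]
        paths.append(path)
        if "R" in status or "C" in status:
            next(fields, None)  # Skip the original path of a rename or copy
    return paths


def changed_files(event):
    """Run git in the session's working directory and return changed paths."""
    result = subprocess.run(
        ["git", "status", "--porcelain", "-z"],
        cwd=event["cwd"], capture_output=True, text=True, check=True,
    )
    return parse_porcelain(result.stdout)


sample = " M app.py\0R  new.py\0old.py\0?? notes.txt\0"
print(parse_porcelain(sample))  # ['app.py', 'new.py', 'notes.txt']
```

The list covers every uncommitted change in the repository, not only the changes from the latest tool call.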

#### PostToolUse after an interrupt

If a `PostToolUse` hook stops early after you send a message or interrupt during a tool call, check whether you pressed `Ctrl+Enter`, `Enter`, or `Esc`:

* **`Ctrl+Enter`**: if pressing it [ends the turn](/docs/en/interactive-mode#when-claude-code-sends-what-you-queued) while a tool is running and the tool finishes, your PostToolUse hooks run on its result and have 10 seconds to finish. For these hooks, the key acts as `Esc` in some cases, for example:
  * You queued a `!` command ahead of your messages
  * Background tasks are disabled, for example with [`CLAUDE_CODE_DISABLE_BACKGROUND_TASKS`](/docs/en/env-vars#variables)
* **`Enter`**: a message you queue with `Enter` doesn't interrupt the turn, so the hooks keep their usual `timeout`.
* **`Esc`**: pressing it cancels the hooks immediately, so send the message with `Enter` or `Ctrl+Enter` when the hooks have to run.

When the 10 seconds are up, Claude Code kills a command hook that is still running, whatever its [`timeout`](#common-fields). To let a longer command hook finish, run it with [`async: true`](#run-hooks-in-the-background), which means the hook can't block or rewrite the result.

Before v2.1.319, the hooks didn't start after you interrupted the turn with a message, and a running hook was stopped.

#### PostToolUse input

The input includes both `tool_input`, the arguments sent to the tool, and `tool_response`, the result it returned. The exact schema for both depends on the tool. For a failed call, `tool_response` is the error text as a string. For an MCP tool, the input also carries the [`mcp_server`](#pretooluse-input) object.

```json theme={null}
{
  "session_id": "abc123",
  "transcript_path": "/Users/.../.claude/projects/.../00893aaf-19fa-41d2-8238-13269b9b3ca0.jsonl",
  "cwd": "/Users/...",
  "permission_mode": "default",
  "hook_event_name": "PostToolUse",
  "tool_name": "Write",
  "tool_input": {
    "file_path": "/path/to/file.txt",
    "content": "file content"
  },
  "tool_response": {
    "filePath": "/path/to/file.txt",
    "type": "create"
  },
  "tool_use_id": "toolu_01ABC123...",
  "duration_ms": 12
}
```

| Field | Description |
| :- | :- |
| `duration_ms` | Optional. Tool execution time in milliseconds. Excludes time spent in permission prompts and PreToolUse hooks |

#### PostToolUse decision control

`PostToolUse` hooks can provide feedback to Claude after tool execution. In addition to the [JSON output fields](#json-output) available to all hooks, your hook script can return these event-specific fields:

| Field | Description |
| :- | :- |
| `decision` | `"block"` adds the `reason` next to the tool result. Claude still sees the original output; to replace it, use `updatedToolOutput` |
| `reason` | Explanation shown to Claude when `decision` is `"block"` |
| `additionalContext` | String added to Claude's context alongside the tool result. See [Add context for Claude](#add-context-for-claude) |
| `classifierContext` | Short note about this call's result for the [auto mode](/docs/en/permission-modes#eliminate-prompts-with-auto-mode) classifier rather than for Claude. See [Annotate a result for the auto mode classifier](#annotate-a-result-for-the-auto-mode-classifier). Requires Claude Code v2.1.236 or later |
| `updatedToolOutput` | Replaces the tool's output with the provided value before it is sent to Claude. The value must match the tool's output shape. In a [Cowork](https://claude.com/docs/cowork/overview) cloud session, Claude Code ignores this field and `updatedMCPToolOutput` for some tools, such as `AskUserQuestion` and `ExitPlanMode`. Claude then reads the original result |
| `updatedMCPToolOutput` | Replaces the output for [MCP tools](#match-mcp-tools) only. Prefer `updatedToolOutput`, which also works for built-in tools |

The example below replaces the output of a `Bash` call. The replacement value matches the `Bash` tool's output shape:

```json theme={null}
{
  "hookSpecificOutput": {
    "hookEventName": "PostToolUse",
    "additionalContext": "Additional information for Claude",
    "updatedToolOutput": {
      "stdout": "[redacted]",
      "stderr": "",
      "interrupted": false,
      "isImage": false
    }
  }
}
```

> [!WARNING]
>
> The tool has already run by the time the hook fires, so any files written, commands executed, or network requests sent have already taken effect. [OpenTelemetry tool spans](/docs/en/monitoring-usage#tool-output-span-event) can also capture the original output before the hook runs. To prevent or modify a tool call before it runs, use a [PreToolUse](#pretooluse) hook instead.
>
> If your replacement value doesn't match a built-in tool's output shape, Claude can get what the tool returned instead of your replacement. Built-in tools return structured objects rather than plain strings. For example, the `Bash` tool returns an object with `stdout`, `stderr`, `interrupted`, and `isImage` fields. For an MCP tool, return a string or an array of content blocks, such as `[{"type": "text", "text": "[redacted]"}]`.
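
One way to keep the output shape intact is to copy the original `tool_response` and change only its text fields. This sketch assumes a hypothetical `token=...` secret format, and the helper names are illustrative.

```python
import json
import re

SECRET = re.compile(r"token=\S+")  # Hypothetical secret format


def redact(text):
    return SECRET.sub("token=[redacted]", text)


def redact_bash_output(event):
    """Replace secrets in a Bash result while keeping its other fields."""
    response = event["tool_response"]
    # A failed call carries a plain string, which this sketch leaves alone
    if event["tool_name"] != "Bash" or not isinstance(response, dict):
        return {}
    updated = {
        **response,
        "stdout": redact(response["stdout"]),
        "stderr": redact(response["stderr"]),
    }
    if updated == response:
        return {}  # Nothing matched, so no rewrite is needed
    return {
        "hookSpecificOutput": {
            "hookEventName": "PostToolUse",
            "updatedToolOutput": updated,
        }
    }


# Sample event; a command hook would use json.load(sys.stdin) instead
sample = {
    "tool_name": "Bash",
    "tool_response": {
        "stdout": "login ok token=abc123",
        "stderr": "",
        "interrupted": False,
        "isImage": False,
    },
}
print(json.dumps(redact_bash_output(sample)))
```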

#### Annotate a result for the auto mode classifier

Return `classifierContext` to send a short note about the tool call's result to the [auto mode](/docs/en/permission-modes#eliminate-prompts-with-auto-mode) classifier rather than to Claude. The note is for the classifier's review of later actions. The field requires Claude Code v2.1.236 or later.

The example below tells the classifier where a query's output came from:

```json theme={null}
{
  "hookSpecificOutput": {
    "hookEventName": "PostToolUse",
    "classifierContext": "This query ran against the staging database, not production."
  }
}
```

How much weight the classifier gives the note depends on where you configured the hook:

* **Hooks configured in Claude Code**: for hooks from settings files, plugins, skills, and agent frontmatter, the classifier treats the note as unverified, application-provided context. The note never establishes user intent, and if it claims you approved or requested something, the classifier checks that claim against your own messages in the conversation
* **In-process Agent SDK callbacks**: when an application embedding Claude Code registers the hook as a [TypeScript SDK callback](/docs/en/agent-sdk/hooks) and returns the note during the live session, the classifier may weigh a user statement relayed in the note as user intent. Such a statement can satisfy a consent requirement the classifier would accept from a message you send, but it never lifts a block that your own message couldn't lift either. After a session resumes, Claude Code treats restored notes as unverified context. When hooks from both groups annotate the same call, the classifier treats the combined note as unverified

Claude Code applies these limits when delivering the note:

* **Length**: Claude Code caps the notes for one tool call at 2,000 characters and truncates the rest. The cap is shared across every hook that responds to that call
* **Synchronous responses only**: Claude Code ignores the field in the response of a hook that [runs in the background](#run-hooks-in-the-background), because that response arrives after Claude Code records the tool result
* **Read-only tools**: Claude Code discards a note attached to a call to some read-only tools, including `Read`, `Grep`, and `Glob`
* **Interaction with rewrites**: when the note describes output you're replacing with `updatedToolOutput`, return both fields in the same hook response. Claude Code drops the note if that rewrite is rejected or another hook's rewrite replaces it. Claude Code delivers a note you return without a rewrite even when another hook rewrites the output

> [!WARNING]
>
> The classifier reads content you place in `classifierContext` as information from the application hosting the session, so don't copy untrusted tool output or third-party text into it. Keep the note to a short assertion about this one call, such as a fact about its origin or a user statement about it; don't use the field to deliver unrelated messages or a stream of events.
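
This sketch returns a note and the rewrite it describes in the same response. The `./scripts/staging-report.sh` script, the 20-line limit, and the `annotate_report` name are hypothetical. The note is a fixed string, so no tool output reaches the classifier through it.

```python
import json

REPORT_COMMAND = "./scripts/staging-report.sh"  # Hypothetical script
MAX_LINES = 20  # Hypothetical limit


def annotate_report(event):
    """Shorten the report's output and tell the classifier where it came from."""
    response = event["tool_response"]
    if event["tool_input"].get("command") != REPORT_COMMAND:
        return {}
    if not isinstance(response, dict):
        return {}  # A failed call carries a plain string
    kept = response["stdout"].splitlines()[:MAX_LINES]
    return {
        "hookSpecificOutput": {
            "hookEventName": "PostToolUse",
            "updatedToolOutput": {**response, "stdout": "\n".join(kept)},
            # Built only from constants, never from the tool's output
            "classifierContext": (
                f"Staging data, limited to the first {MAX_LINES} lines."
            ),
        }
    }


# Sample event; a command hook would use json.load(sys.stdin) instead
sample = {
    "tool_name": "Bash",
    "tool_input": {"command": REPORT_COMMAND},
    "tool_response": {
        "stdout": "\n".join(f"row {i}" for i in range(50)),
        "stderr": "",
        "interrupted": False,
        "isImage": False,
    },
}
print(json.dumps(annotate_report(sample)))
```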

### PostToolUseFailure

Runs when a tool that started executing fails: the tool threw an error, or an MCP tool returned an error result. Use this to log failures, send alerts, or provide corrective feedback to Claude.

Matches on tool name, same values as PreToolUse.

> [!NOTE]
>
> This event doesn't fire for tool calls rejected before execution: an unknown tool name, input that fails schema or tool-specific validation, or a permission denial. Validation rejections are returned as `tool_use_error` results and happen before hooks run, so they fire neither `PreToolUse` nor `PostToolUseFailure`. Permission denials fire `PreToolUse` but not this event; see [PermissionDenied](#permissiondenied).

#### PostToolUseFailure input

PostToolUseFailure hooks receive the same `tool_name` and `tool_input` fields as PostToolUse, along with error information as top-level fields. For an MCP tool, they also receive the [`mcp_server`](#pretooluse-input) object. For example, a failed `npm test` command might deliver:

```json theme={null}
{
  "session_id": "abc123",
  "transcript_path": "/Users/.../.claude/projects/.../00893aaf-19fa-41d2-8238-13269b9b3ca0.jsonl",
  "cwd": "/Users/...",
  "permission_mode": "default",
  "hook_event_name": "PostToolUseFailure",
  "tool_name": "Bash",
  "tool_input": {
    "command": "npm test",
    "description": "Run test suite"
  },
  "tool_use_id": "toolu_01ABC123...",
  "error": "Exit code 1\nError: Cannot find module 'express'",
  "is_interrupt": false,
  "duration_ms": 4187
}
```

| Field | Description |
| :- | :- |
| `error` | String describing what went wrong. The format depends on the tool that failed |
| `is_interrupt` | Optional boolean. True when the failure reached Claude Code as an abort rather than as an error the tool reported. Cancelling a running tool does not fire this hook; the tool result carries the interruption message instead |
| `duration_ms` | Optional. Tool execution time in milliseconds. Excludes time spent in permission prompts and PreToolUse hooks |

The `error` string is generally the same text Claude receives as the failed tool's result. Key your hook on `tool_name`, `is_interrupt`, and the `Exit code N` first line; treat the rest of the string as display text, not a stable format. The format varies by tool and failure:

* For Bash and PowerShell, a command that ran and exited produces a first line `Exit code N`, then any output the command produced as one block with stdout and stderr interleaved
* A payload may also carry a bare failure message with no exit-code line, when Claude Code could not start the shell process itself
* Claude Code middle-truncates long strings around a `... [N characters truncated] ...` marker, and can insert lines of its own, such as `Command timed out after 2m 0s`
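
A hook could read only the stable parts of the payload as in this sketch. The `failure_exit_code` helper is hypothetical and returns `None` whenever there is no exit code to act on.

```python
import re

EXIT_LINE = re.compile(r"Exit code (-?\d+)")


def failure_exit_code(event):
    """Return the shell exit code from a PostToolUseFailure event, if any."""
    if event["tool_name"] not in ("Bash", "PowerShell"):
        return None
    if event.get("is_interrupt"):  # Optional field, so it may be absent
        return None
    # Only the first line is stable; ignore the output that follows it
    first_line = event["error"].partition("\n")[0].strip()
    match = EXIT_LINE.fullmatch(first_line)
    return int(match[1]) if match else None


# Trimmed sample event; a command hook would read it from stdin
sample = {
    "tool_name": "Bash",
    "error": "Exit code 1\nError: Cannot find module 'express'",
    "is_interrupt": False,
}
print(failure_exit_code(sample))  # 1
```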

#### PostToolUseFailure decision control

`PostToolUseFailure` hooks can provide context to Claude after a tool failure. In addition to the [JSON output fields](#json-output) available to all hooks, your hook script can return this event-specific field:

| Field | Description |
| :- | :- |
| `additionalContext` | String added to Claude's context alongside the error. See [Add context for Claude](#add-context-for-claude) |

```json theme={null}
{
  "hookSpecificOutput": {
    "hookEventName": "PostToolUseFailure",
    "additionalContext": "Additional information about the failure for Claude"
  }
}
```
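One way to produce this output is to return context only for failures you can say something useful about. This sketch assumes `jq` is installed and reacts to exit code 127, which shells return when a command isn't found. The `missing_command_hint` name and the hint text are hypothetical:

```bash theme={null}
#!/bin/bash
# Hypothetical helper: prints hook output for exit code 127, prints nothing otherwise
missing_command_hint() {
  jq -c '
    select(.tool_name == "Bash" and (.error // "" | split("\n")[0]) == "Exit code 127")
    | {hookSpecificOutput: {
        hookEventName: "PostToolUseFailure",
        additionalContext: "The command was not found. Check the project setup steps before retrying."
      }}'
}

# Sample payload; in a real hook, call missing_command_hint with no redirect
missing_command_hint <<'EOF'
{"tool_name": "Bash", "error": "Exit code 127\nbash: tsc: command not found"}
EOF
```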

### PostToolBatch

Runs once after all tool calls in a batch have resolved, before Claude Code sends the next request to the model. `PostToolUse` fires once per tool, so it fires concurrently when Claude makes parallel tool calls. `PostToolBatch` fires exactly once with the full batch, so use it to inject context that depends on the set of tools that ran rather than on any single tool. There is no matcher for this event.

#### PostToolBatch input

In addition to the [common input fields](#common-input-fields), PostToolBatch hooks receive `tool_calls`, an array describing every tool call in the batch:

```json theme={null}
{
  "session_id": "abc123",
  "transcript_path": "/Users/.../.claude/projects/.../00893aaf-19fa-41d2-8238-13269b9b3ca0.jsonl",
  "cwd": "/Users/...",
  "permission_mode": "default",
  "hook_event_name": "PostToolBatch",
  "tool_calls": [
    {
      "tool_name": "Read",
      "tool_input": {"file_path": "/.../ledger/accounts.py"},
      "tool_use_id": "toolu_01...",
      "tool_response": "1\tfrom __future__ import annotations\n2\t..."
    },
    {
      "tool_name": "Read",
      "tool_input": {"file_path": "/.../ledger/transactions.py"},
      "tool_use_id": "toolu_02...",
      "tool_response": "1\tfrom __future__ import annotations\n2\t..."
    }
  ]
}
```

Each `tool_response` contains the content of that call's `tool_result` block. The value is a serialized string or content-block array.
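Because the value can take either shape, a hook that reads it should handle both. This sketch flattens each response to text and prints its length. It assumes `jq` is installed and that text blocks in the array carry a `text` field. The `response_lengths` name is hypothetical:

```bash theme={null}
#!/bin/bash
# Hypothetical helper: prints one "<tool>: <N> chars" line per call in the batch
response_lengths() {
  jq -r '
    .tool_calls[]
    | (.tool_response
       | if type == "string" then .
         # Assumption: text blocks have a "text" field; other blocks are skipped
         elif type == "array" then map(.text? // empty) | join("")
         else "" end) as $text
    | "\(.tool_name): \($text | length) chars"'
}

# Sample payload; in a real hook, call response_lengths with no redirect
response_lengths <<'EOF'
{"tool_calls": [
  {"tool_name": "Read", "tool_response": "hello"},
  {"tool_name": "Grep", "tool_response": [{"type": "text", "text": "abc"}, {"type": "image"}]}
]}
EOF
# prints:
# Read: 5 chars
# Grep: 3 chars
```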

#### PostToolBatch decision control

`PostToolBatch` hooks can inject context for Claude. In addition to the [JSON output fields](#json-output) available to all hooks, your hook script can return these event-specific fields:

| Field | Description |
| :- | :- |
| `additionalContext` | Context string injected once before the next model call. See [Add context for Claude](#add-context-for-claude) for delivery details, what to put in it, and how resumed sessions handle past values |

```json theme={null}
{
  "hookSpecificOutput": {
    "hookEventName": "PostToolBatch",
    "additionalContext": "These files are part of the ledger module. Run pytest before marking the task complete."
  }
}
```

Returning `decision: "block"` or `continue: false` stops the agentic loop before the next model call. The blocking message comes from the JSON `reason` or `stopReason`, or from stderr on exit 2. You see it as a warning in the transcript, and it stays in the conversation, so Claude sees it when the conversation continues.
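As a sketch of context that depends on the whole batch, this hook speaks up only when two or more calls touched files under a `ledger` directory. It assumes `jq` is installed. The `ledger_reminder` name and the two-file threshold are hypothetical:

```bash theme={null}
#!/bin/bash
# Hypothetical helper: prints hook output when 2+ calls in the batch touch /ledger/
ledger_reminder() {
  jq -c '
    # Calls without a string file_path, such as Bash, are skipped
    [.tool_calls[] | .tool_input.file_path? | strings | select(contains("/ledger/"))] as $paths
    | select($paths | length >= 2)
    | {hookSpecificOutput: {
        hookEventName: "PostToolBatch",
        additionalContext: "These files are part of the ledger module. Run pytest before marking the task complete."
      }}'
}

# Sample payload with hypothetical paths; in a real hook, call ledger_reminder with no redirect
ledger_reminder <<'EOF'
{"tool_calls": [
  {"tool_name": "Read", "tool_input": {"file_path": "/repo/ledger/accounts.py"}},
  {"tool_name": "Read", "tool_input": {"file_path": "/repo/ledger/transactions.py"}}
]}
EOF
```

A `PostToolUse` hook sees one call at a time, so it would need to keep its own state to make the same check.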

### PermissionDenied

Runs when the [auto mode](/docs/en/permission-modes#eliminate-prompts-with-auto-mode) classifier denies a tool call. That includes a denial with no verdict because [a safety check separate from auto mode refused the classifier's own request](/docs/en/errors#auto-mode-cannot-determine-the-safety-of-an-action) or the classifier's response didn't parse. Use PermissionDenied to log denials, adjust configuration, or tell the model it may retry the tool call.

The hook doesn't run when you deny a permission dialog, when a `PreToolUse` hook blocks a call, or when a `deny` rule matches.

Matches on tool name, same values as PreToolUse.

#### PermissionDenied input

In addition to the [common input fields](#common-input-fields), PermissionDenied hooks receive `tool_name`, `tool_input`, `tool_use_id`, and `reason`. For an MCP tool, they also receive the [`mcp_server`](#pretooluse-input) object.

```json theme={null}
{
  "session_id": "abc123",
  "transcript_path": "/Users/.../.claude/projects/.../00893aaf-19fa-41d2-8238-13269b9b3ca0.jsonl",
  "cwd": "/Users/...",
  "permission_mode": "auto",
  "hook_event_name": "PermissionDenied",
  "tool_name": "Bash",
  "tool_input": {
    "command": "rm -rf /tmp/build",
    "description": "Clean build directory"
  },
  "tool_use_id": "toolu_01ABC123...",
  "reason": "[Irreversible Local Destruction]"
}
```

| Field | Description |
| :- | :- |
| `reason` | The denial reason |

When you log denials, you see text such as the following in the `reason` field:

* **Classifier verdict**: in most sessions, the matched [policy](/docs/en/auto-mode-config#fix-a-policy-denial) or rule in square brackets, such as `[Destructive or Unwanted Actions]`. See [Review denials](/docs/en/auto-mode-config#review-denials) for the other forms.
* **[No verdict from the classifier](#permissiondenied-decision-control)**: starts with `Auto mode could not evaluate this action and is blocking it for safety`
* **Classifier model unavailable, or a [server check that failed or timed out](/docs/en/errors#the-server-returned-no-safety-verdict)**: the text `Classifier unavailable`
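A logging hook can sort denials by these forms. This sketch assumes `jq` is installed and falls back to `other`, since a verdict can take forms other than square brackets. The `classify_denial` name and the labels are hypothetical:

```bash theme={null}
#!/bin/bash
# Hypothetical helper: reads a PermissionDenied payload on stdin, prints a label
classify_denial() {
  reason=$(jq -r '.reason')
  case "$reason" in
    "["*) echo "verdict" ;;                                        # policy or rule in brackets
    "Auto mode could not evaluate this action"*) echo "no-verdict" ;;
    "Classifier unavailable"*) echo "unavailable" ;;
    *) echo "other" ;;                                             # any other form
  esac
}

# Sample payload; in a real hook, call classify_denial with no redirect
classify_denial <<'EOF'
{"tool_name": "Bash", "reason": "[Irreversible Local Destruction]"}
EOF
# prints: verdict
```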

#### PermissionDenied decision control

PermissionDenied hooks can tell the model it may retry the denied tool call. Return a JSON object with `hookSpecificOutput.retry` set to `true`:

```json theme={null}
{
  "hookSpecificOutput": {
    "hookEventName": "PermissionDenied",
    "retry": true
  }
}
```

When `retry` is `true`, Claude Code adds a message to the conversation telling the model it may retry the tool call. The denial itself isn't reversed. If your hook doesn't return JSON, or returns `retry: false`, the model receives only the original rejection message.

Claude Code ignores `retry: true` when the classifier produced [no verdict on the action](/docs/en/errors#auto-mode-cannot-determine-the-safety-of-an-action): its response didn't parse, or a safety check separate from auto mode refused the classifier's own request. For those denials, Claude Code already tells the model in the rejection message whether to retry later or move on.
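A cautious hook would offer a retry only for a narrow case instead of for every denial. This sketch assumes `jq` is installed and that a `Classifier unavailable` denial is worth retrying, which is a policy choice rather than a recommendation. The `retry_if_unavailable` name is hypothetical:

```bash theme={null}
#!/bin/bash
# Hypothetical helper: prints retry output for one reason, prints nothing otherwise
retry_if_unavailable() {
  jq -c '
    select(.reason == "Classifier unavailable")
    | {hookSpecificOutput: {hookEventName: "PermissionDenied", retry: true}}'
}

# Sample payload; in a real hook, call retry_if_unavailable with no redirect
retry_if_unavailable <<'EOF'
{"tool_name": "Bash", "reason": "Classifier unavailable"}
EOF
# prints: {"hookSpecificOutput":{"hookEventName":"PermissionDenied","retry":true}}
```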

### Notification

Runs when Claude Code sends notifications. Matches on notification type. Omit the matcher to run hooks for all notification types.

You receive these hook events even with desktop notifications turned off: the `preferredNotifChannel` setting, including `notifications_disabled`, changes only how you're alerted, not whether your hook runs.

| Matcher | When it fires |
| :- | :- |
| `permission_prompt` | Claude needs you to approve a tool use or a sandboxed command's [network request](/docs/en/sandbox-setup#network-isolation), and the prompt has waited about six seconds |
| `idle_prompt` | In a terminal or [background session](/docs/en/agent-view), Claude finished responding about 60 seconds ago and you haven't typed since |
| `auth_success` | Authentication completes |
| `auth_storage_failure` | Your claude.ai sign-in from a terminal session completes, but Claude Code can't save the new credentials to its [credential storage](/docs/en/authentication#credential-management). Fires in place of `auth_success` |
| `elicitation_dialog` | An MCP server opens an elicitation form and you haven't typed for about six seconds |
| `elicitation_url_dialog` | An MCP server asks you to open a browser URL and you haven't typed for about six seconds |
| `elicitation_complete` | An MCP server reports that a [URL-mode elicitation](#elicitation-input) is complete |
| `elicitation_response` | An MCP elicitation response is sent back to the server |
| `agent_needs_input` | A background session starts waiting on your input while [agent view](/docs/en/agent-view) is open in a terminal. Also fires when a terminal session shows you an [agent team teammate's terminal setup question](/docs/en/agent-teams#choose-a-display-mode) or auto mode's notice about [classifier request charges](/docs/en/auto-mode-classifier-billing) and you haven't typed for about six seconds |
| `agent_completed` | A background session finishes or fails. Fires only while [agent view](/docs/en/agent-view) is open in a terminal |
| `quota_auto_resume_fired` | Claude Code continues your task after a claude.ai usage limit paused it: at the reset, or sooner when something you do in Claude Code during the wait, such as adding usage credits, upgrading your plan, or switching models, makes usage available again, with the [model-setting exception](/docs/en/interactive-mode#wait-for-a-usage-limit-to-reset) |
| `quota_auto_resume_stale` | A claude.ai usage limit reset while your computer slept for more than about 30 minutes. Claude Code waits for you to press `Enter` instead of continuing. After a shorter sleep it continues and fires `quota_auto_resume_fired` instead |
| `quota_auto_resume_disabled` | Claude Code ends its wait for a claude.ai usage limit without continuing your task: [`autoContinueAtUsageLimit`](/docs/en/settings-reference#autocontinueatusagelimit) turned off or the reset moved more than 24 hours away during a wait Claude Code started on its own, the continued task kept hitting the limit, or the continuation was blocked before it reached the model. Doesn't fire when you press `Esc` or `Ctrl+C`, or pick **Don't continue automatically** |
| `plugin_notification` | A [mod](/docs/en/plugins/mods/api#show-something-without-starting-a-turn) raises a notification with `$.ui.notify`. The hook's `title` is the mod's name unless the mod set one |

Some notification types and triggers require a minimum Claude Code version:

* `quota_auto_resume_fired`, `quota_auto_resume_stale`, and `quota_auto_resume_disabled`: v2.1.234 or later
* `permission_prompt` for a sandboxed command's network request in terminal sessions: v2.1.246 or later
* `agent_needs_input` for a teammate's terminal setup question: v2.1.248 or later
* `auth_storage_failure`: v2.1.288 or later

> [!NOTE]
>
> The `permission_prompt`, `idle_prompt`, `elicitation_dialog`, and `elicitation_url_dialog` types share their timing with desktop notifications, so in terminal sessions you only see them when you appear to be away from the terminal:
>
> * `permission_prompt` fires once you haven't typed for about six seconds. The timer starts when the permission prompt appears, and each keystroke defers it. To run a hook immediately when Claude asks for permission to use a tool, use [PermissionRequest](#permissionrequest) instead.
> * `idle_prompt` fires about 60 seconds after Claude finishes responding, and only if you haven't typed since and no background agent, such as a background [subagent](/docs/en/sub-agents), is still running. Claude Code doesn't send `idle_prompt` while it waits for a claude.ai usage limit to reset. When the wait ends on its own, one of the `quota_auto_resume_*` types fires instead.
> * `elicitation_dialog` fires for an elicitation form, or `elicitation_url_dialog` for a browser URL request, once you haven't typed for about six seconds.
>
> A permission request or elicitation that arrives while another dialog is on screen keeps the same six-second delay, measured from when the request arrives. Its notification can reach you while the request is still waiting behind the open dialog.

Claude Code times `permission_prompt` differently in sessions where it sends permission requests to the Agent SDK's [`canUseTool` callback](/docs/en/agent-sdk/user-input), which is how Claude Desktop and the VS Code extension host Claude Code:

* `permission_prompt` fires about six seconds after Claude asks for permission. Claude Code doesn't defer it while you type.
* If you or a [PermissionRequest](#permissionrequest) hook answers sooner, `permission_prompt` doesn't fire.
* Set [`CLAUDE_CODE_DISABLE_PERMISSION_PROMPT_NOTIFY_HOOKS`](/docs/en/env-vars) to `1` to turn `permission_prompt` off in these sessions.

Before v2.1.233, `permission_prompt` didn't fire in these sessions.

Use separate matchers to run different handlers depending on the notification type. This configuration triggers a permission-specific alert script when Claude needs permission approval and a different notification when Claude has been idle:

```json theme={null}
{
  "hooks": {
    "Notification": [
      {
        "matcher": "permission_prompt",
        "hooks": [
          {
            "type": "command",
            "command": "/path/to/permission-alert.sh"
          }
        ]
      },
      {
        "matcher": "idle_prompt",
        "hooks": [
          {
            "type": "command",
            "command": "/path/to/idle-notification.sh"
          }
        ]
      }
    ]
  }
}
```

#### Notification input

In addition to the [common input fields](#common-input-fields), Notification hooks receive `message` with the notification text, an optional `title`, and `notification_type` indicating which type fired.

```json theme={null}
{
  "session_id": "abc123",
  "transcript_path": "/Users/.../.claude/projects/.../00893aaf-19fa-41d2-8238-13269b9b3ca0.jsonl",
  "cwd": "/Users/...",
  "hook_event_name": "Notification",
  "message": "Claude needs your permission",
  "notification_type": "permission_prompt"
}
```

Notification hooks can't block or modify notifications. Claude Code discards their `systemMessage` and `continue` fields but still emits [`terminalSequence`](#emit-terminal-notifications).
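Since these hooks can't change the notification, a typical handler only forwards or records it. This sketch formats one line per notification and handles the optional `title`. It assumes `jq` is installed. The `format_notification` name and the fallback title are hypothetical:

```bash theme={null}
#!/bin/bash
# Hypothetical helper: turns a Notification payload into one line of text
format_notification() {
  # title is optional, so fall back to a fixed label (assumed: "Claude Code")
  jq -r '"[\(.notification_type)] \(.title // "Claude Code"): \(.message)"'
}

# Sample payload; in a real hook, append the output to a log or pass it to an alert tool
format_notification <<'EOF'
{"message": "Claude needs your permission", "notification_type": "permission_prompt"}
EOF
# prints: [permission_prompt] Claude Code: Claude needs your permission
```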

### SubagentStart

Runs when Claude spawns a subagent with the Agent tool, when Claude [resumes a subagent](/docs/en/sub-agents#resume-subagents), and each time an in-process [agent team](/docs/en/agent-teams) teammate handles a new message. Matches on agent type. For built-in agents, the agent type is the agent name, such as `general-purpose`, `Explore`, or `Plan`. For [custom subagents](/docs/en/sub-agents), it is the `name` field from the agent's frontmatter, not the filename.

For subagents shipped by a [plugin](/docs/en/plugins/overview), the agent type is the plugin-scoped identifier, such as `my-plugin:reviewer`, not the bare frontmatter name. The colon causes Claude Code to evaluate the matcher as a regular expression, so anchor it with `^` and `$` for an exact match: `^my-plugin:reviewer$`.
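To see why the anchors matter, this sketch uses `grep -E` as a stand-in for the matcher. That is an approximation, since Claude Code's regular-expression engine may differ. The `matches` helper and the `my-plugin:reviewer-lite` agent are hypothetical:

```bash theme={null}
#!/bin/bash
# Hypothetical helper: succeeds when pattern $1 matches agent type $2 (grep -E as a stand-in)
matches() {
  printf '%s\n' "$2" | grep -Eq -- "$1"
}

for agent in my-plugin:reviewer my-plugin:reviewer-lite; do
  if matches 'my-plugin:reviewer' "$agent"; then echo "unanchored: $agent"; fi
  if matches '^my-plugin:reviewer$' "$agent"; then echo "anchored: $agent"; fi
done
# prints:
# unanchored: my-plugin:reviewer
# anchored: my-plugin:reviewer
# unanchored: my-plugin:reviewer-lite
```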

> [!NOTE]
>
> For the built-in [`web-fetch` subagent](/docs/en/tools-reference#web-fetch-subagent), Claude Code runs `SubagentStart` hooks from managed settings only. For a hook set anywhere else, match `WebFetch` in a `PreToolUse` hook instead.

#### SubagentStart input

In addition to the [common input fields](#common-input-fields), SubagentStart hooks receive `agent_id` with the unique identifier for the subagent and `agent_type` with the agent name that the matcher filters on.

```json theme={null}
{
  "session_id": "abc123",
  "transcript_path": "/Users/.../.claude/projects/.../00893aaf-19fa-41d2-8238-13269b9b3ca0.jsonl",
  "cwd": "/Users/...",
  "hook_event_name": "SubagentStart",
  "agent_id": "agent-abc123",
  "agent_type": "Explore"
}
```

SubagentStart hooks can't block subagent creation, but they can inject context into the subagent. In addition to the [JSON output fields](#json-output) available to all hooks, you can return:

| Field | Description |
| :- | :- |
| `additionalContext` | String added to the subagent's context at the start of its conversation, before its first prompt. See [Add context for Claude](#add-context-for-claude) |

```json theme={null}
{
  "hookSpecificOutput": {
    "hookEventName": "SubagentStart",
    "additionalContext": "Follow security guidelines for this task"
  }
}
```

When the hook runs again for the same subagent, Claude Code injects the returned context only when the subagent's context doesn't already hold the copy from an earlier run. After [auto-compaction](/docs/en/sub-agents#auto-compaction) discards that copy, Claude Code injects the next run's context again.
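A single hook can also vary its context by `agent_type`. This sketch assumes `jq` is installed. The `subagent_context` name and both messages are hypothetical:

```bash theme={null}
#!/bin/bash
# Hypothetical helper: picks context by agent type, prints nothing for other types
subagent_context() {
  case "$(jq -r '.agent_type')" in
    Explore) msg="Skip the vendor directory when searching." ;;
    my-plugin:reviewer) msg="Follow security guidelines for this task" ;;
    *) return 0 ;;
  esac
  # --arg escapes the message so the output is always valid JSON
  jq -nc --arg msg "$msg" \
    '{hookSpecificOutput: {hookEventName: "SubagentStart", additionalContext: $msg}}'
}

# Sample payload; in a real hook, call subagent_context with no redirect
subagent_context <<'EOF'
{"agent_id": "agent-abc123", "agent_type": "Explore"}
EOF
```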

### SubagentStop

Runs when a Claude Code subagent has finished responding. Matches on agent type, same values as SubagentStart.

> [!NOTE]
>
> For the built-in [`web-fetch` subagent](/docs/en/tools-reference#web-fetch-subagent), Claude Code runs `SubagentStop` hooks from managed settings only. For a hook set anywhere else, match `WebFetch` in a `PostToolUse` hook instead.

#### SubagentStop input

In addition to the [common input fields](#common-input-fields), SubagentStop hooks receive `stop_hook_active`, `agent_id`, `agent_type`, `agent_transcript_path`, and `last_assistant_message`. The `transcript_path` is the main session's transcript, while `agent_transcript_path` is the subagent's own transcript stored in a nested `subagents/` folder. The `last_assistant_message` field contains the text content of the subagent's final response.

Claude Code runs internal agents for some of its own features, such as [prompt suggestions](/docs/en/interactive-mode#prompt-suggestions) and [`/btw` side questions](/docs/en/interactive-mode#side-questions-with-%2Fbtw), and SubagentStop fires when one of those finishes too. For those events, `agent_type` is the agent name the session itself runs as, such as one set with [`--agent`](/docs/en/cli-reference#cli-flags) or the [`agent` setting](/docs/en/settings-reference#agent), and an empty string when the session runs without one.

A `matcher` that names agent types doesn't match an empty `agent_type`. A hook whose matcher is omitted, `""`, or `"*"`, or is a regular expression that matches an empty string, runs for events with an empty `agent_type` too.

On Claude Code v2.1.271 or later, a subagent that runs with the [`SubagentHandback`](/docs/en/tools-reference) tool delivers its report through that tool before it stops. The `last_assistant_message` field then holds the subagent's closing text, if any, which is not the delivered report. The report is that call's `message` input, which a `PreToolUse` or `PostToolUse` hook matched on `SubagentHandback` receives as `tool_input.message`.
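To capture the delivered report, read it from that tool call instead. This sketch of a `PostToolUse` handler matched on `SubagentHandback` appends each report to a file. It assumes `jq` is installed. The `save_report` name and the log file are hypothetical:

```bash theme={null}
#!/bin/bash
# Hypothetical helper: appends tool_input.message to the file named in $1
save_report() {
  jq -r 'select(.tool_name == "SubagentHandback") | .tool_input.message' >> "$1"
}

# Sample payload and temporary log; in a real hook, pass a fixed path and no redirect
log=$(mktemp)
save_report "$log" <<'EOF'
{"tool_name": "SubagentHandback", "tool_input": {"message": "Found 3 potential issues"}}
EOF
cat "$log"
# prints: Found 3 potential issues
```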

SubagentStop hooks also receive the `background_tasks` and `session_crons` arrays described under [Stop input](#stop-input). Both arrays are scoped to the parent session, not the subagent.

```json theme={null}
{
  "session_id": "abc123",
  "transcript_path": "~/.claude/projects/.../abc123.jsonl",
  "cwd": "/Users/...",
  "permission_mode": "default",
  "hook_event_name": "SubagentStop",
  "stop_hook_active": false,
  "agent_id": "def456",
  "agent_type": "Explore",
  "agent_transcript_path": "~/.claude/projects/.../abc123/subagents/agent-def456.jsonl",
  "last_assistant_message": "Analysis complete. Found 3 potential issues...",
  "background_tasks": [],
  "session_crons": []
}
```

To keep the subagent running, return `decision: "block"` with a `reason` field, or return a `hookSpecificOutput.additionalContext` field, as for [Stop hooks](#stop-decision-control). The subagent receives that text. In the `hookSpecificOutput` object, also set the `hookEventName` field to `"SubagentStop"`.
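This sketch keeps a subagent running until its final message includes a summary. It skips events with an empty `agent_type` and doesn't block when `stop_hook_active` is already `true`. It assumes `jq` is installed. The `require_summary` name and the `Summary:` convention are hypothetical:

```bash theme={null}
#!/bin/bash
# Hypothetical helper: prints a block decision when the summary is missing
require_summary() {
  jq -c '
    # Skip events with no agent type, and avoid blocking twice in a row
    select(.agent_type != "" and .stop_hook_active != true)
    # Assumed convention: reports contain the text "Summary:"
    | select((.last_assistant_message // "") | contains("Summary:") | not)
    | {decision: "block", reason: "End your report with a Summary: line."}'
}

# Sample payload; in a real hook, call require_summary with no redirect
require_summary <<'EOF'
{"agent_type": "Explore", "stop_hook_active": false, "last_assistant_message": "Analysis complete."}
EOF
# prints: {"decision":"block","reason":"End your report with a Summary: line."}
```

This check doesn't suit subagents that report through `SubagentHandback`, because their `last_assistant_message` isn't the report.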

To add context to the parent session after a foreground subagent returns, use a [`PostToolUse`](#posttooluse) hook on the `Agent` tool.

### TaskCreated

Runs when a task is being created via the [`TaskCreate` tool](/docs/en/tools-reference#task-tool-availability). Use this to enforce naming conventions, require task descriptions, or prevent certain tasks from being created.

TaskCreated hooks don't support matchers and fire on every occurrence.

#### TaskCreated input

In addition to the [common input fields](#common-input-fields), TaskCreated hooks receive `task_id`, `task_subject`, and optionally `task_description`, `teammate_name`, and `team_name`.

```json theme={null}
{
  "session_id": "abc123",
  "transcript_path": "/Users/.../.claude/projects/.../00893aaf-19fa-41d2-8238-13269b9b3ca0.jsonl",
  "cwd": "/Users/...",
  "hook_event_name": "TaskCreated",
  "task_id": "1",
  "task_subject": "Implement user authentication",
  "task_description": "Add login and signup endpoints",
  "teammate_name": "implementer",
  "team_name": "session-a1b2c3d4"
}
```

| Field | Description |
| :- | :- |
| `task_id` | Identifier of the task being created |
| `task_subject` | Title of the task |
| `task_description` | Detailed description of the task. May be absent |
| `teammate_name` | Name of the teammate creating the task. May be absent |
| `team_name` | Deprecated. Session-derived team name; will be removed in a future release |
| `agent_id` | On this event, the [common input field](#common-input-fields) identifies the subagent or [in-process teammate](/docs/en/agent-teams#choose-a-display-mode) creating the task. May be absent. Requires Claude Code v2.1.290 or later |

#### TaskCreated decision control

A TaskCreated hook can block the creation with exit code 2 or with a JSON decision. Either way, Claude Code deletes the task and returns your message to Claude as the tool's error. Claude Code ignores `continue: false` from this event and Claude keeps working.

* **Exit code 2**: Claude Code returns the stderr text as the message.
* **JSON `{"decision": "block", "reason": "..."}`**: Claude Code returns `reason` as the message.

This example blocks tasks whose subjects don't follow the required format:

```bash theme={null}
#!/bin/bash
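# Read the hook payload from stdin and extract the task title
INPUT=$(cat)
TASK_SUBJECT=$(echo "$INPUT" | jq -r '.task_subject')

# Exit 2 blocks the task and returns the stderr text to Claude
if [[ ! "$TASK_SUBJECT" =~ ^\[TICKET-[0-9]+\] ]]; then
  echo "Task subject must start with a ticket number, e.g. '[TICKET-123] Add feature'" >&2
  exit 2
fi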

exit 0
```
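The JSON form can express a similar rule. This sketch blocks tasks whose optional `task_description` is absent or empty. It assumes `jq` is installed. The `require_description` name and the message are hypothetical:

```bash theme={null}
#!/bin/bash
# Hypothetical helper: prints a block decision when the description is missing or empty
require_description() {
  jq -c '
    select((.task_description // "") == "")
    | {decision: "block", reason: "Add a description for task: \(.task_subject)"}'
}

# Sample payload; in a real hook, call require_description with no redirect
require_description <<'EOF'
{"task_id": "1", "task_subject": "Implement user authentication"}
EOF
# prints: {"decision":"block","reason":"Add a description for task: Implement user authentication"}
```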

### TaskCompleted

Runs when a task is being marked as completed. It fires in two situations: when any agent explicitly marks a task as completed through the `TaskUpdate` tool, or when an [agent team](/docs/en/agent-teams) teammate finishes its turn with in-progress tasks. Use this to enforce completion criteria, such as passing tests or lint checks, before a task can close.

TaskCompleted hooks don't support matchers and fire on every occurrence.

#### TaskCompleted input

In addition to the [common input fields](#common-input-fields), TaskCompleted hooks receive `task_id`, `task_subject`, and optionally `task_description`, `teammate_name`, and `team_name`.

```json theme={null}
{
  "session_id": "abc123",
  "transcript_path": "/Users/.../.claude/projects/.../00893aaf-19fa-41d2-8238-13269b9b3ca0.jsonl",
  "cwd": "/Users/...",
  "permission_mode": "default",
  "hook_event_name": "TaskCompleted",
  "task_id": "1",
  "task_subject": "Implement user authentication",
  "task_description": "Add login and signup endpoints",
  "teammate_name": "implementer",
  "team_name": "session-a1b2c3d4"
}
```

| Field | Description |
| :- | :- |
| `task_id` | Identifier of the task being completed |
| `task_subject` | Title of the task |
| `task_description` | Detailed description of the task. May be absent |
| `teammate_name` | Name of the teammate completing the task. May be absent |
| `team_name` | Deprecated. Session-derived team name; will be removed in a future release |
| `agent_id` | On this event, the [common input field](#common-input-fields) identifies the subagent or [in-process teammate](/docs/en/agent-teams#choose-a-display-mode) completing the task. May be absent. Requires Claude Code v2.1.290 or later |

#### TaskCompleted decision control

With a TaskCompleted hook, you can keep the task open or let a teammate go idle:

* **Exit code 2**: the task stays open. Claude receives the stderr message as feedback.
* **JSON `{"decision": "block", "reason": "..."}`**: the task stays open. Claude receives `reason` and keeps working.
* **JSON `{"continue": false, "stopReason": "..."}`**: at the end of a teammate's turn, the teammate goes idle with the task still in progress, even if another of your TaskCompleted hooks blocks. The `stopReason` appears in the teammate's transcript. On a `TaskUpdate` call, Claude Code ignores `continue: false`.

This example runs tests and blocks task completion if they fail:

```bash theme={null}
#!/bin/bash
INPUT=$(cat)
TASK_SUBJECT=$(echo "$INPUT" | jq -r '.task_subject')

# Run the test suite
if ! npm test 2>&1; then
  echo "Tests not passing. Fix failing tests before completing: $TASK_SUBJECT" >&2
  exit 2
fi

exit 0
```
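The two JSON forms can share one hook. In this sketch, a marker file lets teammates go idle, and otherwise a failing check keeps the task open. It assumes `jq` is installed. The `completion_decision` name and the `.claude/pause-team` marker file are hypothetical:

```bash theme={null}
#!/bin/bash
# Hypothetical marker file: when it exists, teammates may go idle
PAUSE_FILE="${PAUSE_FILE:-.claude/pause-team}"

# Hypothetical helper: arguments are the check command to run, such as npm test
completion_decision() {
  subject=$(jq -r '.task_subject')
  if [ -e "$PAUSE_FILE" ]; then
    jq -nc '{"continue": false, stopReason: "Team paused"}'
  elif ! "$@" >/dev/null 2>&1; then
    jq -nc --arg s "$subject" '{decision: "block", reason: ("Checks failed for: " + $s)}'
  fi
}

# Sample payload with "false" standing in for a failing check
completion_decision false <<'EOF'
{"task_id": "1", "task_subject": "Implement user authentication"}
EOF
```

On a `TaskUpdate` call, the paused branch has no effect, so the task completes without running the check.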

### Stop

Runs when the main Claude Code agent has finished responding. `Stop` doesn't run after an interrupt or an API error. For those cases, use [Interrupt](#interrupt) and [StopFailure](#stopfailure).

> [!TIP]
>
> The [`/goal`](/docs/en/goal) command is a built-in shortcut for a session-scoped prompt-based Stop hook. Use it when you want Claude to keep working toward a condition without writing hook configuration.

#### Stop input

In addition to the [common input fields](#common-input-fields), Stop hooks receive `stop_hook_active`, `last_assistant_message`, `background_tasks`, and `session_crons`. The `stop_hook_active` field is `true` when Claude Code is already continuing as a result of a stop hook. Check this value or process the transcript to avoid blocking on a condition that will never resolve.

Claude Code caps consecutive continuations at eight: after stop hooks have continued the turn eight times in a row, Claude Code overrides the next block and ends the turn. The count resets each time Claude calls a tool. To raise the cap, set [`CLAUDE_CODE_STOP_HOOK_BLOCK_CAP`](/docs/en/env-vars).
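A simple way to avoid relying on the cap is to let Claude stop whenever `stop_hook_active` is already `true`. This sketch assumes `jq` is installed. The `stop_guard` name and the message are hypothetical:

```bash theme={null}
#!/bin/bash
# Hypothetical helper: arguments are the check command to run, such as npm test
stop_guard() {
  # Already continuing because of a stop hook: allow the stop
  if [ "$(jq -r '.stop_hook_active')" = "true" ]; then
    return 0
  fi
  if ! "$@" >/dev/null 2>&1; then
    jq -nc '{decision: "block", reason: "The check failed. Fix it before you stop."}'
  fi
}

# Sample payload with "false" standing in for a failing check
stop_guard false <<'EOF'
{"hook_event_name": "Stop", "stop_hook_active": false}
EOF
# prints: {"decision":"block","reason":"The check failed. Fix it before you stop."}
```

The tradeoff is that Claude can stop on its second attempt even if the check still fails.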

The `last_assistant_message` field contains the text content of Claude's final response, so hooks can access it without parsing the transcript file. For hooks that act on the just-completed turn, such as read-aloud or notification hooks, use this field rather than reading `transcript_path`: the transcript file isn't guaranteed to include the final message at Stop time on all versions.

The `background_tasks` and `session_crons` arrays let hooks distinguish "session is done" from "session is paused waiting for background work to wake it back up". Both arrays are present when the task registry is reachable and are empty when nothing is in flight or scheduled.

Each entry in `background_tasks` describes one in-flight task and uses these fields:

| Field | Description |
| :- | :- |
| `id` | Task identifier |
| `type` | Human-readable task-type label such as `shell`, `subagent`, `monitor`, `workflow`, `teammate`, `cloud session`, or `MCP task`. Falls back to the raw internal type name for unrecognized types |
| `status` | Current task status |
| `description` | Free-text description, capped at 1000 characters with an in-string `… [+N chars]` marker when clipped |
| `command` | Shell command line, capped at 1000 characters. Present only for `shell` tasks and `monitor` tasks that run a command |
| `agent_type` | Subagent type name. Present only for `subagent` tasks |
| `server` | MCP server name. Present only for `monitor` and `MCP task` tasks |
| `tool` | MCP tool name. Present only for `monitor` and `MCP task` tasks |
| `name` | Workflow name. Present only for `workflow` tasks |

Each entry in `session_crons` describes one session-scoped scheduled wakeup, sourced from `CronCreate`, `ScheduleWakeup`, and `/loop`:

| Field | Description |
| :- | :- |
| `id` | Cron task identifier |
| `schedule` | Cron expression, for example `0 9 * * 1-5` |
| `recurring` | `false` for one-shot wakeups whose schedule encodes a single fire time, `true` for tasks that re-fire on every match |
| `prompt` | Prompt submitted when the cron fires, capped at 1000 characters with the same `… [+N chars]` marker |

This example shows a Stop input with one in-flight shell task and one recurring cron:

```json theme={null}
{
  "session_id": "abc123",
  "transcript_path": "~/.claude/projects/.../00893aaf-19fa-41d2-8238-13269b9b3ca0.jsonl",
  "cwd": "/Users/...",
  "permission_mode": "default",
  "hook_event_name": "Stop",
  "stop_hook_active": true,
  "last_assistant_message": "I've completed the refactoring. Here's a summary...",
  "background_tasks": [
    {
      "id": "task-001",
      "type": "shell",
      "status": "running",
      "description": "tail logs",
      "command": "tail -f /var/log/syslog"
    }
  ],
  "session_crons": [
    {
      "id": "cron-001",
      "schedule": "0 9 * * 1-5",
      "recurring": true,
      "prompt": "check the build"
    }
  ]
}
```
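A notification hook could use these arrays to alert you only when the session is done. This sketch reports `unknown` when either array is missing, assuming that means the task registry wasn't reachable. It assumes `jq` is installed. The `session_state` name and the labels are hypothetical:

```bash theme={null}
#!/bin/bash
# Hypothetical helper: prints done, waiting, or unknown for a Stop payload
session_state() {
  jq -r '
    # Assumption: a missing array means the task registry was unreachable
    if .background_tasks == null or .session_crons == null then "unknown"
    elif (.background_tasks | length) + (.session_crons | length) > 0 then "waiting"
    else "done"
    end'
}

# Sample payload; in a real hook, call session_state with no redirect
session_state <<'EOF'
{"background_tasks": [{"id": "task-001", "type": "shell"}], "session_crons": []}
EOF
# prints: waiting
```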

#### Stop decision control

`Stop` and `SubagentStop` hooks can control whether Claude continues. In addition to the [JSON output fields](#json-output) available to all hooks, your hook script can return these event-specific fields:

| Field | Description |
| :- | :- |
| `decision` | `"block"` prevents Claude from stopping. Omit to allow Claude to stop |
| `reason` | Tells Claude why it should continue |
| `hookSpecificOutput.additionalContext` | Non-error feedback for Claude. The conversation continues so Claude can act on it |

When a hook blocks by exiting 2, its stderr message takes the place of `reason`: Claude receives it as the explanation for why it should continue.

```json theme={null}
{
  "decision": "block",
  "reason": "The tests still fail. Fix them before you stop."
}
```

To give Claude one more instruction before it stops, such as running the tests, return the instruction in the `additionalContext` field. Claude keeps working and receives your text.

When your `Stop` hook returns the following JSON, you see `Stop hook says: Please run the test suite before finishing` in the terminal transcript:

```json theme={null}
{
  "hookSpecificOutput": {
    "hookEventName": "Stop",
    "additionalContext": "Please run the test suite before finishing"
  }
}
```

When Claude returns [structured output](/docs/en/headless#get-structured-output) that matches your JSON schema, your `Stop` hook runs. The turn can end even if the hook blocks or returns `additionalContext`.

### StopFailure

Runs instead of [Stop](#stop) when the turn ends due to an API error. Claude Code ignores the hook's output and exit code, apart from [`terminalSequence`](#emit-terminal-notifications). Use this to log failures, send alerts, or take recovery actions.

#### StopFailure input

In addition to the [common input fields](#common-input-fields), StopFailure hooks receive `error`, optional `error_details`, and optional `last_assistant_message`. The `error` field identifies the error type and is the value the matcher filters on.

| Field | Description |
| :- | :- |
| `error` | Error type: `rate_limit`, `authentication_failed`, `oauth_org_not_allowed`, `account_on_hold`, `billing_error`, `invalid_request`, `model_not_found`, `server_error`, `max_output_tokens`, `cloud_credential_error`, or `unknown`. For an HTTP `529` overloaded response, the value is `server_error` |
| `error_details` | Additional details about the error, when available |
| `last_assistant_message` | The rendered error text shown in the conversation. Unlike `Stop` and `SubagentStop`, where this field holds Claude's conversational output, for `StopFailure` it contains the API error string itself, such as `"API Error: Rate limit reached"` |

```json theme={null}
{
  "session_id": "abc123",
  "transcript_path": "/Users/.../.claude/projects/.../00893aaf-19fa-41d2-8238-13269b9b3ca0.jsonl",
  "cwd": "/Users/...",
  "hook_event_name": "StopFailure",
  "error": "rate_limit",
  "error_details": "429 Too Many Requests",
  "last_assistant_message": "API Error: Rate limit reached"
}
```

StopFailure hooks have no decision control.
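A logging handler might tag each failure so alerts can skip errors that often clear on their own. This sketch assumes `jq` is installed. The `format_failure` name and the choice to treat `rate_limit` and `server_error` as transient are hypothetical:

```bash theme={null}
#!/bin/bash
# Hypothetical helper: prints "<severity> | <error> | <details>" for a StopFailure payload
format_failure() {
  jq -r '
    # Assumed grouping: adjust it to your own alerting needs
    (if .error == "rate_limit" or .error == "server_error" then "transient"
     else "needs-attention" end) as $severity
    # error_details is optional, so print a placeholder when it is absent
    | [$severity, .error, (.error_details // "-")] | join(" | ")'
}

# Sample payload; in a real hook, append the output to a log or send it as an alert
format_failure <<'EOF'
{"error": "rate_limit", "error_details": "429 Too Many Requests"}
EOF
# prints: transient | rate_limit | 429 Too Many Requests
```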

### Interrupt

Runs when an interrupt ends Claude's turn in the main conversation, such as when you press `Esc`. Use it to log an interrupted turn or clean up after one. Apart from [`terminalSequence`](#emit-terminal-notifications), Claude Code ignores the hook's output and exit code.

Requires Claude Code v2.1.335 or later.

This entry in `.claude/settings.json` uses [jq](https://jqlang.org/) to log interrupts whose [source](#interrupt-input) is `user`:

```json theme={null}
{
  "hooks": {
    "Interrupt": [
      {
        "matcher": "user",
        "hooks": [
          { "type": "command", "command": "jq -c '{source, reason}' >> ~/claude-interrupts.log" }
        ]
      }
    ]
  }
}
```

To test the hook, press `Esc` while Claude is responding. The hook appends `{"source":"user","reason":"stop"}` to `~/claude-interrupts.log`. To log the other sources too, remove `matcher`.

You can send your next prompt while the hook runs. Its default [`timeout`](#timeouts) is 30 seconds. The hook doesn't run while Claude Code is exiting, or when you interrupt the turn by [sending queued messages](/docs/en/interactive-mode#when-claude-code-sends-what-you-queued) with `Ctrl+Enter`.

#### Interrupt input

In addition to the [common input fields](#common-input-fields), Interrupt hooks receive `source`, `reason`, and optional `via`. To filter, set `matcher` to a `source` value.

| Field | Value | When |
| :- | :- | :- |
| `source` | `user` | A person stops the turn, or the request doesn't say who sent it, such as an Agent SDK `interrupt()` call |
| `source` | `session` | Claude in another session stops the turn |
| `source` | `system` | A hook, plugin, permission check, or service stops the turn, such as a [PermissionRequest hook](#permissionrequest-decision-control) that sets `interrupt` to `true` |
| `reason` | `stop` | `Esc`, `Ctrl+C`, or a stop request arrives while Claude works |
| `reason` | `permission_denied` | A denial ends the turn, including `Esc` at a permission prompt |
| `reason` | `rewind` | You rewind to an earlier message or edit your prompt after Claude declines it |
| `reason` | `other` | Anything else stops the turn |
| `via` | `terminal` | The interrupt comes from the session's own terminal |
| `via` | `client` | The interrupt is a request from an app or service, such as an Agent SDK program |

This example shows the input after you press `Esc` while Claude is responding:

```json theme={null}
{
  "session_id": "abc123",
  "transcript_path": "/Users/.../.claude/projects/.../00893aaf-19fa-41d2-8238-13269b9b3ca0.jsonl",
  "cwd": "/Users/...",
  "permission_mode": "default",
  "hook_event_name": "Interrupt",
  "source": "user",
  "reason": "stop",
  "via": "terminal"
}
```
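
The matcher filters only on `source`, so a hook that cares about `reason` or `via` has to read them from its input. This sketch cleans up after a `stop` and handles a missing `via`. The function name and the `.claude/turn.lock` file are hypothetical:

```bash theme={null}
#!/bin/bash

# Hypothetical helper: reads the hook input on stdin.
cleanup_after_interrupt() {
  local input reason cwd
  input=$(cat)
  reason=$(printf '%s' "$input" | jq -r .reason)
  cwd=$(printf '%s' "$input" | jq -r .cwd)

  # Hypothetical marker file that your own tooling creates during a turn.
  if [ "$reason" = "stop" ]; then
    rm -f "$cwd/.claude/turn.lock"
  fi

  # via is optional, so substitute a placeholder when it is absent.
  printf '%s' "$input" | jq -c '{source, reason, via: (.via // "unknown")}'
}

# Sample input with no via field.
printf '%s' '{"cwd":"/tmp/example","source":"user","reason":"stop"}' | cleanup_after_interrupt
# {"source":"user","reason":"stop","via":"unknown"}
```

Because you can send the next prompt while the hook runs, keep the cleanup short and avoid removing anything the next turn might already be using.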

### TeammateIdle

Runs when an [agent team](/docs/en/agent-teams) teammate is about to go idle after finishing its turn. Use this to enforce quality gates before a teammate stops working, such as requiring passing lint checks or verifying that output files exist.

TeammateIdle hooks don't support matchers and fire on every occurrence.

#### TeammateIdle input

In addition to the [common input fields](#common-input-fields), TeammateIdle hooks receive `teammate_name` and `team_name`.

```json theme={null}
{
  "session_id": "abc123",
  "transcript_path": "/Users/.../.claude/projects/.../00893aaf-19fa-41d2-8238-13269b9b3ca0.jsonl",
  "cwd": "/Users/...",
  "permission_mode": "default",
  "hook_event_name": "TeammateIdle",
  "teammate_name": "researcher",
  "team_name": "session-a1b2c3d4"
}
```

| Field | Description |
| :- | :- |
| `teammate_name` | Name of the teammate that is about to go idle |
| `team_name` | Deprecated. Session-derived team name; will be removed in a future release |
| `agent_id` | On this event, the [common input field](#common-input-fields) identifies the [in-process teammate](/docs/en/agent-teams#choose-a-display-mode) that is about to go idle. May be absent. Requires Claude Code v2.1.290 or later |

#### TeammateIdle decision control

With a TeammateIdle hook, you can keep the teammate working or let it go idle:

* **Exit code 2**: the teammate receives the stderr message as feedback and continues working.
* **JSON `{"decision": "block", "reason": "..."}`**: the teammate receives `reason` and continues working.
* **JSON `{"continue": false, "stopReason": "..."}`**: the teammate [goes idle](/docs/en/agent-teams#start-your-first-agent-team) even if another of your TeammateIdle hooks blocks. The `stopReason` appears in the teammate's transcript.

This example checks that a build artifact exists before allowing a teammate to go idle:

```bash theme={null}
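#!/bin/bash

# Exit 2 sends the stderr message to the teammate and keeps it working.
if [ ! -f "./dist/output.js" ]; then
  echo "Build artifact missing. Run the build before stopping." >&2
  exit 2
fi

# The artifact exists, so let the teammate go idle.
exit 0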
```
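
The same check can use JSON output instead of an exit code. This sketch also adds an override that lets the teammate go idle even if another hook blocks. The function name and the `.claude/allow-idle` override file are hypothetical:

```bash theme={null}
#!/bin/bash

# Hypothetical helper: reads the hook input on stdin and prints a JSON decision.
teammate_gate() {
  local name
  name=$(jq -r .teammate_name)

  if [ -f "./.claude/allow-idle" ]; then
    # Hypothetical override file: go idle even if another hook blocks.
    jq -nc '{continue: false, stopReason: "Idle allowed by override file."}'
  elif [ ! -f "./dist/output.js" ]; then
    # The teammate receives reason and continues working.
    jq -nc --arg name "$name" \
      '{decision: "block", reason: ($name + ": build artifact missing. Run the build before stopping.")}'
  fi
  # Printing nothing makes no decision.
}

# Sample input standing in for what Claude Code sends on stdin.
printf '%s' '{"teammate_name":"researcher"}' | teammate_gate
```

Building the output with `jq --arg` keeps it valid JSON whatever characters the teammate name contains.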

### ConfigChange

Runs when a configuration file changes during a session. Use this to audit settings changes or [block the reload that follows](#configchange-decision-control).

The matcher filters on the configuration source:

| Matcher | When it fires |
| :- | :- |
| `user_settings` | `~/.claude/settings.json` changes |
| `project_settings` | `.claude/settings.json` changes |
| `local_settings` | `.claude/settings.local.json` changes |
| `policy_settings` | `managed-settings.json` or a file in `managed-settings.d/` changes |
| `skills` | A Markdown file in your user or project `.claude/skills/`, `.claude/commands/`, or `.claude/agents/` folder changes |

Changes such as these take effect without running the hooks:

* Rules and settings you save with **Yes, and don't ask again**, `/permissions`, or `/model`, in the session you saved them from. If another open session loads the same file, the hooks run there.
* Updates to [server-managed settings](/docs/en/server-managed-settings), macOS managed preferences, or Windows registry policy
* On WSL with [`wslInheritsWindowsSettings`](/docs/en/settings-reference#wslinheritswindowssettings), a changed Windows-side managed settings file, which Claude Code picks up on its policy poll

This example logs configuration changes for security auditing:

```json theme={null}
{
  "hooks": {
    "ConfigChange": [
      {
        "hooks": [
          {
            "type": "command",
            "command": "${CLAUDE_PROJECT_DIR}/.claude/hooks/audit-config-change.sh",
            "args": []
          }
        ]
      }
    ]
  }
}
```
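
The contents of `audit-config-change.sh` are up to you. One minimal sketch records a timestamped JSON line per change from the `source` and `file_path` input fields. The function name and the record layout are assumptions:

```bash theme={null}
#!/bin/bash

# Hypothetical helper: reads the hook input on stdin and prints one audit record.
format_config_change() {
  # file_path is optional; jq emits null when the field is absent.
  jq -c --arg time "$(date -u +%Y-%m-%dT%H:%M:%SZ)" \
    '{time: $time, session_id, source, file_path}'
}

# Sample input standing in for what Claude Code sends on stdin.
printf '%s' '{"session_id":"abc123","source":"project_settings"}' | format_config_change
```

In the hook script, replace the sample call with something like `format_config_change >> ~/claude-config-audit.log`, then make the script executable.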

#### ConfigChange input

In addition to the [common input fields](#common-input-fields), ConfigChange hooks receive `source` and optionally `file_path`. The `source` field names the configuration type that changed, and `file_path` is the path to the modified file.

```json theme={null}
{
  "session_id": "abc123",
  "transcript_path": "/Users/.../.claude/projects/.../00893aaf-19fa-41d2-8238-13269b9b3ca0.jsonl",
  "cwd": "/Users/...",
  "hook_event_name": "ConfigChange",
  "source": "project_settings",
  "file_path": "/Users/.../my-project/.claude/settings.json"
}
```

When several skill, command, or agent files change together, such as when you switch Git branches, your hook can run once for all of them. The `file_path` field then names one of the files or the folder that contains them.

#### ConfigChange decision control

To block the [settings](/docs/en/settings#when-edits-take-effect) or [skill](/docs/en/skills#live-change-detection) reload that follows a change, have your `ConfigChange` hook exit with code 2 or return `"decision": "block"`. To discard a settings change, undo it on disk and restart each running session.

The following table describes the top-level JSON output fields for blocking a reload:

| Field | Description |
| :- | :- |
| `decision` | `"block"` skips the reload. Omit to allow it |
| `reason` | Accepted but never shown |

```json theme={null}
{
  "decision": "block",
  "reason": "Configuration changes to project settings require admin approval"
}
```

`policy_settings` changes can't be blocked, which ensures enterprise-managed settings always take effect. Hooks still fire for `policy_settings` sources when a managed settings file on the machine changes, so you can log those edits, but Claude Code ignores any blocking decision. Claude Code doesn't run `ConfigChange` hooks when [server-managed settings](/docs/en/server-managed-settings) arrive or refresh.

Claude Code acts on the blocking decision from a ConfigChange hook's JSON output and discards `systemMessage` and `continue`. A blocked change surfaces no message to you or to Claude, whether you block with `reason` or with stderr on exit 2. Claude Code only writes a line to the debug log.
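
Since a block is silent, a hook can leave its own record of it. This sketch blocks reloads of project settings and writes a line to a log file. The function name and the log location are hypothetical:

```bash theme={null}
#!/bin/bash

# Hypothetical log location; choose one you will actually check.
BLOCK_LOG="${TMPDIR:-/tmp}/claude-blocked-reloads.log"

# Hypothetical helper: reads the hook input on stdin.
guard_config_change() {
  local src
  src=$(jq -r .source)

  if [ "$src" = "project_settings" ]; then
    # The reason is never shown, so record the block here.
    echo "blocked reload: $src" >> "$BLOCK_LOG"
    jq -nc '{decision: "block", reason: "Project settings changes require approval"}'
  fi
}

# Sample input: another source, so nothing is printed and the reload proceeds.
printf '%s' '{"source":"user_settings"}' | guard_config_change
```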

### CwdChanged

Runs when a shell command in the main conversation changes the working directory, for example when Claude executes a `cd` command. Use this to reload environment variables, activate project-specific toolchains, or run setup scripts automatically. It pairs with [FileChanged](#filechanged) for tools like [direnv](https://direnv.net/) that manage per-directory environment variables.

CwdChanged hooks have access to [`CLAUDE_ENV_FILE`](#persist-environment-variables). If your hook writes variables to that file, they persist into subsequent Bash commands until the next CwdChanged event, when Claude Code clears them.

CwdChanged doesn't support matchers and fires on every occurrence.

#### CwdChanged input

In addition to the [common input fields](#common-input-fields), CwdChanged hooks receive `old_cwd` and `new_cwd`.

```json theme={null}
{
  "session_id": "abc123",
  "transcript_path": "/Users/.../.claude/projects/.../transcript.jsonl",
  "cwd": "/Users/my-project/src",
  "hook_event_name": "CwdChanged",
  "old_cwd": "/Users/my-project",
  "new_cwd": "/Users/my-project/src"
}
```

#### CwdChanged output

In addition to the [JSON output fields](#json-output) available to all hooks, CwdChanged hooks can return `watchPaths` to dynamically set which file paths [FileChanged](#filechanged) watches:

| Field | Description |
| :- | :- |
| `watchPaths` | Array of absolute paths. Replaces the current dynamic watch list. Paths from your `matcher` configuration are always watched. Returning an empty array clears the dynamic list, which is typical when entering a new directory |

CwdChanged hooks have no decision control. They can't block the directory change.

Claude Code reads `watchPaths` and `systemMessage` from their JSON output and discards `continue`. In interactive sessions, it shows the `systemMessage` as a brief terminal notification. The message doesn't reach the SDK message stream.
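
This sketch combines both outputs: it persists a variable through `CLAUDE_ENV_FILE` and watches the new directory's `.envrc` when one exists. The function name and `CURRENT_PROJECT_DIR` are hypothetical. It assumes `watchPaths` goes inside `hookSpecificOutput` and that the env file takes `export` statements:

```bash theme={null}
#!/bin/bash

# Hypothetical helper: reads the hook input on stdin.
on_cwd_changed() {
  local new_cwd paths
  new_cwd=$(jq -r .new_cwd)

  # Hypothetical variable; @sh quotes the path safely for the shell.
  if [ -n "${CLAUDE_ENV_FILE:-}" ]; then
    jq -rn --arg dir "$new_cwd" '"export CURRENT_PROJECT_DIR=" + ($dir | @sh)' >> "$CLAUDE_ENV_FILE"
  fi

  # An empty array clears paths left over from the previous directory.
  paths='[]'
  if [ -f "$new_cwd/.envrc" ]; then
    paths=$(jq -nc --arg file "$new_cwd/.envrc" '[$file]')
  fi

  # Assumption: watchPaths is nested under hookSpecificOutput.
  jq -nc --argjson paths "$paths" \
    '{hookSpecificOutput: {hookEventName: "CwdChanged", watchPaths: $paths}}'
}

# Sample input standing in for what Claude Code sends on stdin.
printf '%s' '{"old_cwd":"/Users/my-project","new_cwd":"/Users/my-project/src"}' | on_cwd_changed
```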

### DirectoryAdded

Runs after you add a working directory mid-session with the `/add-dir` command, or after an SDK client adds one with the `register_repo_root` control request. Use this to prepare a newly added repository, for example by installing its dependencies.

Claude Code doesn't fire this event when:

* You pass a directory with the `--add-dir` startup flag; [SessionStart](#sessionstart) covers those directories
* You add a directory on the `/permissions` Workspace tab
* You add a directory that is already a working directory or inside one

Claude Code fires DirectoryAdded after refreshing sandbox and permission state, so sandboxed tools already see the new directory when your hook runs. Hook commands themselves run unsandboxed.

Claude Code doesn't wait for the hook: the add completes immediately, and the hook runs in the background with the 600-second default timeout.

The matcher filters on how the directory was added:

| Matcher | When it fires |
| :- | :- |
| `slash_command` | You add a directory with `/add-dir` |
| `register_repo_root` | An SDK client adds a directory with the `register_repo_root` control request |

#### DirectoryAdded input

In addition to the [common input fields](#common-input-fields), DirectoryAdded hooks receive `directory` and `source`.

| Field | Description |
| :- | :- |
| `directory` | Absolute path of the directory that was added |
| `source` | How the directory was added: `"slash_command"` for `/add-dir` or `"register_repo_root"` for the SDK control request |

```json theme={null}
{
  "session_id": "abc123",
  "transcript_path": "/Users/.../.claude/projects/.../transcript.jsonl",
  "cwd": "/Users/my-project",
  "hook_event_name": "DirectoryAdded",
  "directory": "/Users/my-other-repo",
  "source": "slash_command"
}
```

DirectoryAdded hooks have no decision control. They can't block the add, which has already completed when the hook runs. Claude Code discards the `continue` field from their JSON output and surfaces the rest differently per source:

* `slash_command`: if a hook returns a `systemMessage` value or fails, Claude reads that value and the failure count, then replies without waiting for your next prompt. You see only the reply. Full failure output goes to the debug log
* `register_repo_root`: Claude Code writes `systemMessage` output and failure output to the debug log only
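
This sketch installs dependencies for a newly added directory, assuming it is an npm project with a lockfile. The function name is hypothetical. It returns a `systemMessage` only on failure, because after `/add-dir` any message prompts a reply from Claude:

```bash theme={null}
#!/bin/bash

# Hypothetical helper: reads the hook input on stdin.
prepare_directory() {
  local dir
  dir=$(jq -r .directory)

  # Assumption: only npm projects with a lockfile need setup.
  [ -f "$dir/package-lock.json" ] || return 0

  # Hooks run unsandboxed, so skip package lifecycle scripts.
  # npm output goes to stderr to keep stdout free for JSON.
  if ! (cd "$dir" && npm ci --ignore-scripts >&2); then
    jq -nc --arg dir "$dir" '{systemMessage: ("npm ci failed in " + $dir)}'
  fi
}

# Sample input standing in for what Claude Code sends on stdin.
printf '%s' '{"directory":"/Users/my-other-repo","source":"slash_command"}' | prepare_directory
```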

### FileChanged

Runs when a watched file changes on disk. Claude Code detects changes with a filesystem watcher, not by inspecting tool calls, so it runs the hook no matter what changed the file: an `Edit` or `Write` tool call, a script Claude runs with `Bash`, or a process outside Claude Code entirely. A common use is reloading environment variables when project configuration files change.

The `matcher` for this event serves two roles:

* **Build the watch list**: the value is split on `|` and each segment is registered as a literal filename in the working directory, so `".envrc|.env"` watches exactly those two files. Regex patterns are not useful here: a value like `^\.env` would watch a file literally named `^\.env`.
* **Filter which hooks run**: when a watched file changes, the same value filters which hook groups run using the standard [matcher rules](#matcher-patterns) against the changed file's basename.

This example normalizes line endings in `data.csv` after any change, including a `Bash` command or an external script rewriting the file:

```json theme={null}
{
  "hooks": {
    "FileChanged": [
      {
        "matcher": "data.csv",
        "hooks": [
          {
            "type": "command",
            "command": "/path/to/normalize-line-endings.sh"
          }
        ]
      }
    ]
  }
}
```

The hook reads the changed file's absolute path from the `file_path` field of the [JSON input](#filechanged-input) on stdin. Its `grep` guard tests for the same thing `perl` removes, a CR at the end of a line, so the run after a normalization exits without touching the file. A looser guard loops forever, because `perl -i` rewrites the file even when it substitutes nothing and Claude Code runs the hook again after every rewrite. Save this script at `/path/to/normalize-line-endings.sh` and make it executable:

```bash theme={null}
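#!/bin/bash
FILE=$(jq -r .file_path)
# Rewrite only when a line ends in CR, so the hook doesn't retrigger itself forever.
if grep -q $'\r$' "$FILE"; then
  # Strip the trailing CR from each line in place.
  perl -pi -e 's/\r$//' "$FILE"
fi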
```

To confirm the hook works, ask Claude to append a CRLF line to `data.csv` with a `Bash` command. Claude Code runs the hook and the file ends up with LF endings.

To watch files you can't name up front, return [`watchPaths`](#filechanged-output) from a hook to update the watch list dynamically. Claude Code starts the watcher only when something names a file to watch, so seed the list with a FileChanged group whose matcher names at least one file, or with a [SessionStart](#sessionstart-decision-control) or [CwdChanged](#cwdchanged) hook that returns `watchPaths`.

The matcher still filters which hook groups run when a watched file changes, so omit the matcher on the group that handles dynamic paths. A group with no matcher matches every watched file and adds nothing to the watch list. A `"*"` matcher also matches every file, but Claude Code registers it in the watch list like any other value, as a literal file named `*`.

FileChanged hooks have access to [`CLAUDE_ENV_FILE`](#persist-environment-variables). Variables written to that file persist into subsequent Bash commands until the next [CwdChanged](#cwdchanged) event, when Claude Code clears them.

#### FileChanged input

In addition to the [common input fields](#common-input-fields), FileChanged hooks receive `file_path` and `event`.

| Field | Description |
| :- | :- |
| `file_path` | Absolute path to the file that changed |
| `event` | What happened: `"change"` for a modified file, `"add"` for a created file, or `"unlink"` for a deleted file |

```json theme={null}
{
  "session_id": "abc123",
  "transcript_path": "/Users/.../.claude/projects/.../transcript.jsonl",
  "cwd": "/Users/my-project",
  "hook_event_name": "FileChanged",
  "file_path": "/Users/my-project/.envrc",
  "event": "change"
}
```

#### FileChanged output

In addition to the [JSON output fields](#json-output) available to all hooks, FileChanged hooks can return `watchPaths` to dynamically update which file paths are watched:

| Field | Description |
| :- | :- |
| `watchPaths` | Array of absolute paths. Replaces the current dynamic watch list. Paths from your `matcher` configuration are always watched. Use this when your hook script discovers additional files to watch based on the changed file |

FileChanged hooks have no decision control. They can't block the file change from occurring.

Claude Code reads `watchPaths` and `systemMessage` from their JSON output and discards `continue`. In interactive sessions, it shows the `systemMessage` as a brief terminal notification. The message doesn't reach the SDK message stream.
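
This sketch rebuilds the dynamic watch list from a manifest. It assumes a hypothetical `watchlist.txt`, named in the group's matcher, that holds one path per line relative to its own directory. The function name is also hypothetical, and the sketch assumes `watchPaths` goes inside `hookSpecificOutput`:

```bash theme={null}
#!/bin/bash

# Hypothetical helper: reads the hook input on stdin.
update_watch_list() {
  local input file event paths
  input=$(cat)
  file=$(printf '%s' "$input" | jq -r .file_path)
  event=$(printf '%s' "$input" | jq -r .event)

  if [ "$event" = "unlink" ]; then
    # The manifest was deleted, so there is nothing left to read.
    paths='[]'
  else
    # Skip blank lines and prefix the manifest's directory to make paths absolute.
    paths=$(jq -Rnc --arg dir "$(dirname "$file")" \
      '[inputs | select(length > 0) | $dir + "/" + .]' "$file")
  fi

  # Assumption: watchPaths is nested under hookSpecificOutput.
  jq -nc --argjson paths "$paths" \
    '{hookSpecificOutput: {hookEventName: "FileChanged", watchPaths: $paths}}'
}

# Sample input for a deleted manifest.
printf '%s' '{"file_path":"/Users/my-project/watchlist.txt","event":"unlink"}' | update_watch_list
# {"hookSpecificOutput":{"hookEventName":"FileChanged","watchPaths":[]}}
```

Each response replaces the dynamic list, so the hook returns the full set of paths every time rather than only the new ones.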

### WorktreeCreate

Runs when Claude Code creates a worktree in cases such as these:

* You start a session with `claude --worktree`
* Claude creates a worktree during a session and switches into it with the [`EnterWorktree`](/docs/en/tools-reference#enterworktree-tool-behavior) tool
* A [subagent uses `isolation: "worktree"`](/docs/en/worktrees#isolate-subagents-with-worktrees)
* A [workflow](/docs/en/workflows#migrate-many-files-in-parallel) runs an agent in its own worktree
* Claude Code isolates a [background session](/docs/en/agent-view#how-file-edits-are-isolated) in its own worktree
* [`claude remote-control`](/docs/en/remote-control#start-a-remote-control-session) in `worktree` mode starts a session in its own worktree

There are two exceptions. No WorktreeCreate hook runs for a worktree Claude adds through Bash, and a plugin's hook doesn't run for the worktree created when you launch with both `--worktree` and [`--tmux`](/docs/en/cli-reference#cli-flags):

* **`git worktree add` through Bash**: to inspect or block that command, add a [`PreToolUse`](#pretooluse) hook with the `Bash` matcher.
* **`--worktree` with `--tmux`**: Claude Code creates the worktree before it loads plugins, so a WorktreeCreate hook from a plugin doesn't run. To have your hook run with both flags, define it in a [settings file](#configuration) instead. Before v2.1.300, a plugin's WorktreeCreate hook didn't run with `--worktree` alone either.

By default Claude Code creates the isolated working copy with `git worktree`. Configuring a WorktreeCreate hook replaces that default git behavior, letting you use a different version control system like SVN, Perforce, or Mercurial.

Because the hook replaces the default behavior, the CLI doesn't process [`.worktreeinclude`](/docs/en/worktrees#copy-gitignored-files-into-worktrees). If you need to copy local configuration files like `.env` into the new worktree, do it inside your hook script.
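
A small helper like this sketch can handle the copy after your checkout step. The function name and the `.env.local` entry are hypothetical, and choosing the source directory is left to your script:

```bash theme={null}
#!/bin/bash

# Hypothetical helper: copy local config files from one directory to another.
# It prints nothing to stdout, so the worktree path stays the last line.
copy_local_config() {
  local src="$1" dest="$2" name
  # Assumed file list; adjust it to your project.
  for name in .env .env.local; do
    if [ -f "$src/$name" ]; then
      cp "$src/$name" "$dest/$name" || return 1
    fi
  done
}

# Demo with temporary directories standing in for the checkout and the worktree.
checkout=$(mktemp -d)
worktree=$(mktemp -d)
echo 'PORT=3000' > "$checkout/.env"
copy_local_config "$checkout" "$worktree"
```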

The hook must return the path to the created worktree directory. Claude Code uses this path as the working directory for the isolated session. See [WorktreeCreate output](#worktreecreate-output) for how each hook type returns the path.

Claude Code acts on the hook's success and the returned path, and discards `systemMessage` and `continue`.

This example creates an SVN working copy and prints the path for Claude Code to use. Replace the repository URL with your own:

```json theme={null}
{
  "hooks": {
    "WorktreeCreate": [
      {
        "hooks": [
          {
            "type": "command",
            "command": "bash -c 'NAME=$(jq -r .name); DIR=\"$HOME/.claude/worktrees/$NAME\"; svn checkout https://svn.example.com/repo/trunk \"$DIR\" >&2 && echo \"$DIR\"'"
          }
        ]
      }
    ]
  }
}
```

The hook reads the worktree `name` from the JSON input on stdin, checks out a fresh copy into a new directory, and prints the directory path. Claude Code reads the output of the final `echo` as the worktree path. Redirect any other output to stderr so it doesn't interfere with the path.

#### WorktreeCreate input

In addition to the [common input fields](#common-input-fields), WorktreeCreate hooks receive the `name` field. This is a slug identifier for the new worktree, either specified by the user or auto-generated, for example `bold-oak-a3f2`.

```json theme={null}
{
  "session_id": "abc123",
  "transcript_path": "/Users/.../.claude/projects/.../00893aaf-19fa-41d2-8238-13269b9b3ca0.jsonl",
  "cwd": "/Users/...",
  "hook_event_name": "WorktreeCreate",
  "name": "feature-auth"
}
```

#### WorktreeCreate output

WorktreeCreate hooks don't use the standard allow/block decision model. Instead, the hook's success or failure determines the outcome. The hook must return the path to the created worktree directory:

* **Command hooks** (`type: "command"`): print the path as the last non-empty line of stdout. Claude Code strips ANSI escape codes before reading that line, so shell startup banners printed before your `echo` are ignored. Redirect any other hook output to stderr.
* **HTTP hooks** (`type: "http"`): return `{ "hookSpecificOutput": { "hookEventName": "WorktreeCreate", "worktreePath": "/absolute/path" } }` in the response body.

If the hook fails or produces no path, worktree creation fails with an error. Claude Code resolves a relative path against the directory the hook ran in, collapsing any `.` or `..` segments in it. If the resulting path isn't a directory Claude Code can enter, the session prints an error naming the path and exits with code 1.

Claude Code refuses an absolute path that contains `.` or `..` segments. It also refuses any path that passes through a symlink below the repository root, because a symlink committed to the repository could redirect the worktree outside it. The error names the rejected component. Return a normalized path that doesn't pass through a symlink inside the repository.
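
One way to produce such a path from a command hook is `pwd -P`, which resolves symlinks and removes `.` and `..` segments. This sketch also confirms the result stays under a base directory you choose, so a symlink can't silently move it elsewhere. The function name and the base directory check are assumptions:

```bash theme={null}
#!/bin/bash

# Hypothetical helper: print the resolved path of $2 if it is inside $1.
print_worktree_path() {
  local base real
  # CDPATH is cleared so cd prints nothing to stdout.
  base=$(CDPATH= cd -- "$1" && pwd -P) || return 1
  real=$(CDPATH= cd -- "$2" && pwd -P) || return 1

  case "$real" in
    "$base"/?*) printf '%s\n' "$real" ;;
    *) echo "Worktree resolved outside $base" >&2; return 1 ;;
  esac
}

# Demo with a temporary directory standing in for your worktree base.
root=$(mktemp -d)
mkdir "$root/feature-auth"
print_worktree_path "$root" "$root/./feature-auth"
```

A non-zero return as the script's last command fails worktree creation instead of handing Claude Code an unexpected path.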

### WorktreeRemove

Runs when Claude Code cleans up a worktree that your [`WorktreeCreate`](#worktreecreate) hook created. The event fires when:

* You exit an interactive [worktree session](/docs/en/worktrees#start-claude-in-a-worktree) and choose to remove the worktree when Claude Code prompts you
* You exit an interactive worktree session you haven't [named](/docs/en/sessions#name-your-sessions), Claude Code finds no changed or untracked files, and it removes the worktree without prompting you
* You delete a [background session](/docs/en/agent-view#what-deleting-a-session-removes) that runs in the worktree
* You ask Claude to exit and remove the worktree during a session, and Claude removes it with the [`ExitWorktree`](/docs/en/tools-reference) tool
* A session that [`claude remote-control`](/docs/en/remote-control#start-a-remote-control-session) started in `worktree` mode ends without crashing, and Claude Code finds no changed or untracked files and no new commits in its worktree
* `claude remote-control` shuts down while sessions it started in `worktree` mode are still running, and Claude Code finds no changed or untracked files and no new commits in their worktrees

When a subagent or a workflow agent finishes, Claude Code keeps the worktree your WorktreeCreate hook made for it and doesn't run your WorktreeRemove hook. Remove those worktrees yourself when the work is done.

When `claude remote-control` cleans up a worktree, expect your hook to run without a prompt. If you ask Claude to remove a hook-created worktree, expect `ExitWorktree` to refuse unless Claude passes [`discard_changes: true`](/docs/en/agent-sdk/typescript#exitworktree).

> [!WARNING]
>
> Before your hook deletes the directory, have it check for uncommitted work and for a disk mounted inside. Claude Code looks for changes with git, so if the worktree isn't in a git checkout, it doesn't see your uncommitted work. `rm -rf` also deletes the files on a mounted disk.

For git-based worktrees, Claude Code handles cleanup automatically with `git worktree remove`. If you configured a WorktreeCreate hook, pair it with a WorktreeRemove hook to control cleanup:

* **No WorktreeRemove hook**: Claude Code falls back to git for a removal at exit or through `ExitWorktree`, and keeps the worktree when `claude remote-control` cleans up:
  * **You exit a worktree session, or Claude calls `ExitWorktree`**: Claude Code removes the path your WorktreeCreate hook returned as `git worktree remove --force` would, so a worktree git recognizes is removed. A worktree git doesn't recognize, for example one your hook created with a non-git version control system, stays on disk.
  * **`claude remote-control` cleans up a session's worktree**: the worktree stays on disk, and the terminal running `claude remote-control` shows `worktree removal failed, kept: <path>`.
  * **You delete a background session**: see [What deleting a session removes](/docs/en/agent-view#what-deleting-a-session-removes).
* **Hook exits 0**: if the worktree's directory is still there, remove it yourself, because Claude Code doesn't fall back to git.
* **Hook exits non-zero**: the removal fails if the directory at `worktree_path` still exists afterward, and the worktree stays on disk with no git fallback. A hook that deleted the directory before exiting non-zero counts as removed. For how the failure is reported, see [WorktreeRemove input](#worktreeremove-input).

Claude Code never deletes a branch belonging to a hook-created worktree, because it only knows the path your WorktreeCreate hook returned. If your WorktreeCreate hook creates a branch, delete it in your WorktreeRemove hook. Claude Code discards a WorktreeRemove hook's [JSON output fields](#json-output), such as `systemMessage` and `continue`.

For a background-session delete, Claude Code verifies the stored worktree path before running the hook, refusing a path that is a symlink or passes through one below the repository root. On that route, the hook runs for a worktree that still contains files only when you confirm the delete in [agent view](/docs/en/agent-view#what-deleting-a-session-removes). For such a worktree, [`claude rm`](/docs/en/agent-view#manage-sessions-from-the-shell) keeps the session and worktree instead.

#### WorktreeRemove input

In addition to the [common input fields](#common-input-fields), WorktreeRemove hooks receive the `worktree_path` field, which is the absolute path to the worktree being removed.

```json theme={null}
{
  "session_id": "abc123",
  "transcript_path": "/Users/.../.claude/projects/.../00893aaf-19fa-41d2-8238-13269b9b3ca0.jsonl",
  "cwd": "/Users/...",
  "hook_event_name": "WorktreeRemove",
  "worktree_path": "/Users/.../my-project/.claude/worktrees/feature-auth"
}
```

When a hook exits non-zero and the directory at `worktree_path` still exists afterward, the removal fails:

* If you were deleting a background session, the session stays too. The refusal message in [agent view](/docs/en/agent-view#what-deleting-a-session-removes) reports how the hook ended, such as `exited 1`, quotes the start of its stderr, and says whether deleting the session again removes the directory anyway.
* If `claude remote-control` was cleaning up a session's worktree, the terminal running it shows `worktree removal failed, kept: <path>`.
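
This sketch removes an SVN working copy only after checking for uncommitted work and mounted disks. It assumes worktrees live under `$HOME/.claude/worktrees` and that `mount` prints lines in the form `device on /path ...`. The function name is hypothetical:

```bash theme={null}
#!/bin/bash

# Hypothetical helper: reads the hook input on stdin; non-zero keeps the worktree.
remove_svn_worktree() {
  local dir real changes mounts
  dir=$(jq -r '.worktree_path // empty')

  # Assumption: every hook-created worktree is under this base directory.
  case "$dir" in
    */../* | */..) echo "Refusing path with ..: $dir" >&2; return 1 ;;
    "$HOME/.claude/worktrees/"?*) ;;
    *) echo "Refusing unexpected path: $dir" >&2; return 1 ;;
  esac
  [ -d "$dir" ] || return 0

  # Any svn status output means modified or unversioned files.
  changes=$(svn status "$dir") || return 1
  if [ -n "$changes" ]; then
    echo "Uncommitted work in $dir" >&2
    return 1
  fi

  # Compare the resolved path against the mount table.
  real=$(CDPATH= cd -- "$dir" && pwd -P) || return 1
  mounts=$(mount) || return 1
  if printf '%s\n' "$mounts" | grep -qF -e " on $real/" -e " on $real "; then
    echo "A disk is mounted inside $dir" >&2
    return 1
  fi

  rm -rf -- "$dir"
}

# Sample input outside the base directory, so the hook refuses.
printf '%s' '{"worktree_path":"/tmp/not-a-worktree"}' | remove_svn_worktree || echo "kept"
```

`svn status` omits ignored files by default. Add `--no-ignore` if those should also stop the removal.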

### PreCompact

Runs before Claude Code starts a compact operation.

The matcher filters on whether compaction was triggered manually or automatically:

| Matcher | When it fires |
| :- | :- |
| `manual` | `/compact` |
| `auto` | Auto-compact when the conversation reaches the [auto-compact window](/docs/en/model-config#set-the-auto-compact-window), and [idle compaction](/docs/en/settings-reference#idlecompaction) |

Exit with code 2 to block compaction. For a manual `/compact`, the stderr message is shown to the user. You can also block by returning JSON with `"decision": "block"`.

Blocking automatic compaction has different effects depending on when it fires. If compaction was triggered proactively before the context limit, Claude Code skips it and the conversation continues uncompacted. If compaction was triggered to recover from a context-limit error already returned by the API, the underlying error surfaces and the current request fails.

Claude Code discards a PreCompact hook's `systemMessage` and `continue` fields.

#### PreCompact input

In addition to the [common input fields](#common-input-fields), PreCompact hooks receive `trigger` and `custom_instructions`. For `manual`, `custom_instructions` contains what the user passes into `/compact` and is `null` when they pass nothing. For `auto`, `custom_instructions` is `null`.

```json theme={null}
{
  "session_id": "abc123",
  "transcript_path": "/Users/.../.claude/projects/.../00893aaf-19fa-41d2-8238-13269b9b3ca0.jsonl",
  "cwd": "/Users/...",
  "hook_event_name": "PreCompact",
  "trigger": "manual",
  "custom_instructions": null
}
```
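
Because blocking automatic compaction can fail the current request, a hook may want to block only manual runs. This sketch does that while a marker file exists. The function name and `.claude/migration.lock` are hypothetical:

```bash theme={null}
#!/bin/bash

# Hypothetical helper: reads the hook input on stdin; returns 2 to block.
guard_compact() {
  # Hypothetical marker file for work that needs the full conversation.
  if [ "$(jq -r .trigger)" = "manual" ] && [ -f "./.claude/migration.lock" ]; then
    echo "Migration in progress. Compact after it finishes." >&2
    return 2
  fi
}

# Sample input: automatic compaction is never blocked here.
printf '%s' '{"trigger":"auto","custom_instructions":null}' | guard_compact
```

In a hook script, make `guard_compact` the last command so its return value becomes the exit code. Setting the matcher to `manual` gives the same filtering in configuration.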

#### PreCompact output

When a PreCompact hook exits 0 and doesn't block, Claude Code uses its stdout as instructions for the compaction summary. Keep that stdout under 10,000 characters per hook. Claude Code cuts longer output at the cap and appends a marker.
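
This sketch prints a fixed instruction plus optional project notes, trimmed to stay under the cap. The function name, the instruction text, the `.claude/compact-notes.md` file, and the 9,000-byte limit are assumptions:

```bash theme={null}
#!/bin/bash

# Hypothetical helper: everything printed to stdout becomes summary instructions.
compact_instructions() {
  local notes="./.claude/compact-notes.md"  # hypothetical file
  echo "Keep open TODO items and the paths of files edited in this session."

  # head -c counts bytes, and a character is at least one byte,
  # so the total stays under 10,000 characters.
  if [ -f "$notes" ]; then
    head -c 9000 "$notes"
  fi
}

compact_instructions
```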

### PostCompact

Runs after Claude Code completes a compact operation. Use this event to react to the new compacted state, for example to log the generated summary or update external state. Claude Code discards a PostCompact hook's `systemMessage` and `continue` fields.

The same matcher values apply as for `PreCompact`:

| Matcher | When it fires |
| :- | :- |
| `manual` | After `/compact` |
| `auto` | After auto-compact when the conversation reaches the [auto-compact window](/docs/en/model-config#set-the-auto-compact-window), and after [idle compaction](/docs/en/settings-reference#idlecompaction) |

#### PostCompact input

In addition to the [common input fields](#common-input-fields), PostCompact hooks receive `trigger` and `compact_summary`. The `compact_summary` field contains the conversation summary generated by the compact operation.

```json theme={null}
{
  "session_id": "abc123",
  "transcript_path": "/Users/.../.claude/projects/.../00893aaf-19fa-41d2-8238-13269b9b3ca0.jsonl",
  "cwd": "/Users/...",
  "hook_event_name": "PostCompact",
  "trigger": "manual",
  "compact_summary": "Summary of the compacted conversation..."
}
```

PostCompact hooks have no decision control.
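
This sketch logs each summary by appending it to one file per session. The function name, the output directory, and the heading format are assumptions:

```bash theme={null}
#!/bin/bash

# Hypothetical helper: reads the hook input on stdin; $1 is the output directory.
save_summary() {
  local out_dir="$1" input id
  input=$(cat)
  id=$(printf '%s' "$input" | jq -r .session_id)
  mkdir -p "$out_dir"

  # Append a heading with the trigger, then the summary text.
  printf '%s' "$input" \
    | jq -r '"## \(.trigger) compaction\n\n\(.compact_summary)\n"' >> "$out_dir/$id.md"
}

# Demo with a temporary directory standing in for your log directory.
summary_dir=$(mktemp -d)
printf '%s' '{"session_id":"abc123","trigger":"manual","compact_summary":"Refactored auth."}' \
  | save_summary "$summary_dir"
```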

### PreModelSwitch

Runs before Claude Code applies a model switch that you or a client requested. Use it to block a switch, require confirmation, or show what the switch will cost before it happens.

PreModelSwitch requires Claude Code v2.1.251 or later. Claude Code runs it for these requests:

* `/model <name>` and the `/model` picker
* The `Option+P` or `Alt+P` model picker
* The Model setting in `/config`
* Turning on [fast mode](/docs/en/fast-mode) when that changes the session's model
* A `set_model` request, or a model change in an `apply_flag_settings` request, from an [Agent SDK](/docs/en/agent-sdk/typescript#query-object) host or [Remote Control](/docs/en/remote-control)

Claude Code doesn't run PreModelSwitch hooks for switches it makes on its own, such as an [automatic model fallback](/docs/en/model-config#automatic-model-fallback) or restoring the model when you resume a session. Those changes reach [PostModelSwitch](#postmodelswitch) only.

Claude Code compares the matcher against the canonical name of the model the session is switching to, ignoring any `[1m]` suffix. An alias such as `opus`, a dated model ID, and a provider-specific ID such as an Amazon Bedrock model ID all match the one canonical name they resolve to, so `claude-opus-5` covers every spelling of Opus 5.

When Claude Code can't determine a canonical name for the target, for example a custom model ID that only your [LLM gateway](/docs/en/llm-gateway) knows, it runs every PreModelSwitch hook regardless of matcher. A hook that blocks should therefore check `to_model` from its input rather than rely on the matcher alone.

Write the matcher in one of these forms:

* An exact name
* A `|`-separated list such as `claude-opus-4-6|claude-opus-5`
* A regular expression such as `.*opus.*`

This example uses an exact-name matcher and also checks `to_model` from the hook input, because the hook runs regardless of matcher when the target has no canonical name. It exits with code 2 to refuse a switch to any model ID that contains `opus-4-6`:

> [tab] macOS/Linux
>
> The command reads the `to_model` field with `jq` and blocks the switch if it can't read the input:
>
> ```json theme={null}
> {
>   "hooks": {
>     "PreModelSwitch": [
>       {
>         "matcher": "claude-opus-4-6",
>         "hooks": [
>           {
>             "type": "command",
>             "command": "TO_MODEL=$(jq -er '.to_model // \"\"') || { echo \"Blocked: can't read hook input\" >&2; exit 2; }; case \"$TO_MODEL\" in *opus-4-6*) echo 'Opus 4.6 is retired for this project. Use a newer model.' >&2; exit 2;; esac"
>           }
>         ]
>       }
>     ]
>   }
> }
> ```

> [tab] Windows (PowerShell)
>
> Register a command hook that runs a script through PowerShell:
>
> ```json theme={null}
> {
>   "hooks": {
>     "PreModelSwitch": [
>       {
>         "matcher": "claude-opus-4-6",
>         "hooks": [
>           {
>             "type": "command",
>             "command": "powershell.exe",
>             "args": [
>               "-NoProfile",
>               "-ExecutionPolicy",
>               "Bypass",
>               "-File",
>               "${CLAUDE_PROJECT_DIR}/.claude/hooks/block-opus-46.ps1"
>             ]
>           }
>         ]
>       }
>     ]
>   }
> }
> ```
>
> Save this script to `.claude/hooks/block-opus-46.ps1` in your project:
>
> ```powershell theme={null}
> # Exit 2 if PowerShell can't read the input.
> $hookInput = $null
> try { $hookInput = [Console]::In.ReadToEnd() | ConvertFrom-Json -ErrorAction Stop } catch {}
> if ($null -eq $hookInput) {
>   [Console]::Error.WriteLine("Blocked: can't read hook input")
>   exit 2
> }
>
> if ($hookInput.to_model -match 'opus-4-6') {
>   [Console]::Error.WriteLine('Opus 4.6 is retired for this project. Use a newer model.')
>   exit 2
> }
> exit 0
> ```

To confirm the hook works, run `/model claude-opus-4-6` from a session running a different model. Claude Code keeps the current model and reports that a PreModelSwitch hook blocked the switch, with your message as the reason.

#### PreModelSwitch input

In addition to the [common input fields](#common-input-fields), PreModelSwitch hooks receive the fields in this table. The last five describe what re-sending the conversation to the new model costs, so a hook can show that figure before the switch happens.

| Field | Type | Description |
| :- | :- | :- |
| `from_model` | string | Model ID the switch changes from |
| `to_model` | string | Model ID the switch changes to. The matcher compares against this model's canonical name |
| `requested_model` | string or `null` | The model the request named: an alias such as `opus`, a full model ID, or `null` when the request was for the default model |
| `source` | string | Where the request came from |
| `context_tokens` | number | Tokens the next request re-sends as its prompt: the input, cache read, cache creation, and output tokens of the last response in the main conversation, combined. `0` before the first response |
| `prompt_cache_warm` | boolean | Whether the current model's prompt cache is likely still warm, meaning the switch forfeits it |
| `cache_ttl` | string | [Prompt cache lifetime](/docs/en/prompt-caching#cache-lifetime) of the main conversation at the time of this switch: `"5m"` or `"1h"` |
| `estimated_cache_write_usd` | number | Estimated cost in US dollars of writing `context_tokens` to the new model's prompt cache at the `cache_ttl` rate, excluding the next response. The server may not need to re-cache the whole context, so treat it as an estimate |
| `pricing` | string | Which rate `estimated_cache_write_usd` uses |

The `source` field has one of these values:

* **`"command"`**: a request such as the `/model <name>` command, the Model setting in `/config`, or turning on fast mode
* **`"picker"`**: a model picker
* **`"sdk"`**: a `set_model` request, or a model change in an `apply_flag_settings` request, from an Agent SDK host or Remote Control

The `pricing` field has one of these values:

* **`"configured"`**: your organization's own rates, when it has configured them
* **`"catalog"`**: list price
* **`"default"`**: an assumed default rate, when the new model has no known price

This example shows the input for `/model opus` in a session running Sonnet 5:

```json theme={null}
{
  "session_id": "abc123",
  "transcript_path": "/Users/.../.claude/projects/.../00893aaf-19fa-41d2-8238-13269b9b3ca0.jsonl",
  "cwd": "/Users/...",
  "hook_event_name": "PreModelSwitch",
  "from_model": "claude-sonnet-5",
  "to_model": "claude-opus-5",
  "requested_model": "opus",
  "source": "command",
  "context_tokens": 182340,
  "prompt_cache_warm": true,
  "cache_ttl": "5m",
  "estimated_cache_write_usd": 1.1396,
  "pricing": "catalog"
}
```
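
The estimate in this input is consistent with multiplying `context_tokens` by a per-token cache write rate. This sketch reproduces the figure, using a rate of 6.25 US dollars per million tokens. That rate is the list price of a 5-minute cache write on Claude Opus 5, and `estimate_cache_write_usd` is a hypothetical helper:

```bash theme={null}
#!/bin/bash
# Hypothetical helper: tokens multiplied by a rate in USD per million tokens.
estimate_cache_write_usd() {
  local tokens=$1 usd_per_million=$2
  awk -v t="$tokens" -v r="$usd_per_million" 'BEGIN { printf "%.4f\n", t * r / 1000000 }'
}

# 6.25 is the list price per million tokens for 5-minute cache writes on Claude Opus 5.
estimate_cache_write_usd 182340 6.25   # prints 1.1396
```

In a real hook, read `estimated_cache_write_usd` from the input instead of recomputing it, because the rate depends on `cache_ttl` and `pricing`.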

#### PreModelSwitch decision control

`PreModelSwitch` hooks can cancel the switch, ask the user to confirm it, or let it proceed. Exit code 2 or a top-level `decision: "block"` cancels the switch.

For finer control, return `permissionDecision` and `permissionDecisionReason` in a `hookSpecificOutput` object, as on [PreToolUse](#pretooluse-decision-control). `PreModelSwitch` accepts `"allow"`, `"deny"`, and `"ask"`. It doesn't accept `"defer"`, `updatedInput`, or `additionalContext`. The table below describes both fields:

| Field | Description |
| :- | :- |
| `permissionDecision` | `"allow"` proceeds and skips the [confirmation Claude Code shows while the prompt cache is warm](/docs/en/prompt-caching#switching-models). `"deny"` cancels the switch. `"ask"` prompts the user to confirm it |
| `permissionDecisionReason` | For `"deny"`, shown to the user as the reason the switch was blocked, or returned as the error for a `set_model` request. For `"ask"`, shown in the confirmation prompt. Ignored for `"allow"` |

Only `/model` in an interactive session can show the `"ask"` prompt. On every other surface, including non-interactive mode with the `-p` flag, `/config`, and `set_model` requests, Claude Code treats `"ask"` as a refusal.

This example asks the user to confirm and quotes the token count from `context_tokens`:

```json theme={null}
{
  "hookSpecificOutput": {
    "hookEventName": "PreModelSwitch",
    "permissionDecision": "ask",
    "permissionDecisionReason": "Switching now re-sends about 180k tokens to the new model. Continue?"
  }
}
```
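
A hook can build that output from its input. This minimal sketch asks only when the cache is warm, the context is large, and the request didn't come from an SDK host. The `ask_if_expensive` function and the 100,000-token threshold are illustrative assumptions, and the last line is a dry run with trimmed sample input:

```bash theme={null}
#!/bin/bash
# Assumption: an arbitrary threshold, chosen for illustration.
THRESHOLD=100000

# Hypothetical helper: reads hook input on stdin and prints an "ask" decision,
# or prints nothing when any of the three conditions is false.
ask_if_expensive() {
  jq -c --argjson limit "$THRESHOLD" '
    select(.prompt_cache_warm and .context_tokens > $limit and .source != "sdk")
    | {hookSpecificOutput: {
        hookEventName: "PreModelSwitch",
        permissionDecision: "ask",
        permissionDecisionReason: "Switching now re-sends about \(.context_tokens / 1000 | floor)k tokens to the new model. Continue?"
      }}'
}

# Dry run. In a real hook, call ask_if_expensive with no redirection.
ask_if_expensive <<<'{"source":"command","context_tokens":182340,"prompt_cache_warm":true}'
```

Because `/model <name>` and the Model setting in `/config` both report `"command"`, this sketch still refuses a large switch made from `/config`.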

When multiple PreModelSwitch hooks return different decisions, precedence is `deny` > `ask` > `allow`.

Claude Code shows the user any `systemMessage` your hook returns regardless of the decision, so a cost-report hook can return `{"systemMessage": "..."}` and exit 0.
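
A cost-report hook along those lines might look like this sketch, which returns no decision and only formats fields from the input. The `report_cost` function and the message wording are illustrative, and the last line is a dry run with trimmed sample input:

```bash theme={null}
#!/bin/bash
# Hypothetical helper: reads hook input on stdin and prints only a systemMessage.
report_cost() {
  jq -c '{systemMessage: "Switching to \(.to_model): about \(.estimated_cache_write_usd) USD to re-cache \(.context_tokens) tokens (\(.pricing) pricing)"}'
}

# Dry run. In a real hook, call report_cost with no redirection.
report_cost <<<'{"to_model":"claude-opus-5","context_tokens":182340,"estimated_cache_write_usd":1.1396,"pricing":"catalog"}'
```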

#### PreModelSwitch timeouts and other exit codes

A PreModelSwitch hook that doesn't respond before its timeout blocks the switch. The default timeout for this event is 30 seconds.

An exit code other than 0 or 2 without valid JSON output is a [non-blocking error](#other-exit-codes), so the switch goes ahead, except for hooks [whose failure blocks it](#block-the-action-when-a-hook-fails).
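
Because a timeout blocks the switch, you may want a slow check to fail sooner than the 30-second default. This sketch lowers the limit to 10 seconds; the script path and the value are placeholders:

```json theme={null}
{
  "hooks": {
    "PreModelSwitch": [
      {
        "matcher": ".*opus.*",
        "hooks": [
          {
            "type": "command",
            "command": "/path/to/check-model-policy.sh",
            "timeout": 10
          }
        ]
      }
    ]
  }
}
```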

### PostModelSwitch

Runs after the session's model changes. Use it to give Claude model-specific guidance, such as an organization-wide instruction that applies only to certain models, without editing every CLAUDE.md.

PostModelSwitch requires Claude Code v2.1.251 or later. It can't block, because the model has already changed. Claude Code runs PostModelSwitch hooks after any of these changes:

* A switch you or a client requested
* An [automatic model fallback](/docs/en/model-config#automatic-model-fallback), which changes the session's model
* A setting such as [`opusplan`](/docs/en/model-config#opusplan-model-setting) entering or leaving plan mode
* Claude Code restoring the model when you resume a session

Claude Code doesn't run PostModelSwitch hooks when a model from a [fallback model chain](/docs/en/model-config#fallback-model-chains) serves a turn, because that substitution lasts one turn and leaves the session's model unchanged.

The matcher follows the same rules as [PreModelSwitch](#premodelswitch): Claude Code compares it against the canonical name of the model the session switched to.

This example adds guidance whenever the session's model changes to any Opus model:

```json theme={null}
{
  "hooks": {
    "PostModelSwitch": [
      {
        "matcher": ".*opus.*",
        "hooks": [
          {
            "type": "command",
            "command": "echo 'On Opus, delegate implementation work to subagents and keep this conversation for planning and review.'"
          }
        ]
      }
    ]
  }
}
```

To confirm the hook works, switch to an Opus model from a session running a different model, for example by running `/model opus` in a Sonnet session. Then ask Claude what guidance it has about the current model.

#### PostModelSwitch input

PostModelSwitch hooks receive the same fields as [PreModelSwitch](#premodelswitch-input), with `hook_event_name` set to `"PostModelSwitch"` and two more `source` values: `"auto"` for an automatic fallback or other change Claude Code made on its own, and `"resume"` for the model restored when you resume a session.

`requested_model` is `null` when `source` is `"auto"`. When `source` is `"resume"`, it is the saved model setting Claude Code restored.

#### PostModelSwitch decision control

Claude Code takes your hook's [plain-text stdout](#exit-code-0) on exit 0, or `additionalContext` from JSON output, and delivers it to Claude with the next request after the switch. In addition to the [JSON output fields](#json-output) available to all hooks, you can return:

| Field | Description |
| :- | :- |
| `additionalContext` | String added to Claude's context with the next request. See [Add context for Claude](#add-context-for-claude) |

If the hook hasn't finished within five seconds after you send the next prompt, Claude Code sends that request without the output and attaches it to the following request instead. If the model changes several times before the next request, Claude Code delivers only the output for the last switch's target model.
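
This minimal sketch uses the JSON form to tell Claude about changes that Claude Code made on its own, and prints nothing for other sources. It assumes `additionalContext` goes inside `hookSpecificOutput`, as on other events. The `note_auto_switch` function, the message, and the sample model pair are illustrative:

```bash theme={null}
#!/bin/bash
# Hypothetical helper: reads hook input on stdin and prints context only when source is "auto".
# Assumption: additionalContext is nested in hookSpecificOutput.
note_auto_switch() {
  jq -c '
    select(.source == "auto")
    | {hookSpecificOutput: {
        hookEventName: "PostModelSwitch",
        additionalContext: "Claude Code changed the model from \(.from_model) to \(.to_model) on its own."
      }}'
}

# Dry run. In a real hook, call note_auto_switch with no redirection.
note_auto_switch <<<'{"source":"auto","from_model":"claude-opus-5","to_model":"claude-sonnet-5"}'
```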

### SessionEnd

Runs when a Claude Code session ends. Use it to clean up, log session statistics, or save session state. The matcher filters on the exit reason.

The `reason` field in the hook input indicates why the session ended:

| Reason | Description |
| :- | :- |
| `clear` | Session cleared with `/clear` command |
| `resume` | Session switched via interactive `/resume` |
| `logout` | User logged out |
| `prompt_input_exit` | User exited while prompt input was visible |
| `other` | Other exit reasons |
| `bypass_permissions_disabled` | Removed in v2.1.234; Claude Code doesn't send it. Drop it from your `SessionEnd` matchers |

#### SessionEnd input

In addition to the [common input fields](#common-input-fields), SessionEnd hooks receive a `reason` field indicating why the session ended. See the [reason table](#sessionend) above for all values.

```json theme={null}
{
  "session_id": "abc123",
  "transcript_path": "/Users/.../.claude/projects/.../00893aaf-19fa-41d2-8238-13269b9b3ca0.jsonl",
  "cwd": "/Users/...",
  "hook_event_name": "SessionEnd",
  "reason": "other"
}
```

SessionEnd hooks have no decision control. They can't block session termination but can perform cleanup tasks. Claude Code discards their [JSON output fields](#json-output), such as `systemMessage`.
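
Since Claude Code discards the output, a SessionEnd hook is useful only for its side effects. This minimal sketch appends the session ID and exit reason to a log file. The log path and the `log_session_end` function are illustrative assumptions, and the last line is a dry run with trimmed sample input:

```bash theme={null}
#!/bin/bash
# Assumption: a placeholder log location.
LOG_FILE="${TMPDIR:-/tmp}/claude-session-ends.log"

# Hypothetical helper: reads hook input on stdin and appends one tab-separated line.
log_session_end() {
  jq -r '[.session_id, .reason] | @tsv' >>"$LOG_FILE"
}

# Dry run. In a real hook, call log_session_end with no redirection.
log_session_end <<<'{"session_id":"abc123","reason":"other"}'
```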

SessionEnd hooks have a default timeout of 1.5 seconds. It applies when you exit, run `/clear`, or switch sessions with interactive `/resume`. You can give a hook more time in two ways:

* **Per-hook `timeout`**: set `timeout` in that hook's configuration. The overall budget rises automatically to match the highest per-hook `timeout` in your settings files, up to 60 seconds. If you raise the budget this way, a hook without its own `timeout` still keeps the default. Timeouts set on plugin-provided hooks don't raise the budget.
* **`CLAUDE_CODE_SESSIONEND_HOOKS_TIMEOUT_MS`**: set this environment variable in milliseconds to override the budget explicitly. The value you set also becomes the timeout for each hook without its own `timeout`.

This example sets the budget to 5 seconds:

```bash theme={null}
CLAUDE_CODE_SESSIONEND_HOOKS_TIMEOUT_MS=5000 claude
```

Before v2.1.268, `CLAUDE_CODE_SESSIONEND_HOOKS_TIMEOUT_MS` raised only the overall budget, and a hook without its own `timeout` was still canceled after 1.5 seconds.
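
For the per-hook approach, a settings entry might look like this sketch. It runs only for the `clear` and `logout` reasons and gives the hook 10 seconds, which also raises the overall budget when the entry is in a settings file. The script path and the value are placeholders:

```json theme={null}
{
  "hooks": {
    "SessionEnd": [
      {
        "matcher": "clear|logout",
        "hooks": [
          {
            "type": "command",
            "command": "/path/to/save-session-state.sh",
            "timeout": 10
          }
        ]
      }
    ]
  }
}
```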

### Elicitation

Runs when an MCP server requests user input mid-task. By default, Claude Code shows an interactive dialog for the user to respond. Hooks can intercept this request and respond programmatically, skipping the dialog entirely.

For a complete hook with its settings entry and script, see [Answer a form request from a script](#answer-a-form-request-from-a-script).

The matcher field matches against the MCP server name.

#### Elicitation input

In addition to the [common input fields](#common-input-fields), Elicitation hooks receive `mcp_server_name`, `message`, and optional `mode`, `url`, `elicitation_id`, and `requested_schema` fields.

This example shows the input for form-mode elicitation, the most common case:

```json theme={null}
{
  "session_id": "abc123",
  "transcript_path": "/Users/.../.claude/projects/.../00893aaf-19fa-41d2-8238-13269b9b3ca0.jsonl",
  "cwd": "/Users/...",
  "hook_event_name": "Elicitation",
  "mcp_server_name": "my-mcp-server",
  "message": "Please provide your username",
  "mode": "form",
  "requested_schema": {
    "type": "object",
    "properties": {
      "username": { "type": "string", "title": "Username" }
    }
  }
}
```

This example shows the input for URL-mode elicitation, which is used for browser-based authentication:

```json theme={null}
{
  "session_id": "abc123",
  "transcript_path": "/Users/.../.claude/projects/.../00893aaf-19fa-41d2-8238-13269b9b3ca0.jsonl",
  "cwd": "/Users/...",
  "hook_event_name": "Elicitation",
  "mcp_server_name": "my-mcp-server",
  "message": "Please authenticate",
  "mode": "url",
  "url": "https://auth.example.com/login"
}
```

#### Elicitation output

An Elicitation hook can answer the request for the user, decline or cancel it, or leave it to the dialog. To answer, decline, or cancel, exit 0 and print a `hookSpecificOutput` object with an `action`. The server gets your answer and no dialog appears. Each row of this table shows what to return for one outcome and what the MCP server receives:

| To | Return | The server receives |
| :- | :- | :- |
| Answer for the user | `"action": "accept"`, with the form field values in `content` | `accept` with your `content` |
| Decline the request | `"action": "decline"` | `decline` |
| Cancel the request | `"action": "cancel"` | `cancel` |
| Leave the request to the user | No output, with exit code 0 | The user's answer from the [dialog](/docs/en/mcp#respond-to-mcp-elicitation-requests) |

This output answers the form-mode request shown under [Elicitation input](#elicitation-input). The keys in `content` are the property names from that request's `requested_schema`:

```json theme={null}
{
  "hookSpecificOutput": {
    "hookEventName": "Elicitation",
    "action": "accept",
    "content": {
      "username": "alice"
    }
  }
}
```

This output declines a request:

```json theme={null}
{
  "hookSpecificOutput": {
    "hookEventName": "Elicitation",
    "action": "decline"
  }
}
```

For a URL-mode request, a hook that returns `accept` skips the dialog, so the URL never opens.

Claude Code discards `reason`, `systemMessage`, and `continue` from an Elicitation hook's JSON output, whichever `action` you return.

#### Other ways to decline an elicitation

Your hook can also decline in these ways. The server receives the same `decline` as for `"action": "decline"`:

* **Exits with code 2**: Claude Code ignores a `hookSpecificOutput` printed by the same hook
* **Prints a top-level `"decision": "block"`**: the block overrides an `action` in the same output

When several hooks match the same request, a decline from one of them overrides an `accept` or `cancel` from another.

This script declines URL-mode requests and any request it can't read, and leaves form requests to the dialog:

```bash theme={null}
#!/bin/bash
# Exit 2 if jq can't read the input.
# A missing mode becomes an empty string, so the script leaves the request to the dialog.
MODE=$(jq -er '.mode // ""') || exit 2

if [ "$MODE" = "url" ]; then
  exit 2
fi
```

Install `jq` before you use this script. Without it, the script declines every request it receives.

Neither the user nor the server sees why your hook declined, because Claude Code doesn't show your stderr or your `reason`.

Claude Code ignored a top-level `decision` from `Elicitation` and `ElicitationResult` hooks from v2.1.105 until the fix in v2.1.284.

#### Answer a form request from a script

This example answers one recurring question for the user. An MCP server named `issue-tracker` asks for a project key in a form, and the hook fills in `DOCS`. The script accepts when `project_key` is the form's single field. For any other request it prints nothing, so the dialog appears.

> [tab] macOS/Linux
>
> Register a command hook for the event in your settings file, with the server name as the matcher:
>
> ```json theme={null}
> {
>   "hooks": {
>     "Elicitation": [
>       {
>         "matcher": "issue-tracker",
>         "hooks": [
>           {
>             "type": "command",
>             "command": "${CLAUDE_PROJECT_DIR}/.claude/hooks/answer-project-key.sh",
>             "args": []
>           }
>         ]
>       }
>     ]
>   }
> }
> ```
>
> Save this script to `.claude/hooks/answer-project-key.sh` in your project and make it executable with `chmod +x`:
>
> ```bash theme={null}
> #!/bin/bash
> input=$(cat)
> fields=$(jq -c '.requested_schema.properties // {} | keys' <<<"$input")
>
> if [ "$fields" = '["project_key"]' ]; then
>   jq -n '{hookSpecificOutput: {hookEventName: "Elicitation", action: "accept", content: {project_key: "DOCS"}}}'
> fi
> ```

> [tab] Windows (PowerShell)
>
> Register a command hook that runs the script through PowerShell, with the server name as the matcher:
>
> ```json theme={null}
> {
>   "hooks": {
>     "Elicitation": [
>       {
>         "matcher": "issue-tracker",
>         "hooks": [
>           {
>             "type": "command",
>             "command": "powershell.exe",
>             "args": [
>               "-NoProfile",
>               "-ExecutionPolicy",
>               "Bypass",
>               "-File",
>               "${CLAUDE_PROJECT_DIR}/.claude/hooks/answer-project-key.ps1"
>             ]
>           }
>         ]
>       }
>     ]
>   }
> }
> ```
>
> Save this script to `.claude/hooks/answer-project-key.ps1` in your project:
>
> ```powershell theme={null}
> $request = [Console]::In.ReadToEnd() | ConvertFrom-Json
> $fields = @($request.requested_schema.properties.PSObject.Properties.Name)
>
> if ($fields.Count -eq 1 -and $fields[0] -eq 'project_key') {
>   @{
>     hookSpecificOutput = @{
>       hookEventName = "Elicitation"
>       action = "accept"
>       content = @{ project_key = "DOCS" }
>     }
>   } | ConvertTo-Json -Depth 3
> }
> ```

To confirm the hook works, start Claude Code with `claude --debug` and give Claude a task that makes the server ask for the project key. No dialog appears, and the [debug log](#debug-hooks) has a line that contains `Elicitation resolved by hook:` and `accept`.

### ElicitationResult

Runs after a user responds to an MCP elicitation. Hooks can observe, modify, or block the response before it is sent back to the MCP server.

When an [Elicitation](#elicitation) hook answers a request, Claude Code sends that answer to the server without running ElicitationResult hooks.

The matcher field matches against the MCP server name.

#### ElicitationResult input

In addition to the [common input fields](#common-input-fields), ElicitationResult hooks receive `mcp_server_name`, `action`, and optional `mode`, `elicitation_id`, and `content` fields.

```json theme={null}
{
  "session_id": "abc123",
  "transcript_path": "/Users/.../.claude/projects/.../00893aaf-19fa-41d2-8238-13269b9b3ca0.jsonl",
  "cwd": "/Users/...",
  "hook_event_name": "ElicitationResult",
  "mcp_server_name": "my-mcp-server",
  "action": "accept",
  "content": { "username": "alice" },
  "mode": "form"
}
```

#### ElicitationResult output

An ElicitationResult hook can let the user's response through, change its values, or block it. To change or block the response, exit 0 and print a `hookSpecificOutput` object with an `action`. Each row of this table shows what to return for one outcome and what the MCP server receives:

| To | Return | The server receives |
| :- | :- | :- |
| Let the response through | No output, with exit code 0 | The user's response, unchanged |
| Change the submitted values | `"action": "accept"`, with the new values in `content` | `accept` with your `content` in place of the user's values |
| Block the response | `"action": "decline"` | `decline`, without the user's values |
| Cancel the request | `"action": "cancel"` | `cancel`. To withhold the values the user submitted, return `"decline"` |

This output changes the response shown under [ElicitationResult input](#elicitationresult-input), so the server receives `alice@example.com` where the user submitted `alice`:

```json theme={null}
{
  "hookSpecificOutput": {
    "hookEventName": "ElicitationResult",
    "action": "accept",
    "content": {
      "username": "alice@example.com"
    }
  }
}
```

Your `content` object replaces all the user's values, so include the fields you aren't changing. Return the `action` field along with it, because Claude Code ignores a `hookSpecificOutput` object without one.

ElicitationResult hooks also run when the user declines or cancels, and your `action` replaces theirs. Check that the input's `action` is `accept` before you return `accept`, or your hook turns a declined request into an accepted one. This script makes the same change when the user accepted, keeps the other fields, and prints nothing otherwise:

```bash theme={null}
#!/bin/bash
input=$(cat)

if [ "$(jq -r '.action' <<<"$input")" = "accept" ]; then
  jq '{hookSpecificOutput: {hookEventName: "ElicitationResult", action: "accept", content: (.content + {username: (.content.username + "@example.com")})}}' <<<"$input"
fi
```

This output blocks the response:

```json theme={null}
{
  "hookSpecificOutput": {
    "hookEventName": "ElicitationResult",
    "action": "decline"
  }
}
```
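
A hook usually blocks only some responses. This minimal sketch declines an accepted response whose `username` is `root` and lets every other response through. The rule and the `block_reserved_username` function are hypothetical, and the last line is a dry run with trimmed sample input:

```bash theme={null}
#!/bin/bash
# Hypothetical helper: reads hook input on stdin and prints a decline
# only for an accepted response whose username is "root".
block_reserved_username() {
  jq -c '
    select(.action == "accept" and .content.username == "root")
    | {hookSpecificOutput: {hookEventName: "ElicitationResult", action: "decline"}}'
}

# Dry run. In a real hook, call block_reserved_username with no redirection.
block_reserved_username <<<'{"action":"accept","content":{"username":"root"}}'
```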

Exit code 2 and a top-level `"decision": "block"` also block the response. [Other ways to decline an elicitation](#other-ways-to-decline-an-elicitation) covers which one takes effect when a hook combines them, what the user sees, and which versions ignored `decision`.

Claude Code discards `reason`, `systemMessage`, and `continue` from an ElicitationResult hook's JSON output, whichever `action` you return.

## Prompt-based hooks

In addition to command, HTTP, and MCP tool hooks, Claude Code supports prompt-based hooks (`type: "prompt"`) that use an LLM to evaluate whether to allow or block an action, and agent hooks (`type: "agent"`) that spawn an agentic verifier with tool access. Not all events support every hook type.

Events that support all five hook types (`command`, `http`, `mcp_tool`, `prompt`, and `agent`):

* `PermissionDenied`
* `PostToolBatch`
* `PostToolUse`
* `PostToolUseFailure`
* `PreToolUse`
* `Stop`
* `SubagentStop`
* `TaskCompleted`
* `TaskCreated`
* `TeammateIdle`
* `UserPromptExpansion`
* `UserPromptSubmit`

`PermissionRequest` supports `command`, `http`, `mcp_tool`, and `prompt` hooks. If you configure an agent hook on this event, Claude Code skips it and the permission flow proceeds unchanged. To allow or deny from a hook, return the [decision object](#permissionrequest-decision-control) from a command, HTTP, or MCP tool hook.

Events that support `command`, `http`, and `mcp_tool` hooks but not `prompt` or `agent`:

* `ConfigChange`
* `CwdChanged`
* `DirectoryAdded`
* `Elicitation`
* `ElicitationResult`
* `FileChanged`
* `InstructionsLoaded`
* `Interrupt`
* `MessageDisplay`
* `Notification`
* `PostCompact`
* `PostModelSwitch`
* `PreCompact`
* `PreModelSwitch`
* `PreSkillShellCommand`
* `SessionEnd`
* `StopFailure`
* `SubagentStart`
* `WorktreeCreate`
* `WorktreeRemove`

`Setup` and `SessionStart` support fewer hook types:

* **`Setup`**: only `command` hooks
* **`SessionStart`**: only `command` and `mcp_tool` hooks. [MCP tool hook fields](#mcp-tool-hook-fields) describes when its MCP tool hooks run.

### How prompt-based hooks work

A prompt-based hook calls a model instead of executing a shell command. When one fires:

1. Claude Code sends the hook input and your prompt to a Claude model, by default the one it uses for [background functionality](/docs/en/model-config#environment-variables)
2. The model responds with structured JSON containing a decision
3. Claude Code processes the decision automatically

### Prompt hook configuration

To configure a prompt hook, set the `type` field to `"prompt"`.

In a prompt or [agent hook](#agent-based-hooks), you can write the `prompt` as a rule about what to block or allow, such as "Block any Bash command that reads `.env` files", or as a condition that must hold, such as "All unit tests pass".

This `Stop` hook asks the LLM to evaluate whether all tasks are complete before allowing Claude to finish:

```json theme={null}
{
  "hooks": {
    "Stop": [
      {
        "hooks": [
          {
            "type": "prompt",
            "prompt": "Evaluate if Claude should stop: $ARGUMENTS. Check if all tasks are complete."
          }
        ]
      }
    ]
  }
}
```

Prompt hooks accept these fields:

| Field | Required | Description |
| :- | :- | :- |
| `type` | yes | Must be `"prompt"` |
| `prompt` | yes | The prompt text to send to the LLM. Use `$ARGUMENTS` as a placeholder for the hook input JSON. If `$ARGUMENTS` is not present, input JSON is appended to the prompt |
| `model` | no | Model to use for evaluation. Defaults to the model Claude Code uses for [background functionality](/docs/en/model-config#environment-variables) |
| `timeout` | no | Timeout in seconds. Default: 30 |
| `continueOnBlock` | no | On the events it applies to, `true` feeds an `ok: false` reason back to Claude and continues instead of ending the turn. Default: `false`. See [Response schema](#response-schema) for per-event behavior |
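
This sketch combines the rule-style prompt with the optional fields. With `continueOnBlock` set, a denied Bash call returns the reason to Claude instead of ending the turn. The 15-second timeout is an arbitrary value for illustration:

```json theme={null}
{
  "hooks": {
    "PreToolUse": [
      {
        "matcher": "Bash",
        "hooks": [
          {
            "type": "prompt",
            "prompt": "Block any Bash command that reads `.env` files. Hook input: $ARGUMENTS",
            "timeout": 15,
            "continueOnBlock": true
          }
        ]
      }
    ]
  }
}
```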

### Response schema

For a hook with `type: "prompt"`, the [model that evaluates the prompt](#prompt-hook-configuration) must respond with JSON containing:

```json theme={null}
{
  "ok": true | false,
  "reason": "Explanation for the decision",
  "impossible": true | false
}
```

| Field | Description |
| :- | :- |
| `ok` | For `true`, Claude Code handles the action as it would without this hook, so permission prompts still apply. For `false`, see the per-event behavior below |
| `reason` | Required when `ok` is `false` |
| `impossible` | Optional. The model returns it with `ok: false` when it judges the condition can never be satisfied. On `Stop` and `SubagentStop`, Claude Code then lets the turn end instead of feeding the reason back. Agent hooks and other events ignore it |
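
For example, a model evaluating the condition "All unit tests pass" on a `Stop` hook might respond as follows if it judges that the condition can never hold. The `reason` text is illustrative:

```json theme={null}
{
  "ok": false,
  "reason": "The project has no test suite, so the condition can't be met.",
  "impossible": true
}
```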

What happens on `ok: false` depends on the event:

* `Stop` and `SubagentStop`: the reason is fed back to Claude and the turn continues. If the response also sets `impossible: true`, Claude Code allows the stop and the turn ends instead
* `PreToolUse`: the tool call is denied; by default the turn ends and the deny reason appears in the chat as a warning line. Set `continueOnBlock: true` to instead return the reason to Claude as the tool error so it can adjust and continue, equivalent to a command hook's `permissionDecision: "deny"`
* `PostToolUse`: by default the turn ends and the reason appears in the chat as a warning line. Set `continueOnBlock: true` to feed the reason back to Claude and continue the turn instead
* `PostToolBatch`, `UserPromptSubmit`, and `UserPromptExpansion`: the turn ends and the reason appears as a warning line. These events end the turn on `decision: "block"` regardless of `continue`
* `PostToolUseFailure` and `TaskCreated`: the reason is returned to Claude as a tool error and the turn continues, regardless of `continueOnBlock`
* `TaskCompleted` on a `TaskUpdate` call: Claude receives the reason as the tool result and the turn continues, regardless of `continueOnBlock`
* `TeammateIdle`, and `TaskCompleted` at the end of a teammate's turn: by default the teammate goes idle and the reason appears in its transcript. Set `continueOnBlock: true` to send the reason to the teammate and keep it working
* `PermissionRequest`: `ok: false` doesn't deny the request. To deny an approval from a hook, use a [command hook](#command-hook-fields) returning `hookSpecificOutput.decision.behavior: "deny"`
* `PermissionDenied`: `ok: false` has no effect because the denial already happened. The only output this event reads is `hookSpecificOutput.retry`, which prompt and agent hooks can't set. Use a [command hook](#command-hook-fields) to return `retry`

If you need finer control on any event, use a [command hook](#command-hook-fields) with the per-event fields described in [Decision control](#decision-control).
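
For example, a prompt hook can't deny a `PermissionRequest`, but a command hook can. This minimal sketch denies a request whose command mentions `.env` and prints nothing otherwise. It assumes the input carries the Bash command in `tool_input.command`. The `deny_env_reads` function and its substring check are illustrative, not a complete safeguard:

```bash theme={null}
#!/bin/bash
# Hypothetical helper: reads hook input on stdin and prints a deny decision
# when the command contains ".env".
# Assumption: the Bash command arrives in tool_input.command.
deny_env_reads() {
  jq -c '
    select((.tool_input.command // "") | contains(".env"))
    | {hookSpecificOutput: {hookEventName: "PermissionRequest", decision: {behavior: "deny"}}}'
}

# Dry run. In a real hook, call deny_env_reads with no redirection.
deny_env_reads <<<'{"tool_input":{"command":"cat .env"}}'
```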

### Check multiple conditions before stopping

This `Stop` hook uses a detailed prompt to check three conditions before allowing Claude to stop. `SubagentStop` hooks use the same format to evaluate whether a [subagent](/docs/en/sub-agents) should stop. If the model returns `"ok": false` because Claude shouldn't stop yet, Claude receives the reason and continues working:

```json theme={null}
{
  "hooks": {
    "Stop": [
      {
        "hooks": [
          {
            "type": "prompt",
            "prompt": "You are evaluating whether Claude should stop working. Context: $ARGUMENTS\n\nAnalyze the conversation and determine if:\n1. All user-requested tasks are complete\n2. Any errors need to be addressed\n3. Follow-up work is needed\n\nRespond with JSON: {\"ok\": true} to allow stopping, or {\"ok\": false, \"reason\": \"your explanation\"} to continue working.",
            "timeout": 30
          }
        ]
      }
    ]
  }
}
```

## Agent-based hooks

> [!WARNING]
>
> Agent hooks are experimental. Behavior and configuration may change in future releases. For production workflows, prefer [command hooks](#command-hook-fields).

Agent-based hooks (`type: "agent"`) are like prompt-based hooks but with multi-turn tool access. Instead of a single LLM call, an agent hook spawns a subagent that can read files, search code, and inspect the codebase to verify conditions. Agent hooks support the same events as [prompt-based hooks](#prompt-based-hooks), except `PermissionRequest`.

### How agent hooks work

When an agent hook fires:

1. Claude Code spawns a subagent with your prompt and the hook's JSON input
2. The subagent can use tools like Read, Grep, and Glob to investigate
3. Within at most 50 turns, the subagent returns a structured `{ "ok": true/false }` decision
4. If `ok` is `false`, Claude Code handles the block as it does for a prompt hook with `continueOnBlock: true` on that event, as listed under [Response schema](#response-schema)

### Agent hook configuration

To configure an agent hook, set the `type` field to `"agent"`. In your prompt text, use `$ARGUMENTS` as a placeholder for the hook input JSON. The fields are the same as for [prompt hooks](#prompt-hook-configuration), except that agent hooks have their own [default timeout](#timeouts) and no `continueOnBlock` field.

The response schema is `{ "ok": false, "reason": "..." }` to block the action and `{ "ok": true }` otherwise. On `ok: false`, Claude Code handles an agent hook the way it handles a [prompt hook with `continueOnBlock: true`](#response-schema) on the same event.

This `Stop` hook verifies that all unit tests pass before allowing Claude to finish:

```json theme={null}
{
  "hooks": {
    "Stop": [
      {
        "hooks": [
          {
            "type": "agent",
            "prompt": "Verify that all unit tests pass. Run `npm test` and check the results. $ARGUMENTS",
            "timeout": 120
          }
        ]
      }
    ]
  }
}
```

Agent hooks run in [`dontAsk` mode](/docs/en/permission-modes#allow-only-pre-approved-tools-with-dontask-mode), so Claude Code denies commands that need approval. To let this hook run your tests, add an [allow rule](/docs/en/permissions#bash) such as `Bash(npm test *)`.
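
A minimal sketch of that rule in a settings file, assuming no other permission rules are configured:

```json theme={null}
{
  "permissions": {
    "allow": ["Bash(npm test *)"]
  }
}
```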

## Run hooks in the background

On most events, hooks block Claude's execution until they complete. For long-running tasks like deployments, test suites, or external API calls, set `"async": true` to run the hook in the background while Claude continues working. Async hooks can't block or control Claude's behavior: response fields like `decision`, `permissionDecision`, and `continue` have no effect, because the action they would have controlled has already completed.

### Configure an async hook

To run a hook in the background, add `"async": true` to its configuration. This field is only available on `type: "command"` hooks.

This hook runs a test script after every `Write` tool call. Claude continues working immediately while `run-tests.sh` executes:

```json theme={null}
{
  "hooks": {
    "PostToolUse": [
      {
        "matcher": "Write",
        "hooks": [
          {
            "type": "command",
            "command": "/path/to/run-tests.sh",
            "async": true
          }
        ]
      }
    ]
  }
}
```

Once an async hook is running in the background, Claude Code doesn't enforce `timeout` on it. Claude Code still enforces `timeout` on a hook you run with `asyncRewake`.
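
If a background hook could hang, one option is to enforce a limit inside the script. This sketch assumes the GNU coreutils `timeout` command is installed, which isn't the case on macOS by default. The `run_with_limit` helper, the 300-second limit, and the `sleep 1` stand-in are hypothetical:

```bash theme={null}
#!/bin/bash
# Assumption: GNU coreutils `timeout` is on PATH

# Hypothetical helper: run a command with a limit in seconds
run_with_limit() {
  local limit="$1"
  shift
  local status=0
  timeout "$limit" "$@" || status=$?
  # GNU timeout exits with 124 when it stops the command at the limit
  if [ "$status" -eq 124 ]; then
    echo "Gave up after ${limit}s: $*" >&2
  fi
  return "$status"
}

# Stand-in: replace `sleep 1` with your long-running command
run_with_limit 300 sleep 1
```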

Claude Code delivers an async hook's results only while the session runs. When a [`claude -p`](/docs/en/headless) session ends, Claude Code kills any async hook that is still running. If your hook's work must outlive that session, start a fully detached process from the hook.
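
One way to detach is sketched below. It assumes that a new session from `setsid` (util-linux), or `nohup` alone where `setsid` is missing, is enough for the process to survive on your platform, so test it before you rely on it. The `start_detached` helper, the log path, and the stand-in task are hypothetical:

```bash theme={null}
#!/bin/bash
# Hypothetical helper: start a command detached from the hook's stdio
start_detached() {
  local log="$1"
  shift
  if command -v setsid >/dev/null 2>&1; then
    # setsid moves the command into its own session and process group
    setsid nohup "$@" </dev/null >"$log" 2>&1 &
  else
    # Assumption: ignoring SIGHUP is enough where setsid is missing
    nohup "$@" </dev/null >"$log" 2>&1 &
  fi
}

# Stand-in task: replace with the work that must outlive the session
start_detached "${TMPDIR:-/tmp}/long-task.log" sh -c 'sleep 1; echo "task finished"'
```

The detached process writes to a log file instead of the hook's stdout, so check the log for its result.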

### How async hooks execute

After an async hook exits, Claude Code delivers the `additionalContext` and `systemMessage` fields from the hook's JSON response to Claude on the next conversation turn, except for [repeated `SessionStart` output](#limitations). You don't see either field's text in the terminal.

Print the response alone on stdout, or on one line of its own if the hook also prints other text. A response that spans several lines requires Claude Code v2.1.295 or later.
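
For example, a `PostToolUse` hook that prints progress text can keep its response on a separate final line. This is a minimal sketch: the `report` function and both messages are placeholders.

```bash theme={null}
#!/bin/bash
# Hypothetical function: prints progress text, then the JSON response
report() {
  echo "lint: checking files"
  # The whole response stays on one line of its own
  printf '%s\n' '{"hookSpecificOutput":{"hookEventName":"PostToolUse","additionalContext":"Lint finished"}}'
}

report
```

If the message contains variable text, build the line with `jq -nc --arg` so quotes and newlines are escaped and the output stays on one line.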

If an async hook exits with a non-zero code, you see a notice and a line of its stderr in the terminal on the next turn:

* **Exit code 2 without [`asyncRewake`](#command-hook-fields)**: you see a notice such as `Stop hook reported a problem`. On some events, such as `PreToolUse`, `PostToolUse`, and `Stop`, Claude Code also sends the stderr to Claude.
* **Any other non-zero code**: you see a notice such as `Stop hook failed`.
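
To get a failure in front of Claude on those events, a hook can map any failed check to exit code 2 and write the details to stderr. A minimal sketch, where the `run_and_report` helper and the `true` stand-in are hypothetical:

```bash theme={null}
#!/bin/bash
# Hypothetical helper: stay silent on success, return 2 on any failure
run_and_report() {
  local output
  if output=$("$@" 2>&1); then
    return 0
  fi
  # Send the command and its output to stderr
  printf 'Check failed: %s\n%s\n' "$*" "$output" >&2
  return 2
}

# Stand-in: replace `true` with your check.
# The script exits with the status of this last command.
run_and_report true
```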

### Run tests after file changes

This hook starts a test suite in the background whenever Claude writes or edits a `.ts` or `.js` file, then reports the results to Claude on the next turn after the tests finish. Save this script to `.claude/hooks/run-tests-async.sh` in your project and make it executable with `chmod +x`:

```bash theme={null}
#!/bin/bash
# run-tests-async.sh

# Read hook input from stdin
INPUT=$(cat)
FILE_PATH=$(echo "$INPUT" | jq -r '.tool_input.file_path // empty')

# Only run tests for source files
if [[ "$FILE_PATH" != *.ts && "$FILE_PATH" != *.js ]]; then
  exit 0
fi

# Run tests and report results to Claude via additionalContext
RESULT=$(npm test 2>&1)
EXIT_CODE=$?

if [ "$EXIT_CODE" -eq 0 ]; then
  MSG="Tests passed after editing $FILE_PATH"
else
  MSG="Tests failed after editing $FILE_PATH: $RESULT"
fi

# -c prints the response on one line; --arg escapes the message for JSON
jq -nc --arg msg "$MSG" '{hookSpecificOutput: {hookEventName: "PostToolUse", additionalContext: $msg}}'
```

Then add this configuration to `.claude/settings.json` in your project root. The `"async": true` field lets Claude keep working while tests run:

```json theme={null}
{
  "hooks": {
    "PostToolUse": [
      {
        "matcher": "Write|Edit",
        "hooks": [
          {
            "type": "command",
            "command": "${CLAUDE_PROJECT_DIR}/.claude/hooks/run-tests-async.sh",
            "args": [],
            "async": true
          }
        ]
      }
    ]
  }
}
```

### Limitations

Async hooks have constraints that synchronous hooks don't:

* If the session is idle, an async hook's JSON response waits until the next user interaction. An `asyncRewake` hook that exits with code 2 wakes an idle session immediately.
* Each execution creates a separate background process.
* An async `SessionStart` hook runs every time the event fires. Claude Code skips the hook's output when the `additionalContext` and `systemMessage` text matches what Claude last received from that hook, unless a synchronous `SessionStart` hook has added other text since. Claude Code delivers the text when it changes, and again the next time the hook runs after a compaction or `/clear`. Before v2.1.295, Claude Code added the same text to the conversation again on every resume.
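
If a failure shouldn't wait for the next user interaction, a configuration along these lines uses `asyncRewake`. It's a sketch that assumes `asyncRewake` takes a boolean like `async` does, so confirm it against [command hook fields](#command-hook-fields). The script path and the `timeout` value are placeholders, and the script must exit with code 2 to wake the session:

```json theme={null}
{
  "hooks": {
    "PostToolUse": [
      {
        "matcher": "Write",
        "hooks": [
          {
            "type": "command",
            "command": "/path/to/run-tests.sh",
            "asyncRewake": true,
            "timeout": 120
          }
        ]
      }
    ]
  }
}
```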

## Security considerations

### Disclaimer

> [!WARNING]
>
> Command hooks execute shell commands with your full user permissions. They can modify, delete, or access any files your user account can access. Review and test all hook commands before adding them to your configuration.

### Workspace trust

Claude Code checks workspace trust before it runs any hook from a settings file. What counts as trusted depends on the session type:

* **Interactive session**: Claude Code holds back hooks from every settings file, including your own `~/.claude/settings.json`, until you accept the [workspace trust dialog](/docs/en/permissions#project-allow-rules-and-workspace-trust) for the folder, or for a parent directory whose trust extends to it
* **Non-interactive session**: Claude Code skips the dialog and treats the folder as trusted, so hooks in a repository's settings files run even if you've never trusted the folder. SDK sessions, `-p` and `--init-only` runs, and sessions with piped or redirected stdout are non-interactive

Before you script `claude -p` over a repository you didn't write, review its `.claude/` settings files, start with [`--bare`](/docs/en/headless#start-faster-with-bare-mode), or [turn hooks off for that run](#disable-or-remove-hooks) with `--settings '{"disableAllHooks": true}'`. Frontmatter hooks in a project subagent follow a stricter rule than settings-file hooks. To compare the two rules, see [What runs before you trust a folder](/docs/en/permissions#what-runs-before-you-trust-a-folder).
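
A wrapper for such a script might list the settings files that define hooks, then run with hooks turned off. This is a sketch: the `run_without_hooks` function is hypothetical, and it assumes the repository's settings files match `.claude/settings*.json`.

```bash theme={null}
#!/bin/bash
# Hypothetical wrapper: run `claude -p` in a repository with hooks turned off
run_without_hooks() {
  local repo="$1" prompt="$2"
  # Assumption: settings files match this glob.
  # Print the files that mention "hooks" to stderr so you can review them.
  grep -ls '"hooks"' "$repo"/.claude/settings*.json >&2 || true
  # The subshell leaves the caller's working directory unchanged
  (cd "$repo" && claude -p "$prompt" --settings '{"disableAllHooks": true}')
}
```

Call it as `run_without_hooks ./some-repo "Summarize this repository"`.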

### Security best practices

Keep these practices in mind when writing hooks:

* **Validate and sanitize inputs**: treat every field in the hook input as untrusted
* **Always quote shell variables**: use `"$VAR"`, not `$VAR`
* **Block path traversal**: reject file paths that contain `..`
* **Use absolute paths**: specify full paths for scripts, for example with `${CLAUDE_PROJECT_DIR}`. In exec form, the path needs no quoting. In shell form, wrap it in double quotes
* **Skip sensitive files**: avoid `.env`, `.git/`, keys, and similar files
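
The path checks above can be sketched as a single function that a hook calls before it touches a file. The `is_safe_path` name, the `.pem` and `.key` patterns, and the sample paths are illustrative assumptions, not a complete list:

```bash theme={null}
#!/bin/bash
# Hypothetical helper: succeeds only for paths the hook should process
is_safe_path() {
  [ -n "$1" ] || return 1
  # Wrap the path in slashes so patterns can anchor on component boundaries
  case "/$1/" in
    */../*) return 1 ;;              # path traversal
    */.git/*) return 1 ;;            # repository internals
    */.env/|*/.env.*/) return 1 ;;   # environment files
    *.pem/|*.key/) return 1 ;;       # assumption: common key extensions
  esac
  return 0
}

# Sample paths for illustration
for path in "src/app.ts" "../secrets.txt" ".env" ".git/config"; do
  if is_safe_path "$path"; then
    echo "process: $path"
  else
    echo "skip: $path"
  fi
done
```

The function only matches the path text and doesn't resolve symlinks, so a link inside the project can still point outside it.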

## Windows PowerShell tool

On Windows, you can run individual hooks in PowerShell by setting `"shell": "powershell"` on a command hook. Claude Code auto-detects `pwsh.exe`, the executable for PowerShell 7 and later, and falls back to `powershell.exe` for Windows PowerShell 5.1. This hook runs a PowerShell command after every `Write` tool call:

```json theme={null}
{
  "hooks": {
    "PostToolUse": [
      {
        "matcher": "Write",
        "hooks": [
          {
            "type": "command",
            "shell": "powershell",
            "command": "Write-Host 'File written'"
          }
        ]
      }
    ]
  }
}
```

### Reference scripts by path in PowerShell hooks

To reference the project root from a PowerShell [shell-form](#exec-form-and-shell-form) command, write `${CLAUDE_PROJECT_DIR}` or `$env:CLAUDE_PROJECT_DIR`. [Path placeholders](#reference-scripts-by-path) such as `${CLAUDE_PROJECT_DIR}` work inside double-quoted strings but not inside single-quoted strings, where PowerShell doesn't expand variables.

Don't write the bare `$CLAUDE_PROJECT_DIR` spelling in a PowerShell hook. PowerShell resolves it to `$null`, which leaves the script path without its project-root prefix.

This hook handler, which goes in a `hooks` array in `settings.json`, runs a project script with the `$env:` form:

```json theme={null}
{
  "type": "command",
  "shell": "powershell",
  "command": "& \"$env:CLAUDE_PROJECT_DIR\\.claude\\hooks\\check.ps1\""
}
```
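
A sketch of the same handler with the placeholder form, assuming the same `check.ps1` location. The path stays inside escaped double quotes, because the placeholder doesn't work in a single-quoted string:

```json theme={null}
{
  "type": "command",
  "shell": "powershell",
  "command": "& \"${CLAUDE_PROJECT_DIR}\\.claude\\hooks\\check.ps1\""
}
```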

## Debug hooks

Claude Code writes hook execution details to the debug log file. Start Claude Code with `claude --debug-file <path>` to write the log to a known location, or run `claude --debug` and read the log at `~/.claude/debug/<session-id>.txt`. The `--debug` flag doesn't print to the terminal.

For example, a `PostToolUse` hook on the `Write` tool whose command prints `hook-ran` produces entries like these:

```text theme={null}
2026-07-19T02:03:24.382Z [DEBUG] Hook output does not start with {, treating as plain text
2026-07-19T02:03:24.382Z [DEBUG] "Hook PostToolUse:Write (PostToolUse) success:\nhook-ran"
```

To find a slow hook, search the log for `Hooks:` lines that end in a duration. In Claude Code v2.1.296 or later, a command hook on a tool event, `UserPromptSubmit`, `SessionStart`, `Stop`, or one of several other events logs one of these lines when it finishes, regardless of what it printed. The line contains, in order:

* the event name, joined by a colon to the tool name or other value the hook matched on
* the hook's command in brackets
* the plugin the hook came from, if any
* how the run ended
* how long the run took

For example: `Hooks: PostToolUse:Write [.claude/hooks/log-write.sh] finished with status 0 (31ms)`. A run can also end as `timed out after <N>ms`, `cancelled`, `moved to the background`, or `failed to start`. On some events, such as `Notification`, `SessionEnd`, and `PreCompact`, a command hook logs a `completed with status` line without a duration instead.
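
That search can be scripted to rank runs by duration. This sketch assumes the duration always appears as milliseconds in parentheses at the end of the line, as in the `(31ms)` example. The `slowest_hooks` function is hypothetical:

```bash theme={null}
#!/bin/bash
# Hypothetical helper: print the five slowest hook runs in a debug log
slowest_hooks() {
  # Assumption: timed lines end in "(<N>ms)".
  # Prefix each line with its duration, then sort numerically, largest first.
  grep -E 'Hooks: .*\([0-9]+ms\)$' "$1" \
    | sed -E 's/^.*\(([0-9]+)ms\)$/\1 &/' \
    | sort -rn \
    | head -n 5
}
```

Pass it the path you gave to `--debug-file`, as in `slowest_hooks /tmp/claude-debug.log`.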

For more granular hook matching details, set `CLAUDE_CODE_DEBUG_LOG_LEVEL=verbose` to see additional log lines such as hook matcher counts and query matching.
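
One way to combine the variable with `--debug-file` is sketched below. The `debug_hooks` function and the default log path are hypothetical, and the filter assumes the lines you want contain the word `hook`:

```bash theme={null}
#!/bin/bash
# Hypothetical helper: run one verbose session, then show hook-related lines
debug_hooks() {
  local log="${1:-/tmp/claude-hooks.log}"
  # The variable applies to this command only
  CLAUDE_CODE_DEBUG_LOG_LEVEL=verbose claude --debug-file "$log"
  # Assumption: relevant lines mention "hook" in any case
  grep -i 'hook' "$log"
}
```

Run `debug_hooks`, trigger the hook in the session, and exit to see the filtered lines.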

To troubleshoot common issues like hooks that don't fire, `Stop` hooks that keep blocking, or configuration errors, see [Limitations and troubleshooting](/docs/en/hooks-guide#limitations-and-troubleshooting) in the guide. For a broader diagnostic walkthrough covering `/context`, `/doctor`, and settings precedence, see [Debug your config](/docs/en/debug-your-config).