# Interactive mode
Source: https://code.claude.com/docs/en/interactive-mode

Reference for keyboard shortcuts, input modes, and interactive features in Claude Code sessions.

## Keyboard shortcuts

> [!NOTE]
>
> Keyboard shortcuts may vary by platform and terminal. In [fullscreen rendering](/docs/en/fullscreen), press `?` in the transcript viewer to see available shortcuts there.
>
> **macOS users**: Option/Alt key shortcuts (`Alt+B`, `Alt+F`, `Alt+D`, `Alt+Y`, `Alt+P`) require configuring Option as Meta in your terminal. See [Enable Option key shortcuts on macOS](/docs/en/terminal-config#enable-option-key-shortcuts-on-macos) for the setting in each terminal.

### General controls

| Shortcut | Description | Context |
| :- | :- | :- |
| `Ctrl+C` | Interrupt, or clear input | Interrupts a running operation. If nothing is running, the first press clears the prompt input and a second press exits Claude Code. To get a cleared draft back, see [Bring back a cleared draft](#bring-back-a-cleared-draft) |
| `Ctrl+X Ctrl+K` | Stop background subagents | Stops all running [background subagents](/docs/en/sub-agents#run-subagents-in-foreground-or-background) in this session and turns off [artifact auto-replies](/docs/en/artifacts#let-claude-reply-to-comments-on-its-own) for the rest of the session. Press twice within 3 seconds to confirm. Works while a background subagent's permission prompt is open |
| `Ctrl+D` | Exit Claude Code session | The first press shows a confirmation hint, and a second press within 800 ms exits. When the prompt has text, `Ctrl+D` deletes the character after the cursor instead |
| `Ctrl+G` or `Ctrl+X Ctrl+E` | Open in default text editor | Edit your prompt or custom response in your default text editor. `Ctrl+X Ctrl+E` is the readline-native binding. Turn on **Show last response in external editor** in `/config` to prepend Claude's previous reply as `#`-commented context above your prompt; Claude Code strips the comment block when you save |
| `Ctrl+L` | Redraw the screen | Forces a full terminal redraw, keeping input and conversation history. Use this to recover if the display becomes garbled or partially blank. See [Clear the conversation](/docs/en/fullscreen#clear-the-conversation) for fullscreen rendering |
| `Ctrl+O` | Toggle transcript viewer | Shows detailed tool usage and execution, with a timestamp and the model used on each assistant message. Also expands lines that collapse by default, such as MCP calls (shown as a single `Called slack 3 times` line) and [messages from your other sessions](/docs/en/cross-session-messaging#what-a-message-looks-like) (shown as a one-line `Message from @<sender>` preview) |
| `Ctrl+R` | Reverse search command history | Search through previous commands interactively |
| `Ctrl+V` or `Cmd+V` (iTerm2) or `Alt+V` (Windows and WSL) | Paste image from clipboard | Inserts an `[Image #N]` chip at the cursor so you can reference it positionally in your prompt. On WSL, both `Ctrl+V` and `Alt+V` are bound; use `Alt+V` if your terminal intercepts `Ctrl+V` |
| `Ctrl+B` | Background running tasks | Moves running Bash commands and agents to the background. In tmux, press twice, because `Ctrl+B` is also tmux's prefix key |
| `Ctrl+T` | Toggle Claude's task checklist | Show or hide [Claude's to-do checklist](#task-list) in the status area. This is not the background-task view; use [`/tasks`](/docs/en/commands#all-commands) to see running shells and subagents |
| `Ctrl+S` | Stash or restore prompt | With text in the input, stashes it and clears the prompt. Pressed again on an empty prompt, restores the stashed text, cursor position, pasted content, and input mode, so a stashed `!` [shell command](#shell-mode-with-prefix) comes back in shell mode |
| `Ctrl+Z` | Suspend Claude Code | Unix only. Suspends the process to your shell; run `fg` to resume |
| `Left/Right arrows` | Cycle through dialog tabs | Navigate between tabs in permission dialogs and menus. In a tabbed dialog, the keys switch tabs while the tab row has focus. See [Tabs actions](/docs/en/keybindings#tabs-actions) for how focus moves |
| `Tab` | Accept an autocomplete suggestion, or add a comment to a permission answer | While autocomplete suggestions are showing in the prompt input, accepts the selected suggestion. On most permission prompts, with **Yes** or **No** focused, opens a comment field on that option, and pressing it again closes the field. See [add a comment when you answer a permission prompt](/docs/en/permissions#add-a-comment-when-you-answer-a-permission-prompt) |
| `Up/Down arrows` or `Ctrl+P`/`Ctrl+N` | Move cursor or navigate command history | When the input spans more than one visual row, whether wrapped or multiline, first moves the cursor within the prompt. Once the cursor is on the first or last visual row, pressing again navigates command history. While you have messages queued, `Up` from the first row instead [takes them back](#take-back-what-you-queued) |
| `Esc` | Interrupt Claude, or close a dialog | Stop the current response or tool call mid-turn so you can redirect. Claude keeps the work done so far. If you have [messages queued](#queue-messages-while-claude-works), Claude Code sends them next. When a dialog is open, `Esc` closes the dialog. While a footer item is selected, such as a row in the [subagent panel](/docs/en/sub-agents#run-subagents-in-foreground-or-background) below the prompt, `Esc` [deselects it](/docs/en/keybindings#footer-actions) instead of interrupting. On a permission prompt, `Esc` declines the action, the same as [**No** without a comment](/docs/en/permissions#add-a-comment-when-you-answer-a-permission-prompt) |
| `Esc` + `Esc` | Clear input draft, or rewind | Outside [vim mode](#vim-editor-mode), when the prompt input contains text, double `Esc` clears it and saves the draft to history so `Up` recalls it. When the input is empty, double `Esc` opens the [rewind menu](/docs/en/checkpointing#rewind-and-summarize) to restore or summarize code and conversation from a previous point. In vim mode, the menu opens from NORMAL mode |
| `Ctrl+Enter` or `Ctrl+X Ctrl+S` | Send queued messages now | Sends your [queued messages](#queue-messages-while-claude-works), and your draft with them, right away. [When Claude Code sends what you queued](#when-claude-code-sends-what-you-queued) covers what happens to the turn Claude is working on. In [shell mode](#shell-mode-with-prefix), the key only queues your command. In terminals that don't report extended keys, `Ctrl+Enter` arrives as plain `Enter`; `Ctrl+X Ctrl+S` works in any terminal. Requires Claude Code v2.1.275 or later |
| `Shift+Tab` | Cycle permission modes | Cycle through `default` (labeled Manual in the mode indicator) and `acceptEdits`, then `plan`, `bypassPermissions`, and `auto` where available. See [permission modes](/docs/en/permission-modes). On a file permission prompt, the same key closes an open [comment field](/docs/en/permissions#add-a-comment-when-you-answer-a-permission-prompt). With no field open, it selects the option that allows the action for the rest of the session, when the permission prompt offers that option. At the plan approval prompt, it approves the plan |
| `Option+P` (macOS) or `Alt+P` (Windows/Linux) | Switch model | Switch models without clearing your prompt |
| `Option+T` (macOS) or `Alt+T` (Windows/Linux) | Toggle extended thinking | Enable or disable extended thinking mode. Thinking stays on for [models such as Opus 5.5](/docs/en/model-config#where-you-cant-turn-thinking-off). Works on macOS without configuring Option as Meta |
| `Option+O` (macOS) or `Alt+O` (Windows/Linux) | Toggle fast mode | Enable or disable [fast mode](/docs/en/fast-mode) |
| `Shift+Up` / `Shift+Down`, or `Ctrl+X` then `=` / `-` | Change effort level | Move to the next higher or lower effort level for the current session. See the [shortcut requirements](/docs/en/model-config#change-the-effort-level-with-keyboard-shortcuts) |

### Text editing

| Shortcut | Description | Context |
| :- | :- | :- |
| `Ctrl+A` | Move cursor to start of current line | In multiline input, moves to the start of the current logical line |
| `Ctrl+E` | Move cursor to end of current line | In multiline input, moves to the end of the current logical line |
| `Ctrl+K` | Delete to end of line | Stores deleted text for pasting |
| `Ctrl+U` | Delete from cursor to line start | Stores deleted text for pasting. Repeat to clear across lines in multiline input. On macOS, terminal emulators including iTerm2 and Terminal.app map `Cmd+Backspace` to this shortcut |
| `Ctrl+W` | Delete back to previous whitespace | Stores deleted text for pasting. One press removes a whole path or `--flag=value`. To delete only the previous word, press `Option+Delete` on macOS or `Ctrl+Backspace` on Windows |
| `Ctrl+Y` | Paste deleted text | Pastes the text you last deleted with one of the word or line deletion shortcuts, such as `Ctrl+K`, `Ctrl+U`, or `Ctrl+W` |
| `Alt+Y` (after `Ctrl+Y`) | Cycle paste history | After pasting, cycle through previously deleted text. Requires [Option as Meta](#keyboard-shortcuts) on macOS |
| `Alt+B` | Move cursor back one word | Word navigation. Requires [Option as Meta](#keyboard-shortcuts) on macOS |
| `Alt+F` | Move cursor forward one word | Moves to the end of the current word, or to the end of the next word when the cursor is between words. Requires [Option as Meta](#keyboard-shortcuts) on macOS |
| `Alt+D` | Delete to end of word | Deletes to the end of the current word, or to the end of the next word when the cursor is between words. Stores deleted text for pasting. Requires [Option as Meta](#keyboard-shortcuts) on macOS |
| `Ctrl+_` or `Ctrl+Shift+-` | Undo last input edit | Restores the previous input text and cursor position |

### Word boundaries in editing shortcuts

The word shortcuts `Alt+B`, `Alt+F`, `Alt+D`, `Option+Delete`, and `Ctrl+Backspace` treat a word as a run of letters and digits, so punctuation such as `_`, `.`, and `/` separates words. With `src/utils/foo.ts` in the prompt, repeated presses of `Alt+B` stop at the start of `ts`, `foo`, `utils`, and `src`.

`Ctrl+W` is different: it ignores punctuation and deletes back to the previous whitespace, so one press removes all of `src/utils/foo.ts`.
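
The two boundary rules can be modeled with a minimal sketch, assuming the cursor starts at the end of single-line text written with spaces. The helpers `alt_b_stops` and `ctrl_w` are hypothetical names for illustration.

```bash
# Hypothetical model of the boundary rules, not Claude Code's implementation.

# Print the words at whose start repeated Alt+B presses stop, last word first.
# A word is a run of letters and digits, so punctuation separates words.
alt_b_stops() {
  printf '%s\n' "$1" | grep -oE '[[:alnum:]]+' |
    awk '{ w[NR] = $0 } END { for (i = NR; i >= 1; i--) print w[i] }'
}

# Print what remains after one Ctrl+W: drop the last whitespace-delimited token.
ctrl_w() {
  printf '%s\n' "$1" | sed -E 's/[^[:space:]]+$//'
}

alt_b_stops 'src/utils/foo.ts'   # prints ts, foo, utils, src on separate lines
ctrl_w 'open src/utils/foo.ts'   # prints "open " (the whole path is gone)
```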

In text written without spaces, such as Chinese or Japanese, the word shortcuts still move or delete one word at a time.

These readline conventions apply in Claude Code v2.1.261 and later. The [`keybindingFlavor`](/docs/en/settings-reference#keybindingflavor) setting that turned them on in earlier versions is deprecated and has no effect.

You can't remap these shortcuts in the [keybindings configuration file](/docs/en/keybindings), which has no actions for them.

### Theme and display

| Shortcut | Description | Context |
| :- | :- | :- |
| `Ctrl+T` | Toggle syntax highlighting for code blocks | Only works inside the `/theme` picker menu. Controls whether code in Claude's responses uses syntax coloring |

### Multiline input

| Method | Shortcut | Context |
| :- | :- | :- |
| Quick escape | `\` + `Enter` | Works in all terminals |
| Option key | `Option+Enter` | After enabling [Option as Meta](/docs/en/terminal-config#enable-option-key-shortcuts-on-macos) on macOS |
| Shift+Enter | `Shift+Enter` | Native in iTerm2, WezTerm, Ghostty, Kitty, Warp, and Windows Terminal 1.25 or later. For other terminals, see [Enter multiline prompts](/docs/en/terminal-config#enter-multiline-prompts) |
| Control sequence | `Ctrl+J` | Works in any terminal without configuration |
| Paste mode | Paste directly | For multiline content such as code blocks and logs |

### Quick commands

| Shortcut | Description | Notes |
| :- | :- | :- |
| `/` at start | Command or skill | See [commands](#commands) and [skills](/docs/en/skills) |
| `!` at start | Shell mode | Run a command directly, add its output to the session, and have Claude respond to it |
| `@` | File path mention | Trigger file path autocomplete. In sessions with [cross-session messaging](/docs/en/cross-session-messaging#message-another-session), when you type at least one letter after the `@`, Claude Code also suggests your other live sessions on this machine, so you can tell Claude to message the one you pick. Requires Claude Code v2.1.232 or later |
| `:` | Emoji shortcode | Type a full `:name:` to insert the emoji, or type `:` and two or more characters to see suggestions. See [Emoji shortcodes](#emoji-shortcodes) |
| `?` on empty input | Toggle the shortcut help panel | Typing `?` when the input already contains text inserts the character |

### Transcript viewer

These shortcuts are available while the transcript viewer is open (toggle it with `Ctrl+O`). Some depend on the renderer; run `/tui` with no argument to check which one is active. You can rebind `Ctrl+E` via [`transcript:toggleShowAll`](/docs/en/keybindings).

| Shortcut | Description |
| :- | :- |
| `?` | Toggle the keyboard shortcut help panel. Requires [fullscreen rendering](/docs/en/fullscreen) |
| `{` / `}` | Jump to the previous or next user prompt, like vim paragraph motion. Requires [fullscreen rendering](/docs/en/fullscreen) |
| `Ctrl+E` | Toggle showing all content. Available in the classic renderer only, not in [fullscreen rendering](/docs/en/fullscreen) |
| `[` | Write the full conversation to your terminal's native scrollback so `Cmd+F`, tmux copy mode, and other native tools can search it. Requires [fullscreen rendering](/docs/en/fullscreen#search-and-review-the-conversation) |
| `v` | Write the conversation to a temporary file and open it in `$VISUAL` or `$EDITOR`. Requires [fullscreen rendering](/docs/en/fullscreen) |
| `q`, `Ctrl+C`, `Esc` | Exit transcript view. All three can be rebound via [`transcript:exit`](/docs/en/keybindings) |
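
Because `v` opens `$VISUAL` or `$EDITOR`, set one of them in your shell before you start Claude Code. This is a minimal sketch, assuming `vim` is installed.

```bash
# Example value: substitute the editor you use.
export VISUAL=vim
```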

### Voice input

| Shortcut | Description | Notes |
| :- | :- | :- |
| Hold or tap `Space` | Voice dictation | Requires [voice dictation](/docs/en/voice-dictation) to be enabled. Hold to record, or run `/voice tap` for tap-to-toggle. [Rebindable](/docs/en/voice-dictation#rebind-the-dictation-key) |

## Commands

Type `/` in Claude Code to see the commands available to you, or type `/` followed by any letters to filter. The `/` menu lists built-in commands, bundled and user-authored [skills](/docs/en/skills), and commands contributed by [plugins](/docs/en/plugins/overview) and [MCP servers](/docs/en/mcp#use-mcp-prompts-as-commands). Not every user sees every built-in command, because some depend on your platform or plan. [A few available commands are hidden from the menu by design](/docs/en/commands#how-the-command-menu-matches-what-you-type) and run when you type their full name.

In [fullscreen rendering](/docs/en/fullscreen#use-the-mouse), the `/` command and `@` file suggestion lists also respond to the mouse: hovering highlights a row and clicking accepts it.

See the [commands reference](/docs/en/commands) for the full list of commands included in Claude Code.

### Complete a command mid-prompt

Command completion also works partway through a prompt: type `/` after a space, then the first letters of a name, as in `run the tests, then /com`. Only commands whose names start with those letters match, so a file path such as `/tmp/notes.md` doesn't keep a list open. Claude Code runs a command itself only when the command [starts your message](/docs/en/commands).

* **In [fullscreen rendering](/docs/en/fullscreen)**: the matches open as a list while you type, with no row highlighted, so `Enter` still sends your prompt as typed. Press `Tab` to insert the top match, or pick a row with the arrow keys and `Enter`.
* **Outside fullscreen**: the rest of the top match appears as ghost text at your cursor, with a count such as `+2` when more commands match. Press `Tab` to insert the only match, or to open the list when several match, then pick a row with the arrow keys and `Enter`.

In both renderers, press `Tab` on a bare mid-prompt `/` to list every command.

A plugin skill matches on its bare name too, so `/deploy` finds a skill named `myplugin:deploy-app`. When you insert the match, Claude Code writes the full `/myplugin:deploy-app`.
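
The matching rule can be sketched as a prefix test against both the full name and the bare name. `match_commands` is a hypothetical helper, and the command list is sample data.

```bash
# Hypothetical model of mid-prompt matching, not Claude Code's implementation.
# Usage: match_commands TYPED NAME...
match_commands() {
  prefix=${1#/}   # drop the leading slash the user typed
  shift
  for name in "$@"; do
    bare=${name##*:}   # strip a plugin prefix such as "myplugin:"
    # Prefix match on the full name or the bare name.
    case $name in "$prefix"*) echo "/$name"; continue ;; esac
    case $bare in "$prefix"*) echo "/$name" ;; esac
  done
}

# Sample names only.
match_commands /deploy compact commit myplugin:deploy-app         # prints /myplugin:deploy-app
match_commands /com compact commit myplugin:deploy-app            # prints /compact and /commit
match_commands /tmp/notes.md compact commit myplugin:deploy-app   # prints nothing
```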

## Vim editor mode

Enable vim-style editing via `/config` → Editor mode.

### Mode switching

| Command | Action | From mode |
| :- | :- | :- |
| `Esc` or `Ctrl+[` | Enter NORMAL mode. In terminals that use the Kitty keyboard protocol, `Ctrl+[` requires v2.1.242 or later | INSERT, VISUAL |
| `i` | Insert before cursor | NORMAL |
| `I` | Insert at beginning of line | NORMAL |
| `a` | Insert after cursor | NORMAL |
| `A` | Insert at end of line | NORMAL |
| `o` | Open line below | NORMAL |
| `O` | Open line above | NORMAL |
| `v` | Start character-wise visual selection | NORMAL |
| `V` | Start line-wise visual selection | NORMAL |

### Remap INSERT-mode key sequences

The [`vimInsertModeRemaps`](/docs/en/settings-reference#viminsertmoderemaps) setting maps a two-key INSERT-mode sequence to Escape, so a mapping like `jj` returns you to NORMAL mode.

The following `~/.claude/settings.json` example turns on vim mode and maps `jj` to Escape:

```json
{
  "editorMode": "vim",
  "vimInsertModeRemaps": { "jj": "<Esc>" }
}
```

Each key in the `vimInsertModeRemaps` object is a sequence of exactly two printable characters, and `"<Esc>"` is the only supported target.

Typing the first character of a sequence inserts it normally. Pressing the second character within one second removes that pending character and switches to NORMAL mode, leaving neither character in your input. After the one-second window, or if a different key follows, both characters stay as literal text, so you can still type a word containing the sequence by pausing between the two keys.
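
The timing rule can be sketched by replaying timestamped keystrokes. `replay` and its `KEY@MILLISECONDS` argument format are hypothetical.

```bash
# Hypothetical model of the remap window, not Claude Code's implementation.
# Usage: replay SEQUENCE KEY@MS...   Prints "INPUT|MODE".
replay() {
  first=${1%?}    # first character of the two-character sequence
  second=${1#?}   # second character
  shift
  buf=''; mode=INSERT; prev=''; prev_ms=0
  for event in "$@"; do
    key=${event%@*}
    ms=${event#*@}
    # The second character within one second triggers the remap.
    if [ "$prev" = "$first" ] && [ "$key" = "$second" ] && [ $((ms - prev_ms)) -le 1000 ]; then
      buf=${buf%?}   # remove the pending first character
      mode=NORMAL
      break
    fi
    buf=$buf$key     # otherwise insert the key as literal text
    prev=$key
    prev_ms=$ms
  done
  printf '%s|%s\n' "$buf" "$mode"
}

replay jj h@0 i@150 j@300 j@450   # prints hi|NORMAL
replay jj h@0 j@100 j@1600        # prints hjj|INSERT (paused too long)
replay jj j@0 a@100               # prints ja|INSERT (a different key followed)
```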

Claude Code reads this setting from your user settings file, the `--settings` flag, and [managed settings](/docs/en/managed-settings) only. Entries in a project's `.claude/settings.json` or `.claude/settings.local.json` are ignored, so a checked-out repository can't remap your keystrokes.

### Navigation (NORMAL mode)

| Command | Action |
| :- | :- |
| `h`/`j`/`k`/`l` | Move left/down/up/right |
| `Space` | Move right |
| `w` | Next word |
| `e` | End of word |
| `b` | Previous word |
| `0` | Beginning of line |
| `$` | End of line |
| `^` | First non-blank character |
| `gg` | Beginning of input |
| `G` | Beginning of last line |
| `f{char}` | Jump to next occurrence of character on the current line |
| `F{char}` | Jump to previous occurrence of character on the current line |
| `t{char}` | Jump to just before next occurrence of character on the current line |
| `T{char}` | Jump to just after previous occurrence of character on the current line |
| `;` | Repeat last f/F/t/T motion |
| `,` | Repeat last f/F/t/T motion in reverse |
| `%` | Jump to the matching `()`, `[]`, or `{}` bracket, starting from the next bracket on the current line when the cursor isn't on a bracket. Requires Claude Code v2.1.301 or later |
| `/` | Open reverse history search, same as `Ctrl+R`. The empty search prompt shows a hint: press `Esc` then `i` then `/` to open the command menu instead |

> [!NOTE]
>
> In vim NORMAL mode, if the cursor is at the beginning or end of input and can't move further, `j`/`k` and `↑`/`↓` navigate command history instead. `←` on an empty prompt opens [agent view](/docs/en/agent-view) from NORMAL mode as well as INSERT.

### Editing (NORMAL mode)

| Command | Action |
| :- | :- |
| `x` | Delete character |
| `r{char}` | Replace character under cursor with `{char}` |
| `dd` | Delete line |
| `D` | Delete to end of line |
| `dw`/`de`/`db` | Delete word, to end of word, or back to start of word |
| `df{char}`/`dt{char}` | Delete to and including, or up to, the next occurrence of a character on the current line |
| `dj`/`dk` | Delete the current line and the line below or above |
| `dgg`/`dG` | Delete from the current line to the first or last line |
| `d0`/`c0`/`y0` | Delete, change, or yank from the cursor back to the beginning of the line |
| `d%`/`c%`/`y%` | Delete, change, or yank from the cursor through the bracket that `%` jumps to. Requires Claude Code v2.1.301 or later |
| `cc` | Change line |
| `C` | Change to end of line |
| `cw`/`ce`/`cb` | Change word, to end of word, or back to start of word |
| `s` | Substitute character: delete the character under the cursor and enter INSERT mode |
| `S` | Substitute line: clear the line and enter INSERT mode |
| `yy`/`Y` | Yank (copy) line |
| `yw`/`ye`/`yb` | Yank word, to end of word, or back to start of word |
| `p` | Paste after cursor |
| `P` | Paste before cursor |
| `>>` | Indent line |
| `<<` | Dedent line |
| `J` | Join lines |
| `u` | Undo |
| `.` | Repeat last change |

### Text objects (NORMAL mode)

Text objects work with operators like `d`, `c`, and `y`:

| Command | Action |
| :- | :- |
| `iw`/`aw` | Inner/around word |
| `iW`/`aW` | Inner/around WORD (whitespace-delimited) |
| `i"`/`a"` | Inner/around double quotes |
| `i'`/`a'` | Inner/around single quotes |
| `i(`/`a(` | Inner/around parentheses |
| `i[`/`a[` | Inner/around brackets |
| `i{`/`a{` | Inner/around braces |
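
The difference between inner and around can be sketched by comparing the effect of `di(` and `da(`. This assumes standard vim semantics, one unnested pair of parentheses, and a cursor inside that pair; the function names are hypothetical.

```bash
# Hypothetical models. Assumption: one unnested pair, cursor inside it.

# di( deletes the text between the parentheses and keeps them.
delete_inner_parens() {
  printf '%s\n' "$1" | sed -E 's/\([^()]*\)/()/'
}

# da( deletes the parentheses along with their contents.
delete_around_parens() {
  printf '%s\n' "$1" | sed -E 's/\([^()]*\)//'
}

delete_inner_parens 'run(test_all, verbose)'    # prints run()
delete_around_parens 'run(test_all, verbose)'   # prints run
```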

### Visual mode

Press `v` for character-wise selection or `V` for line-wise selection. Motions extend the selection, and operators act on it directly.

| Command | Action |
| :- | :- |
| `d`/`x` | Delete selection |
| `y` | Yank selection |
| `c`/`s` | Change selection |
| `p`/`P` | Replace selection with register contents |
| `r{char}` | Replace every selected character with `{char}` |
| `~`/`u`/`U` | Toggle the case of, lowercase, or uppercase the selection |
| `>`/`<` | Indent or dedent selected lines |
| `J` | Join selected lines |
| `o` | Swap cursor and anchor |
| `iw`/`aw`/`i"`/… | Select a text object |
| `v`/`V` | Toggle between character-wise and line-wise, or exit |

Block-wise visual mode with `Ctrl+V` is not supported.

### Cancel a question in vim mode

When you're typing your own answer in the `Other` row of a [question Claude asks](/docs/en/tools-reference#askuserquestion-tool-behavior), press `Esc` twice to cancel the question.

To cancel with a single key press instead, [bind another key to cancel the question](/docs/en/keybindings#cancel-a-question-with-one-key-press).

## Command history

Claude Code keeps a history of the prompts you type, and Up-arrow recall reaches prompts from past sessions of the same project:

* Running `/clear` starts a new session: recall then lists the new session's prompts first, followed by prompts from earlier sessions. The previous session's conversation is preserved, and you can resume it
* Submitting the same prompt twice in a row records one history entry, so pressing `Up` steps to the previous distinct prompt
* When you recall a prompt that included pasted text, Claude Code sends the full pasted content again when you resubmit. If the content has since been [cleaned up](/docs/en/claude-directory#cleaned-up-automatically), Claude Code doesn't send the literal `[Pasted text #N]` string; see [Paste large content](/docs/en/terminal-config#paste-large-content) for what happens to the prompt
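
The recall order for repeated prompts can be sketched with `uniq`, which collapses only adjacent duplicates. `recall_order` is a hypothetical helper, and the prompts are sample data.

```bash
# Hypothetical model of Up-arrow recall, not Claude Code's implementation.
# Reads submitted prompts on stdin, oldest first, one per line.
recall_order() {
  # uniq merges back-to-back repeats; awk then prints newest first.
  uniq | awk '{ e[NR] = $0 } END { for (i = NR; i >= 1; i--) print e[i] }'
}

# Three submissions, two entries: "fix lint", "run tests".
printf '%s\n' 'run tests' 'run tests' 'fix lint' | recall_order
```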

### Bring back a cleared draft

To get back a draft you cleared with `Ctrl+C`, press `Up`, either right away or after you've sent a message or command:

* **Right after clearing the draft**: press `Up` once while the prompt is still empty. Requires Claude Code v2.1.288 or later.
* **After sending a message or command**: press `Up` to step back to the draft. Claude Code keeps the ten most recent cleared drafts for the current session, with their pasted text and images, and discards them when you exit. Requires Claude Code v2.1.292 or later.

### Reverse search with Ctrl+R

Press `Ctrl+R` to interactively search through your command history. In [fullscreen rendering](/docs/en/fullscreen), `Ctrl+R` opens a search dialog instead. Type to filter in the dialog, and press `Up` and `Down` to move through the list of matches, with a preview pane showing the start of the highlighted match.

In the dialog, press `Ctrl+S` to cycle the scope through this session, this project, and all projects. Press `Enter` or `Tab` to place a match in the prompt input, or `Esc` to cancel. The steps below describe the classic renderer's inline search:

1. **Start search**: press `Ctrl+R` to activate reverse history search
2. **Type query**: enter the text to find in previous commands; the current match appears in the prompt input
3. **Navigate matches**: press `Ctrl+R` again to cycle through older matches
4. **Search scope**: the inline search always searches prompts from all projects
5. **Accept match**:
   * Press `Tab` or `Esc` to accept the current match and continue editing
   * Press `Enter` to accept and execute the command immediately
6. **Cancel search**:
   * Press `Ctrl+C` to cancel and restore your original input
   * Press `Backspace` on empty search to cancel
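
The way repeated `Ctrl+R` presses step through older matches can be sketched as follows. `reverse_search` and `sample_prompts` are hypothetical.

```bash
# Hypothetical model of the inline search, not Claude Code's implementation.
# Usage: reverse_search QUERY N   Reads history on stdin, oldest first.
# N=1 is the newest match; each extra Ctrl+R press adds 1 to N.
reverse_search() {
  grep -F -- "$1" |
    awk -v n="$2" '{ m[NR] = $0 } END { if (n <= NR) print m[NR - n + 1] }'
}

# Sample data only.
sample_prompts() {
  printf '%s\n' 'fix the login test' 'update README' 'run the login flow'
}

sample_prompts | reverse_search login 1   # prints run the login flow
sample_prompts | reverse_search login 2   # prints fix the login test
```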

To find an earlier prompt when all you remember is something long you pasted into it, such as an error log, press `Ctrl+R` and type a word from the paste. Requires Claude Code v2.1.314 or later.

## Background Bash commands

Claude Code can run Bash commands in the background, so you can keep working while long-running processes execute.

### How backgrounding works

When Claude Code backgrounds a command, it starts the command asynchronously and immediately returns a background task ID. Claude Code can then respond to new prompts while the command keeps running.

To run commands in the background, you can either:

* Prompt Claude Code to run a command in the background
* Press `Ctrl+B` to move a regular Bash tool invocation to the background. In tmux, press `Ctrl+B` twice, because it is also tmux's prefix key

When a command reaches its timeout before it finishes, Claude Code can [move it to the background](/docs/en/tools-reference#foreground-commands-that-move-to-the-background). If you've turned background commands off with [`CLAUDE_CODE_DISABLE_BACKGROUND_TASKS`](/docs/en/env-vars#variables) or by starting in [bare mode](/docs/en/headless#start-faster-with-bare-mode), the command stops at its timeout. To change the timeout, set the [Bash timeout environment variables](/docs/en/tools-reference#timeout-and-output-limits).

**Key features:**

* Output is written to a file, which Claude can read with the Read tool
* Background tasks have unique IDs for tracking and output retrieval
* Background tasks are cleaned up automatically when Claude Code exits. On macOS and Linux, stopping a task, whether you stop it from [`/tasks`](/docs/en/commands) or Claude Code stops it at exit, also stops processes that detached from the task's shell, such as ones started under `setsid` or `timeout`
* If you background the session instead of exiting it, your background tasks keep running in the background session. See [background a running session](/docs/en/agent-view#from-inside-a-session)
* Background tasks are automatically terminated if output exceeds 5GB, with a note in stderr explaining why
* On macOS and Linux, Claude Code stops your running background tasks when the operating system reports critical memory pressure, provided the session has been idle for at least 30 minutes and no turn or subagent is running
  * The [debug log](/docs/en/debug-your-config) says why tasks were stopped, or why a pressure event left them running
  * Set [`CLAUDE_CODE_DISABLE_BG_SHELL_PRESSURE_REAP`](/docs/en/env-vars) to `1` to turn off memory-pressure stops
* Background commands in a local session you work in from a terminal, the desktop app, or the VS Code extension have no time limit. In a session that runs unattended, such as a `-p` run or a cloud session, Claude Code stops a background command at its [time limit](/docs/en/tools-reference#time-limit-for-background-commands)
* If a foreground [subagent](/docs/en/sub-agents#run-subagents-in-foreground-or-background) starts a background command, the command ends when that subagent's run ends, whether the run finished, failed, or was interrupted; see [When a background command stops](/docs/en/tools-reference#when-a-background-command-stops) in the tools reference
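
The core pattern (start asynchronously, return an ID right away, write output to a file) resembles plain shell job control. This is a minimal sketch, not how Claude Code manages tasks; `start_task`, the `task-N` ID format, and the temporary output directory are assumptions.

```bash
# Hypothetical model: ID format and file layout are assumptions.
task_dir=$(mktemp -d)
trap 'rm -rf "$task_dir"' EXIT   # remove output files when this script exits
task_count=0

# Start a command in the background and print its ID without waiting.
start_task() {
  task_count=$((task_count + 1))
  "$@" > "$task_dir/task-$task_count.out" 2>&1 &
  echo "task-$task_count"
}

start_task sh -c 'sleep 1; echo build finished'   # prints task-1 immediately
echo 'free to handle the next prompt'
wait                                              # let the task finish
cat "$task_dir/task-1.out"                        # prints build finished
```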

To turn off background commands, set the [`CLAUDE_CODE_DISABLE_BACKGROUND_TASKS`](/docs/en/env-vars#variables) environment variable to `1`. With it set, you also lose the `Ctrl+B` shortcut and [other background features](/docs/en/env-vars#variables), such as [running skills in the background](/docs/en/skills#run-skills-in-a-subagent). Starting in [bare mode](/docs/en/headless#start-faster-with-bare-mode) has the same effect.
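
To apply these variables to one launch instead of your whole shell, you can wrap the launch in a function. This is a minimal sketch, assuming the CLI is on your `PATH` as `claude`; the function names are hypothetical.

```bash
# Hypothetical wrappers. Assumption: the CLI is available as `claude`.

# Start a session with background commands and Ctrl+B turned off.
claude_no_background() {
  CLAUDE_CODE_DISABLE_BACKGROUND_TASKS=1 claude "$@"
}

# Start a session that keeps background tasks running under memory pressure.
claude_keep_tasks() {
  CLAUDE_CODE_DISABLE_BG_SHELL_PRESSURE_REAP=1 claude "$@"
}
```

Add the functions to your shell profile, then run either one in place of `claude`.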

**Common backgrounded commands:**

* Build tools (webpack, vite, make)
* Package managers (npm, yarn, pnpm)
* Test runners (jest, pytest)
* Development servers
* Long-running processes (docker, terraform)

### Shell mode with `!` prefix

Run shell commands directly without going through Claude by prefixing your input with `!`:

```bash
! npm test
! git status
! ls -la
```

Use a separate terminal for commands that ask for a password or a confirmation. You can't type into a shell mode command while it runs in the Claude Code CLI. Without your input, the command might continue with an empty password or its default answer, which can be yes.
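
The risk is easy to reproduce with a prompt that defaults to yes. In this sketch, `confirm` is a hypothetical script, and reading from `/dev/null` stands in for "no input"; how Claude Code connects a command's standard input is not specified here.

```bash
# Hypothetical confirmation prompt whose default answer is yes.
confirm() {
  printf 'Overwrite config? [Y/n] ' >&2
  answer=''
  read -r answer || true   # at end of input, answer stays empty
  case ${answer:-y} in
    [Yy]*) echo proceed ;;
    *) echo abort ;;
  esac
}

confirm < /dev/null   # no input: prints proceed
echo n | confirm      # explicit answer: prints abort
```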

Shell mode:

* Adds the command and its output to the conversation context
* Shows real-time progress and output
* Supports the same `Ctrl+B` backgrounding for long-running commands
* Doesn't require Claude to interpret or approve the command
* Supports history-based autocomplete: type a partial command and press `Tab` to complete from previous `!` commands in the current project
* Supports live file path autocomplete: type a token containing a forward slash, such as `./src/` or `~/`, to see a dropdown of matching files and directories, then press `Tab` to accept. Use forward slashes on Windows too
* Exit with `Escape`, `Backspace`, or `Ctrl+U` on an empty prompt
* Pasting text that starts with `!` into an empty prompt enters shell mode automatically, matching typed `!` behavior

With sandboxing on, commands you type in shell mode run [outside the sandbox](/docs/en/sandbox-reference#what-runs-outside-the-sandbox) in most sessions.

Claude responds to the command output automatically once it lands in the transcript, so you can run `! npm test` and get an explanation of the failures without a second prompt. The response costs the same as sending a normal prompt. To add the output to context without a response instead, set [`respondToBashCommands`](/docs/en/settings-reference#respondtobashcommands) to `false` in `settings.json`.
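
The following sketch writes that setting to a new settings file. `write_quiet_shell_settings` is a hypothetical helper; it refuses to touch an existing file, so if you already have one, add the key by hand.

```bash
# Hypothetical helper: create a settings file that turns off automatic responses.
write_quiet_shell_settings() {
  if [ -e "$1" ]; then
    echo "$1 already exists; add the key by hand" >&2
    return 1
  fi
  mkdir -p "$(dirname "$1")"
  cat > "$1" <<'EOF'
{
  "respondToBashCommands": false
}
EOF
}

# Example: write_quiet_shell_settings ~/.claude/settings.json
```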

## Queue messages while Claude works

Type a message and press `Enter` while Claude is working. Claude Code queues the message instead of interrupting the turn, and lists the queued entries in the conversation until it sends them. You can queue `!` [shell commands](#shell-mode-with-prefix) and most [commands](/docs/en/commands) the same way. The exceptions are commands such as `/status`, which Claude Code runs as soon as you send them.

Sent and queued messages show in gray until Claude starts responding to them, so you can tell which messages Claude hasn't started on yet. If you queue a message with a selection attached from a [connected IDE](/docs/en/vs-code-settings#the-built-in-ide-mcp-server), it keeps the selection you had when you pressed `Enter`.

### When Claude Code sends what you queued

When a queued entry reaches Claude depends on what you queued.

* Messages: if you queue a message while Claude is running tool calls, Claude Code passes it to Claude as soon as those tool calls finish, within the same turn. When the turn ends with messages still queued, they go out without another key press, in the order you typed them
* Commands and shell commands: Claude Code holds them until the turn ends, then runs them one at a time, keeping the order you queued them in
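
These rules can be sketched as a lookup for a single entry. `release_point`, its arguments, and its output labels are hypothetical. The run-immediately list covers only the commands this page names, and the sketch ignores how entries queued together affect one another.

```bash
# Hypothetical model of when one entry goes out, not Claude Code's implementation.
# Usage: release_point ENTRY STATE   STATE is "tools" while tool calls are running.
release_point() {
  case ${1%% *} in   # look at the first word only
    /status|/model|/effort|/fast) echo immediately ;;   # partial list
    '!'*|/*) echo turn-end ;;                           # shell commands and other commands
    *)
      if [ "$2" = tools ]; then echo after-tool-calls; else echo turn-end; fi
      ;;
  esac
}

release_point 'also update the docs' tools     # prints after-tool-calls
release_point 'also update the docs' writing   # prints turn-end
release_point '! npm test' tools               # prints turn-end
release_point '/status' tools                  # prints immediately
```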

To send what you queued without waiting, press `Ctrl+Enter`. Your queued messages go out right away, with your draft queued behind them if you had typed one. Requires Claude Code v2.1.275 or later.

If you queued a `!` shell command ahead of your messages, the key interrupts the turn. Otherwise, what happens to the turn depends on what Claude is doing when you press the key:

* Running shell commands, subagents, or other work that can move to the [background](#background-bash-commands): that work moves to the background and keeps running, and Claude reads your messages in the same turn
* Only writing a response, or running something that can't move to the background: Claude Code interrupts the turn and sends your messages next. Before v2.1.281, the key interrupted the turn in both cases
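These rules reduce to two checks made in order. The sketch below models them for v2.1.281 or later; the function name and its arguments are hypothetical, and it isn't Claude Code's implementation.

```bash theme={null}
# Hypothetical model of what Ctrl+Enter does to the running turn.
# $1: "yes" if a ! shell command is queued ahead of your messages
# $2: "yes" if Claude's current work can move to the background
send_now_outcome() {
  if [ "$1" = yes ]; then
    echo "interrupt"     # a queued shell command in front always interrupts
  elif [ "$2" = yes ]; then
    echo "background"    # work keeps running; messages are read in the same turn
  else
    echo "interrupt"     # messages are sent next
  fi
}

send_now_outcome no yes   # background
```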

In [shell mode](#shell-mode-with-prefix), `Ctrl+Enter` only queues your command. In terminals that don't report extended keys, `Ctrl+Enter` arrives as plain `Enter` and queues the draft instead; `Ctrl+X Ctrl+S` works in any terminal. Both shortcuts are bound to the [`chat:sendNow` action](/docs/en/keybindings#chat-actions).

Press `Esc` to interrupt the turn without submitting your draft. Claude Code keeps what you queued and sends it right away.

Claude Code runs some commands as soon as you send them instead of queueing them, among them `/model`, `/effort`, and `/fast`. Each of the three changes a setting: the model, the effort level, or fast mode. Whether Claude Code applies the new setting to the turn Claude is already working on, or only from your next turn, differs by command:

* [`/model`](/docs/en/model-config#setting-your-model): Claude Code uses the new model from the next request it makes in that turn. If it shows a [cache warning](/docs/en/prompt-caching#switching-models), the switch happens once you confirm it
* `/effort`: the next message you send runs at the new level. To [start it in the turn Claude is already working on](/docs/en/model-config#when-a-new-effort-level-starts), queue a message while Claude is running tool calls
* `/fast`: the speed changes by your next turn, and [can change sooner when you turn fast mode off](/docs/en/fast-mode#toggle-fast-mode-while-claude-is-working). If turning fast mode on also [switches your model](/docs/en/prompt-caching#turning-on-fast-mode), Claude Code uses the new model from its next request in the running turn

### Background a session with messages queued

When the session moves to the background after you [press `←`](/docs/en/agent-view#switch-sessions-without-leaving-the-terminal), the messages you had queued move with it. Claude reads them there in the order you sent them.

Some queued entries can't move: commands, `!` shell commands, and certain messages, such as one with an [IDE selection](/docs/en/vs-code-settings#the-built-in-ide-mcp-server) attached. If you press `←` while one of them is queued, the session stays in the foreground and a notice that begins `Cannot open agents` appears. To background the session, get the entry out of the queue and then press `←` again:

* **Commands and `!` shell commands**: wait for them to run at the end of the turn, or [take them back](#take-back-what-you-queued) and clear the input box. While anything else is queued, you can't take `!` shell commands back, so wait for them to run.
* **Messages that can't move**: wait until Claude has read them.

### Take back what you queued

Press `Up` from the first line of the input box to take back the queued messages and commands. Claude Code removes them from the queue and puts them in the input box, one per line, ahead of any text you had typed. Edit the text and press `Enter` to queue it again as one entry, or clear the input box to drop it.

Claude Code takes back queued shell commands only when the input box is empty and you have nothing else queued, and it switches the input box to shell mode when it does. Otherwise it leaves them in the queue, listed with their `!` prefix, and runs them after the turn ends.

If you take back queued text while `←` [waits to background the session](/docs/en/agent-view#switch-sessions-without-leaving-the-terminal), the text stays in the input box and Claude Code cancels the switch. If you take it back at the moment the session moves, the text disappears with the foreground screen: it wasn't sent. Each message you took back is saved as its own entry in [command history](#command-history). To recover one, reopen the session and press `Up` on an empty prompt with nothing queued.

## Prompt suggestions

When you first open a session, Claude Code shows a grayed-out example command in the prompt input to help you get started. It picks this from your project's git history, so the example reflects files you've been working on recently.

After Claude responds, Claude Code can suggest your next prompt based on your conversation history, such as a follow-up step from a multi-part request or a natural continuation of your workflow.

* Press `Tab` or `Right arrow` to place the suggestion in the prompt input, then `Enter` to submit
* Start typing to dismiss it

Claude Code generates each of these next-prompt suggestions with a short background request to the same model your session is using. The request counts toward your plan's usage limits or your API costs. Because it reuses the conversation's prompt cache, it is mostly cache reads plus a few output tokens.

### When Claude Code skips suggestions

In interactive mode, Claude Code leaves prompt suggestions off by default and hides the **Prompt suggestions** toggle in `/config` in these sessions:

* A [session that doesn't fetch feature flags](/docs/en/env-vars#features-that-need-feature-flag-fetching), such as one on a third-party provider or through a Claude apps gateway
* A [first session after an install or upgrade](/docs/en/env-vars#first-session-after-an-install-or-upgrade) whose flags haven't arrived yet

Claude Code also skips individual suggestions in several situations, including:

* The prompt cache is cold, to avoid unnecessary cost
* The first turn of a conversation has just ended, in some sessions
* The previous response ended in an error
* You're in plan mode
* Your account is close to or at its usage limit. To keep getting suggestions until you actually reach the limit, set [`CLAUDE_CODE_ENABLE_PROMPT_SUGGESTION`](/docs/en/env-vars) to `true`
* The session belongs to a teammate in an [agent team](/docs/en/agent-teams), by default. The lead's session shows suggestions

The notice `Showing fewer prompt suggestions · use one to bring them back` means Claude Code is showing suggestions less often because you left many in a row unused. To return to the usual frequency, use a suggestion or set [`CLAUDE_CODE_ENABLE_PROMPT_SUGGESTION`](/docs/en/env-vars) to `true`.

In print mode, Claude Code doesn't generate suggestions by default. Pass [`--prompt-suggestions`](/docs/en/cli-reference#cli-flags) with `-p "<prompt>" --output-format stream-json --verbose` to have Claude Code emit a `prompt_suggestion` message after each turn that generates one. The generator skips very short conversations and cold prompt caches here too, so a single short `-p` query can emit none.
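A minimal sketch that combines those flags and keeps only the suggestion messages. The helper name is hypothetical, and the filter assumes the stream has one JSON message per line with `"prompt_suggestion"` appearing as a quoted string in it.

```bash theme={null}
# Hypothetical helper: print only the prompt_suggestion messages from a -p run.
# Assumes one JSON message per line, containing the string "prompt_suggestion".
show_suggestions() {
  claude -p "$1" --output-format stream-json --verbose --prompt-suggestions |
    grep -F '"prompt_suggestion"' ||
    echo "no suggestion emitted" >&2
}
```

Call it as `show_suggestions "summarize the failing tests"`. The fallback message covers the case where the generator skips the turn.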

### Turn prompt suggestions off

To disable prompt suggestions entirely, use any of the following:

* Turn off **Prompt suggestions** in `/config`
* Set [`promptSuggestionEnabled`](/docs/en/settings-reference#promptsuggestionenabled) to `false` in your settings file
* Set the [`CLAUDE_CODE_ENABLE_PROMPT_SUGGESTION`](/docs/en/env-vars) environment variable to `false`, which takes precedence over the setting:
  ```bash theme={null}
  export CLAUDE_CODE_ENABLE_PROMPT_SUGGESTION=false
  ```

To turn prompt suggestions off across an organization, set `promptSuggestionEnabled` to `false` in [managed settings](/docs/en/managed-settings). Also set `CLAUDE_CODE_ENABLE_PROMPT_SUGGESTION` to `false` under the managed [`env`](/docs/en/settings-reference#env) key so that users can't re-enable them with their own environment variable.
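The two managed values together might look like this sketch. The file name is illustrative; copy the contents into whichever managed settings source your organization uses.

```bash theme={null}
# Illustrative file name: merge these keys into your managed settings source.
# The env value is a string because environment variables are strings.
cat > no-suggestions.json <<'EOF'
{
  "promptSuggestionEnabled": false,
  "env": {
    "CLAUDE_CODE_ENABLE_PROMPT_SUGGESTION": "false"
  }
}
EOF
```

Both keys matter because the environment variable takes precedence over the setting.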

## You should know suggestions

"You should know" looks for one thing you should know but might have missed, such as a tradeoff Claude chose without calling it out or a result that may be off. When it finds one, it shows a short note above the prompt input:

```text theme={null}
  Heads up · There was a change to how folder sharing starts in June, which may have bumped usage metrics artificially.
  1: Learn more   2: Knew this already   0: Dismiss
```

"You should know" is one of Claude Code's [built-in mods](/docs/en/plugins/mods/overview#mods-built-into-claude-code), a plugin that ships with Claude Code, and it's off by default. Requires Claude Code v2.1.287 or later.

While it's on, a side agent rereads the conversation from time to time as Claude works through a longer task. The side agent is a separate request to the same model and has no tools, so it can't read files, run commands, or change what Claude does.

If the mod is available for your organization, `/plugin` lists it when you connect to the Claude API directly with a claude.ai account or a Console API key. It doesn't when you connect through an [LLM gateway](/docs/en/llm-gateway) or a [Claude apps gateway](/docs/en/claude-apps-gateway), or get your key from an [`apiKeyHelper`](/docs/en/settings-reference#apikeyhelper). Even with a direct connection, these sessions don't list it:

* A session that [doesn't fetch the feature flags](/docs/en/env-vars#features-that-need-feature-flag-fetching) the mod depends on, such as one with `DISABLE_TELEMETRY` set
* A [first session after an install or upgrade](/docs/en/env-vars#first-session-after-an-install-or-upgrade) whose flags haven't arrived yet

To turn it on, run this at the Claude Code prompt:

```text theme={null}
/plugin enable cc-plugin-you-should-know@builtin
```

If the mod is missing from `/plugin`, the `/plugin enable` command says the plugin isn't installed in this project or [is blocked by your organization's policy](/docs/en/plugins/troubleshooting#plugin-is-blocked-by-your-organizations-policy-and-cannot-be-installed).

### Cost of checks

While the mod is on, checks are background requests to the same model your session is using, and they count toward your plan's usage limits or your API costs. Each check sends what's already in Claude's context, meaning the conversation so far with its tool results, followed by the mod's own instructions and the text of your recent notes. The conversation part is read from the session's [prompt cache](/docs/en/prompt-caching) on the same terms as Claude's own next request. The instructions, several thousand tokens of them, and the side agent's reply are billed in full on every check.

To watch the checks happen, set [`CLAUDE_CODE_YOU_SHOULD_KNOW_DEBUG=1`](/docs/en/env-vars) in your shell before you start Claude Code.
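One way to set the variable for a single launch, so it doesn't stay set in your shell, is a small wrapper. The function name is hypothetical.

```bash theme={null}
# Hypothetical wrapper: the variable is set only for this claude invocation
claude_watch_checks() {
  CLAUDE_CODE_YOU_SHOULD_KNOW_DEBUG=1 claude "$@"
}
```

Run `claude_watch_checks` in place of `claude`; any arguments pass through unchanged.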

### Answer a note

To answer a "You should know" note, type only the digit shown beside your choice into an empty prompt input. A note offers these choices:

* **Learn more**: opens a short explanation under the note, with its own choices:
  * **Understood**: closes it and marks the topic as known
  * **Chat in main session**: quotes the note into your prompt input so you can add a question and send it to Claude
  * **Dismiss**: closes it without marking the topic as known
* **Knew this already**: closes the note and marks the topic as known
* **Dismiss**: closes the note

The main agent doesn't see a note unless you send it with **Chat in main session**.

Claude Code keeps your recent notes and the topics you marked as known in a file whose name starts with `cc-plugin-you-should-know` under `~/.claude/plugins/store/`. Claude Code deletes the file once no session has read or written it for the number of days in the [`cleanupPeriodDays`](/docs/en/settings-reference#cleanupperioddays) setting. To clear the notes and topics sooner, delete that file while no session is running.
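Because only the start of the file name is fixed, a pattern match is one way to remove it. This sketch assumes the default `~/.claude` location; the function name is hypothetical.

```bash theme={null}
# Hypothetical helper: run it only while no Claude Code session is running.
# Assumes the default store directory unless you pass another one.
clear_you_should_know() {
  local store=${1:-$HOME/.claude/plugins/store}
  # Print each matching file, then delete it
  find "$store" -type f -name 'cc-plugin-you-should-know*' -print -delete
}
```

To preview what it would remove, run the `find` command without `-delete` first.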

### Turn off You should know

To turn off "You should know", use either of the following:

* At the Claude Code prompt, run `/plugin disable cc-plugin-you-should-know@builtin`, or turn the plugin off from the [**Built-in** tab](/docs/en/plugins/mods/overview#mods-built-into-claude-code) in `/plugin`
* After you choose **Dismiss** on a note without opening **Learn more** first, choose **Turn off suggestions** on the `Dismissed.` line, which clears after 20 seconds

## Emoji shortcodes

Type a `:` followed by an emoji shortcode in the prompt input to insert the emoji.

* Type a complete shortcode such as `:heart:` and Claude Code replaces it with ❤️ as soon as you type the closing `:`
* Type `:` plus at least two characters of a name, such as `:hea`, to open a suggestion popup, then press `Tab` or `Enter` to insert the highlighted emoji

The shortcode must start the input or follow a space, so a `:` inside a word or URL doesn't open suggestions.
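The popup rule can be sketched as a pattern. This is an approximation rather than Claude Code's matcher, and the function name is hypothetical.

```bash theme={null}
# Hypothetical model: does the text before the cursor open the popup?
opens_emoji_popup() {
  # Start of input or a space, then ":" and at least two name characters.
  local re='(^| ):[^ :]{2,}$'
  [[ $1 =~ $re ]]
}

opens_emoji_popup "thanks :hea" && echo "popup"       # popup
opens_emoji_popup "key:hea" || echo "no popup"        # no popup
```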

To turn the feature off, set [`emojiCompletionEnabled`](/docs/en/settings-reference#emojicompletionenabled) to `false` in `settings.json`. This disables both the suggestion popup and the inline replacement.

## Check spelling as you type

Claude Code can underline misspelled words in the prompt input while you type. It checks only the text in the input box, never Claude's replies or your files. It also checks nothing while the input box is in [shell mode](#shell-mode-with-prefix), `Ctrl+R` history search, or [voice dictation](/docs/en/voice-dictation).

Spell checking is off by default, and Claude Code checks nothing in [screen reader mode](/docs/en/accessibility).

### Prerequisites

* Install [aspell](https://github.com/GNUAspell/aspell), [hunspell](https://github.com/hunspell/hunspell), or [ispell](https://en.wikipedia.org/wiki/Ispell) and make sure it's on your `PATH`. On every platform, Claude Code looks for the three in that order and runs the first one it finds. On Windows, a `.cmd` shim installed by a package manager counts.
* To check that the program is on your `PATH`, run `aspell --version`, `hunspell --version`, or `ispell -v` in your terminal.
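To see which program that lookup order would likely pick on your machine, you can run the same search yourself. This is a sketch for bash with a hypothetical function name, not Claude Code's own lookup.

```bash theme={null}
# Hypothetical helper: print the first checker on PATH, in the documented order
find_checker() {
  local name
  for name in aspell hunspell ispell; do
    if command -v "$name" >/dev/null 2>&1; then
      echo "$name"
      return 0
    fi
  done
  return 1   # none of the three is installed
}

find_checker || echo "no spell checker on PATH"
```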

### Turn spell checking on or off

Claude Code reads the [`spellcheck`](/docs/en/settings-reference#spellcheck) setting from three places, and ignores it in a project's `.claude/settings.json` and `.claude/settings.local.json`. Turn it on from whichever one you use:

> **User settings**
>
> Add `spellcheck` to `~/.claude/settings.json`. It applies in every project you open, like the rest of your [user settings](/docs/en/settings#where-settings-live):
>
> ```json theme={null}
> {
>   "spellcheck": { "enabled": true }
> }
> ```

> **Command line**
>
> Save `spellcheck` in a JSON file, such as `spellcheck.json`:
>
> ```json theme={null}
> {
>   "spellcheck": { "enabled": true }
> }
> ```
>
> Then pass the file to `--settings`. It applies to that session only:
>
> ```bash theme={null}
> claude --settings spellcheck.json
> ```

> **Managed settings**
>
> Add `spellcheck` to one of your organization's [managed settings sources](/docs/en/permissions#managed-settings). It applies to every user who receives those settings, and they can't turn it off:
>
> ```json theme={null}
> {
>   "spellcheck": { "enabled": true }
> }
> ```

To check that spell checking is on, type a misspelled word and a space. Claude Code underlines the word. If it doesn't, see [When Claude Code underlines nothing](#when-claude-code-underlines-nothing). To turn spell checking off again, set `enabled` to `false` in the same place, or remove `spellcheck`.

To choose which of the three programs Claude Code runs, which dictionary it uses, or the underline color, add any of these fields next to `enabled`, in the same place:

* `checker`: `aspell`, `hunspell`, or `ispell`.
* `language`: a dictionary name in your checker's form, such as `en_GB`. Claude Code ignores any value that isn't a plain dictionary name, such as a path or a name with spaces, and the checker uses its default dictionary.
* `color`: a color name such as `yellow`, or a `#rrggbb`, `#rgb`, `rgb(r,g,b)`, `ansi256(n)`, or `ansi:<name>` value. Claude Code uses your theme's error color by default and for any value it doesn't recognize.

For example, this `spellcheck` setting runs hunspell with its `en_GB` dictionary and underlines words in yellow:

```json theme={null}
{
  "spellcheck": {
    "enabled": true,
    "checker": "hunspell",
    "language": "en_GB",
    "color": "yellow"
  }
}
```

If more than one of the three places has a `spellcheck` setting, Claude Code uses only one of them: managed settings first, then `--settings`, then user settings. It doesn't combine fields from two places. For example, when `--settings` sets `spellcheck`, a `language` in your user settings has no effect.
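In other words, the first place that has a value wins as a whole. A minimal sketch of that rule, with a hypothetical function name and an empty string standing in for "not set":

```bash theme={null}
# Hypothetical model: arguments are the managed, --settings, and user values.
# The first non-empty value is used whole; fields are never merged.
pick_spellcheck() {
  local value
  for value in "$@"; do
    if [ -n "$value" ]; then
      echo "$value"
      return 0
    fi
  done
  return 1   # not set anywhere, so spell checking stays off
}

pick_spellcheck "" '{"enabled":true}' '{"enabled":true,"language":"en_GB"}'
# {"enabled":true}
```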

### What Claude Code underlines

When [spell checking](#check-spelling-as-you-type) is on and you pause typing, Claude Code underlines the words your spell checker's dictionary doesn't know. It leaves the word you're still typing alone until you move past it. It also skips text that looks like code:

* Commands such as `/help`, `@` mentions, URLs, file paths, and flags such as `--verbose`
* Words with digits, underscores, or a capital letter after the first, and text in backticks

Claude Code also skips Chinese, Japanese, Korean, Thai, Lao, Khmer, and Myanmar text.

Claude Code has no word list of its own: a word is misspelled when your checker says so. To stop Claude Code from underlining a word, add the word to your checker's personal dictionary, following the checker's own documentation. Claude Code picks up the new word after you restart it.
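For aspell, a sketch of that step follows. It assumes an English dictionary and aspell's default personal word list at `~/.aspell.en.pws`; the function name is hypothetical, and hunspell and ispell use different files.

```bash theme={null}
# Hypothetical helper: add a word to aspell's personal word list.
# Assumes English and aspell's default list location.
add_aspell_word() {
  local word=$1 list=${2:-$HOME/.aspell.en.pws}
  # aspell expects this header on the first line
  [ -f "$list" ] || echo 'personal_ws-1.1 en 0' > "$list"
  # Append the word only if it isn't already on its own line
  grep -qxF -- "$word" "$list" || echo "$word" >> "$list"
}
```

After `add_aspell_word kubectl`, restart Claude Code so it picks up the word.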

### When Claude Code underlines nothing

Claude Code underlines nothing when it can't keep a checker running:

* No checker is installed, or the one you named in `checker` is missing
* The checker fails twice in a row, at startup or later in the session. Claude Code restarts it after the first failure and stops checking after the second, until you restart Claude Code
* The checker takes more than 15 seconds to answer on three occasions. Each time, Claude Code leaves the words it was waiting on unmarked; after the third, it stops checking until you restart Claude Code

To find out which of these happened, start `claude --debug` with spell checking on and type a word. Then look for the `[spellcheck]` lines in the debug log at `~/.claude/debug/<session-id>.txt`. One line names the program Claude Code started, or lists the ones it looked for and didn't find. Later lines say why it stopped. A missing-dictionary error there means the checker has no dictionary for your `language` value, or no default one when `language` is unset. Install one, or set `language` to a dictionary you have.
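If you don't know the session ID, one shortcut is to read the most recently modified log. This sketch assumes that log belongs to your `--debug` session, which may not hold when several sessions are running; the function name is hypothetical.

```bash theme={null}
# Hypothetical helper: show the [spellcheck] lines from the newest debug log.
# Assumes the newest log belongs to the session you are debugging.
spellcheck_log() {
  local dir=${1:-$HOME/.claude/debug} log
  log=$(ls -t "$dir"/*.txt 2>/dev/null | head -n 1)
  [ -n "$log" ] || { echo "no debug log in $dir" >&2; return 1; }
  # -F matches the brackets literally instead of as a character class
  grep -F '[spellcheck]' "$log"
}
```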

## Invisible characters in prompts

Pasted text can carry Unicode characters that a terminal doesn't draw, such as tag characters, bidirectional controls, and zero-width spaces, so a prompt can contain instructions you never see. To prevent this, Claude Code removes those characters when you press `Enter`, before sending anything. It cleans both the prompt and the contents of any collapsed [pasted-text reference](/docs/en/terminal-config#paste-large-content) the prompt includes. Claude Code keeps the joiners that Persian and Indic scripts use and the selectors inside emoji sequences.
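To illustrate the idea, the sketch below strips those three groups by their UTF-8 bytes and leaves the joiners U+200C and U+200D alone. The function name is hypothetical and the code point list is an assumption; Claude Code's own list may differ.

```bash theme={null}
# Hypothetical filter; the code point list is an assumption.
#   U+200B             zero-width space        E2 80 8B
#   U+202A to U+202E   bidi embeddings         E2 80 AA to AE
#   U+2066 to U+2069   bidi isolates           E2 81 A6 to A9
#   U+E0000 to U+E007F tag characters          F3 A0 80 80 to F3 A0 81 BF
strip_invisible() {
  local pat=$'\xe2\x80[\x8b\xaa-\xae]|\xe2\x81[\xa6-\xa9]|\xf3\xa0[\x80\x81][\x80-\xbf]'
  # The C locale makes sed match raw bytes
  LC_ALL=C sed -E "s/$pat//g"
}

printf 'fix\xe2\x80\x8b the bug\n' | strip_invisible   # fix the bug
```

This filter ignores context, so it would also break flag emoji that are built from tag characters.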

If Claude Code removed anything, it either sends the cleaned prompt or puts it back for you to review. To tell which, check the notice:

* **`Removed 3 invisible characters from your prompt`**: if the input box is empty, your prompt was sent without those characters. If the prompt is still there, it wasn't sent, so press `Enter` again.
* **`Removed 3 invisible characters · review your prompt · enter to send`**: nothing was sent. Read the cleaned prompt in the input box, then press `Enter` to send it as shown.

When you pass a prompt on the command line, as in `claude "fix the login bug"`, Claude Code removes the characters, shows a notice, and sends the cleaned prompt. If the cleaned prompt would begin with `/`, Claude Code puts it in the input box for you to review and send instead.

## Review changes with /diff

Run `/diff` to look over the changes in your working tree without leaving Claude Code. You see the edits Claude has made so far alongside anything else you haven't committed. What `/diff` opens depends on which renderer is active:

* **[Fullscreen rendering](/docs/en/fullscreen)**: the [diff panel](#diff-panel) opens beside the conversation. It stays open and updates while you keep working.
* **Classic renderer**: the [diff dialog](#diff-dialog) opens above the prompt, and you close it when you're done reading.

The panel and the dialog both come from `cc-plugin-diff`, one of the [mods built into Claude Code](/docs/en/plugins/mods/overview#mods-built-into-claude-code). If you disable that mod in `/plugin`, `/diff` opens Claude Code's earlier panel and [diff viewer](/docs/en/keybindings#diff-actions) instead.

In the changes `/diff` reads from git, a submodule appears as a single entry, and only when the commit it points to changes; edits to files inside the submodule don't appear there. The panel and the dialog also offer a view of each turn's edits once Claude has edited files. These turn views come from Claude's file edits rather than from git, so a change Claude makes through a shell command appears only under `Current`, the working-tree view.

### Diff panel

The diff panel lists the changed files with their added and removed line counts, and shows each file's diff under the list. Claude Code refreshes it each time Claude edits a file or runs a shell command. To close the panel, run `/diff` again or click the `✕` in its header.

To use the panel you need:

* [Fullscreen rendering](/docs/en/fullscreen)
* A git repository
* A terminal at least 110 columns wide
* Claude Code v2.1.287 or later

The panel also opens on its own once Claude starts editing files, if your terminal is at least 144 columns wide. After you've opened it yourself with `/diff`, later sessions open it as soon as Claude edits a file in any terminal wide enough to fit it. Close the panel and it stays closed, in this session and later ones, until you run `/diff` again.
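To see where your terminal falls between the two width thresholds, you can use a quick check like this sketch. The function name is hypothetical, and it covers width only, for a panel you haven't yet opened or closed yourself.

```bash theme={null}
# Hypothetical check: width only, ignoring whether you opened or closed the panel before
panel_availability() {
  local cols=$1
  if [ "$cols" -ge 144 ]; then
    echo "opens on its own"
  elif [ "$cols" -ge 110 ]; then
    echo "opens with /diff"
  else
    echo "too narrow"
  fi
}

panel_availability 120   # opens with /diff
```

Run `panel_availability "$(tput cols)"` to check your current terminal.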

While the panel is open, you can:

* **Jump to a file**: click its row in the list. Scroll the panel with the mouse wheel. When the file list itself is too long to fit, scroll it with `Alt+Up` and `Alt+Down`, or `Ctrl+Up` and `Ctrl+Down`.
* **Ask Claude about a file's changes**: in the [`Current` view](#diff-dialog), click the `ask` button at the right of the file's name above its diff. Your next prompt includes that file's diff, and the button reads `asked ✓` until you send that prompt. If you ask about another file, that file's diff replaces the first.
* **Show one turn's edits**: click the `source` picker in the panel's header, then choose a turn with `Up` and `Down` and press `Enter`. Turns are labeled `T1`, `T2`, and so on. The picker appears once Claude has edited files, and `Current` returns you to the working tree.
* **Show the files the panel leaves out**: the list skips test files and generated files, and collapses changes from before this session into one line at the bottom. Click either count line to expand it.
* **Change what the panel compares against**: press `Ctrl+X B` to cycle from this session's changes, to your uncommitted changes as one list, to everything since your branch split from the default branch. Claude Code remembers the choice for each repository.
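Two of those comparisons have rough equivalents in plain git, sketched below. The function names are hypothetical, `main` as the default branch is an assumption, and these commands skip untracked files, so the counts may not match the panel exactly.

```bash theme={null}
# Hypothetical helpers. --numstat prints added and removed line counts per file;
# --ignore-submodules=dirty reports a submodule only when its commit changes.

# Uncommitted changes, as one list
uncommitted_changes() {
  git diff --numstat --ignore-submodules=dirty HEAD
}

# Everything since the branch split from the default branch (assumed: main)
changes_since_branch_point() {
  git diff --numstat --ignore-submodules=dirty "$(git merge-base "${1:-main}" HEAD)"
}
```

The session comparison has no direct git equivalent, because git doesn't know when the session started.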

To rebind the keys that scroll the file list or change the comparison, see [Diff panel actions](/docs/en/keybindings#diff-panel-actions).

During an unfinished merge, rebase, cherry-pick, or revert, the panel keeps showing the changes it last read from git, so it doesn't fill with the operation's incoming changes. It updates at its first refresh after the operation ends, for example when Claude next edits a file.

### Diff dialog

The diff dialog opens as a bordered block above the prompt and lists your changed files with their added and removed line counts. It compares them against `HEAD`, or against whatever you last [chose in the diff panel](#diff-panel) for this repository.

Once Claude has edited files, a `source` picker appears above the list. It offers one turn view, labeled `T1`, `T2`, and so on, for each of your prompts that led Claude to edit files. A turn view shows only that turn's edits, and `Current` returns you to the working tree.

Use these keys in the dialog:

* **`Up` and `Down`**: select a file.
* **`Enter`**: open the selected file's diff. Scroll it with `Up` and `Down`, or `PageUp` and `PageDown`.
* **`Esc`**: return from a file's diff to the list, or close the dialog from the list.
* **`Tab`**: move to the `source` picker, then choose the `Current` view or a turn view with `Up` and `Down` and press `Enter`. In a file's diff in the `Current` view, press `Tab` until the `ask` button is highlighted, then press `Enter` to attach that file's diff to your next prompt.

## Side questions with /btw

Use `/btw` to ask a question about your current work without adding to the conversation history.

```text theme={null}
/btw what was the name of that config file again?
```

Claude sees what's already in the conversation: your messages, its replies, and the tool results it has gathered. You can ask about code Claude has already read, decisions it made earlier, or anything else from the session. In the terminal's dismissible overlay for a local session, Claude also sees your newest 20 `/btw` exchanges until you clear them or exit Claude Code.

For the VS Code extension, see [Side questions in VS Code](#side-questions-in-vs-code).

* **Available while Claude is working**: you can run `/btw` while Claude is processing a response. The side question runs independently and doesn't interrupt the main turn. It sees everything in the conversation so far, except the reply Claude is still writing.
* **No tool access**: side questions answer only from what is already in context.
* **Single response**: there are no follow-up turns in the overlay. To continue the thread, ask another `/btw` question. To continue with full tool access in a local session, press `f` to fork this question and answer into a [background subagent](/docs/en/sub-agents#fork-the-current-conversation).
* **Low cost**: while the conversation's [prompt cache](/docs/en/prompt-caching) is warm, a side question in the overlay about the main conversation costs little beyond the answer itself.

In the overlay, your five newest earlier side questions appear as a dimmed list above the current answer, with a count of any older ones.

To return to the overlay after dismissing it, run `/btw` with no question. The overlay reopens on your most recent exchange.

Once the answer appears, the overlay accepts these keys:

| Key | Action |
| :- | :- |
| `Space`, `Enter`, `Escape` | Dismiss the answer and return to the prompt |
| `Up` / `Down` | Scroll the answer |
| `Shift+Left` / `Shift+Right` | Step between this answer and your earlier `/btw` answers. `Shift+Left` moves to older answers and `Shift+Right` returns toward the current one. `[` and `]` do the same, for terminals that don't report `Shift` with arrow keys. `Tab` / `Shift+Tab` cycle through the same answers. Requires Claude Code v2.1.257 or later |
| `c` | Copy the answer to your clipboard as raw Markdown. Use this instead of mouse selection, which captures the hard-wrapped terminal rendering rather than the source text |
| `f` | Start a [forked subagent](/docs/en/sub-agents#fork-the-current-conversation) that inherits the parent conversation plus this question and answer, so it can continue with full tool access. You stay in the current session and find the fork in the [panel below your prompt](/docs/en/sub-agents#observe-and-steer-running-forks). Available in local sessions only |
| `x` | Clear the list of earlier `/btw` exchanges shown above the current answer |

With the overlay open in an attached [background session](/docs/en/agent-view#attach-to-a-session), press `Left` to detach and return to agent view. The side question keeps running while you're away. The next time you attach to the session, the overlay reopens with the side question, or with its answer. Before v2.1.257, `Left` didn't detach there.

`/btw` sees your full conversation, or the [subagent transcript you have open](#ask-btw-about-a-subagent), but has no tools. A [subagent](/docs/en/sub-agents) has tools and starts from the prompt it receives. A [fork](/docs/en/sub-agents#fork-the-current-conversation) starts from a copy of this conversation. Use `/btw` to ask about what Claude already knows from this session; use a subagent to go find out something new.

### Ask /btw about a subagent

With a [subagent's transcript open](/docs/en/sub-agents#observe-and-steer-running-forks), Claude answers `/btw` from that transcript instead of the main conversation, so you can ask what the subagent did. A later `/btw` from that transcript sees only the side questions you asked from it. Requires Claude Code v2.1.314 or later.

From an [agent team](/docs/en/agent-teams) teammate's transcript, Claude answers from the main conversation.

### Side questions in VS Code

In the [VS Code extension](/docs/en/vs-code-guide#work-with-responses)'s chat panel, `/btw` opens a side question panel rather than an overlay, and you ask follow-up questions there. You need the extension at v2.1.227 or later.

Your side questions form a thread that survives window reloads. Claude Code keeps the newest 20 exchanges and expires stored threads on the [`cleanupPeriodDays`](/docs/en/settings-reference#cleanupperioddays) schedule, as long as it can [safely determine the retention period](/docs/en/claude-directory#cleaned-up-automatically). To clear a thread, click the trash icon in the side question panel.

## Task list

The task list is Claude's to-do checklist: items Claude created to plan multi-step work, with indicators showing what's pending, in progress, or complete. It's separate from the background-task view. To see running shells and subagents, use [`/tasks`](/docs/en/commands#all-commands) instead.

The list fills only in sessions that have the [task-tracking tools](/docs/en/tools-reference#task-tool-availability). To turn them on in a session that doesn't have them by default, start Claude Code with `CLAUDE_CODE_ENABLE_TODO_TOOLS=1` set. When the session has the tools, the task list works as follows:

* Press `Ctrl+T` to toggle the task list view. The display shows up to five tasks at a time. When Claude hasn't created any checklist items yet, the toggle has no visible effect because there's nothing to display
* If you leave the list expanded, Claude Code restores the expanded view the next time you launch into a session that still has tasks, such as with `--resume` or `--continue`
* To see all tasks or clear them, ask Claude directly: "show me all tasks" or "clear all tasks"
* Tasks persist across context compactions, helping Claude stay organized on larger projects
* To share a task list across sessions, set `CLAUDE_CODE_TASK_LIST_ID` to use a named directory in `~/.claude/tasks/`: `CLAUDE_CODE_TASK_LIST_ID=my-project claude`
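To turn the tools on and share a list in one step, you can set both variables at launch. A minimal sketch, with a hypothetical function name:

```bash theme={null}
# Hypothetical wrapper: $1 names the shared task list, the rest goes to claude
claude_with_tasks() {
  local list_id=$1
  shift
  CLAUDE_CODE_ENABLE_TODO_TOOLS=1 CLAUDE_CODE_TASK_LIST_ID="$list_id" claude "$@"
}
```

For example, `claude_with_tasks my-project --continue` continues your last conversation with the `my-project` list.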

## Session recap

When you return to the terminal after stepping away, Claude Code shows a one-line recap of what happened in the session so far. It generates the recap in the background once at least three minutes have passed since the last completed turn and the terminal is unfocused, so the recap is ready when you switch back. Recaps appear only once the session has at least three turns, and never twice in a row.
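All four conditions have to hold at once. The sketch below models them with a hypothetical function.

```bash theme={null}
# Hypothetical model of the automatic recap conditions.
# $1: seconds since the last completed turn   $2: terminal focused (yes/no)
# $3: turns in the session                    $4: would be a second recap
#                                                 in a row (yes/no)
recap_due() {
  [ "$1" -ge 180 ] && [ "$2" = no ] && [ "$3" -ge 3 ] && [ "$4" = no ]
}

recap_due 200 no 4 no && echo "recap"        # recap
recap_due 200 yes 4 no || echo "no recap"    # no recap
```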

Run `/recap` to generate a summary on demand. It runs only when you ask for it yourself. When `/recap` arrives in a message relayed from a Slack, Teams, or project thread, or in a prompt sent by a cloud scheduled task, you get a [notice](/docs/en/errors#recap-only-runs-when-you-ask-for-it-yourself) instead of a recap.

Session recap is on by default for every plan and provider. To turn automatic recaps off, open `/config` and turn off **Session recap**. The automatic recap never appears in non-interactive mode. Claude Code caps both automatic recaps and `/recap` output at 400 characters.

## Keep working briefly past a usage limit

If you reach your claude.ai plan's 5-hour [usage limit](/docs/en/errors#youve-hit-your-session-limit) partway through a task, Claude can keep working briefly to reach a stopping point. That work runs on a wrap-up allowance and counts toward your weekly limit.

While Claude uses the allowance, a line under the prompt starts like this:

```text theme={null}
Usage limit reached · wrapping up · limit resets 3:45pm · clau.de/wrap-up
```

To keep working after the allowance ends, run [`/usage-credits`](/docs/en/costs#add-usage-credits-to-your-subscription) at the Claude Code prompt, or [wait for the reset](#wait-for-a-usage-limit-to-reset). For who is eligible and how often the allowance applies, see [Claude Code Wrap-Up Allowance](https://support.claude.com/en/articles/17040437-claude-code-wrap-up-allowance) in the Help Center.

## Wait for a usage limit to reset

When a claude.ai [usage limit](/docs/en/errors#youve-hit-your-session-limit) stops Claude mid-task, Claude Code waits in the open session and continues the task on its own after the limit resets. Automatic continue is on by default in interactive sessions signed in with a claude.ai subscription, and it requires Claude Code v2.1.234 or later.

While Claude Code waits, the lines at the bottom of the session show when your limit resets and when Claude will continue:

```text theme={null}
Usage limit reached · limit resets 3:45pm
Continuing automatically at 3:45pm · esc to cancel
```

Either line can end with extra text, such as a help link on the first or `/usage-credits to continue now` on the second.

Keep the session open. What happens next depends on how the wait ends:

* **At the reset**: the second line changes to `Continuing shortly · esc to cancel`. Then `Usage limit reset · Continuing automatically` appears in the conversation, and Claude Code prompts Claude to pick the task up where it stopped.
* **After your computer sleeps**: if it sleeps for more than about 30 minutes and the limit resets during that sleep, the first line reads `Your usage limit has reset`. Press `Enter` to continue. After a shorter sleep, or one that ends before the reset, Claude Code continues on its own.
* **Early**: when you finish adding [usage credits](/docs/en/costs#add-usage-credits-to-your-subscription) with `/usage-credits`, sign back in after `/upgrade`, or switch models with `/model` during the wait, Claude Code checks whether usage is available again and continues right away if it is. It doesn't check after an upgrade or purchase you make in a browser on your own. Under [`opusplan`](/docs/en/model-config#opusplan-model-setting) and other model settings that run plan mode on a different model, Claude Code waits for the reset instead.
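The sleep case depends on two conditions that must both hold. A minimal sketch, using the "about 30 minutes" threshold; the function name and the sample times are hypothetical.

```python
from datetime import datetime, timedelta

# The threshold is about 30 minutes.
LONG_SLEEP = timedelta(minutes=30)


def needs_enter(slept_at: datetime, woke_at: datetime, reset_at: datetime) -> bool:
    """Hypothetical check: True if you must press Enter to continue after waking."""
    long_sleep = woke_at - slept_at > LONG_SLEEP
    reset_during_sleep = slept_at <= reset_at <= woke_at
    return long_sleep and reset_during_sleep


def at(hour: int, minute: int) -> datetime:
    """Build a time on one arbitrary sample day."""
    return datetime(2025, 1, 1, hour, minute)


reset = at(15, 45)
print(needs_enter(at(15, 0), at(16, 0), reset))    # True: long sleep across the reset
print(needs_enter(at(15, 35), at(15, 50), reset))  # False: short sleep
print(needs_enter(at(14, 0), at(15, 0), reset))    # False: woke before the reset
```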

In the continued task, Claude Code still asks for [permissions](/docs/en/permissions) as usual, so the task can stop on a prompt while you're away. If the task hits the limit again, the wait starts again.

After three automatic continuations, automatic continue stops and the `Automatic continue stopped after repeated usage-limit hits` notification appears. Run `/rate-limit-options` to choose what to do next. When you send another prompt, or pick a wait from that menu, the count starts over. Automatic continue also stops after three continuations for a [`/goal`](/docs/en/goal) or [session-scoped scheduled task](/docs/en/scheduled-tasks) that runs through several reset windows.
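The three-continuation cap behaves roughly like a counter that your own input resets. This sketch is illustrative: the class and method names are hypothetical.

```python
class AutoContinue:
    """Hypothetical model of the automatic-continue cap."""

    MAX_CONTINUATIONS = 3

    def __init__(self) -> None:
        self.count = 0

    def on_limit_hit(self) -> bool:
        """Return True if the task waits and continues, False if it stops."""
        # After three automatic continuations, automatic continue stops.
        if self.count >= self.MAX_CONTINUATIONS:
            return False
        self.count += 1
        return True

    def on_user_action(self) -> None:
        """Sending a prompt or picking a wait from the menu starts the count over."""
        self.count = 0


auto = AutoContinue()
results = [auto.on_limit_hit() for _ in range(4)]
print(results)  # [True, True, True, False]
auto.on_user_action()
print(auto.on_limit_hit())  # True
```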

### Cancel the wait

To cancel the wait for a usage limit reset, press `Esc` at an empty prompt or press `Ctrl+C`. You can also run [`/rate-limit-options`](/docs/en/commands#all-commands) and pick **Don't continue automatically**. Claude Code confirms with a line that starts `Automatic continue cancelled`.

After you cancel, nothing continues until you send a prompt or run `/rate-limit-options` and pick the row that starts **Wait here, then continue automatically**. Claude Code doesn't start another wait on its own in that reset window; the next reset window starts fresh.

The wait also ends without continuing the task in these cases:

* **You send a prompt**: Claude Code sends your prompt instead of waiting. If your prompt hits the limit too, it stays in the conversation and Claude Code starts the wait again.
* **You exit Claude Code**: the wait doesn't restart when you resume the session.
* **The conversation changes hands**: you switch accounts with `/login`, clear or rewind the conversation, `/resume` another session, pull one with `/teleport`, relaunch with `/tui` or [`/restart`](/docs/en/commands#all-commands), or move the session to Claude Desktop, a background session, or the cloud.
* **The setting turns off, or the reset moves past 24 hours**: this ends only a wait Claude Code started on its own. A wait you picked from `/rate-limit-options` keeps counting down.
* **The continuation is blocked**: a [`UserPromptSubmit` hook](/docs/en/hooks#userpromptsubmit) that blocks the continuation prompt, or a failure before it reaches the model, ends the wait. Claude Code tells you the continuation didn't run. Send a prompt to continue.
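Most of these events end any wait, while two depend on who started it. A minimal sketch of that split, with hypothetical event names standing in for the cases in the list:

```python
# Hypothetical event names, one per documented case.
ENDS_ANY_WAIT = {"cancel", "prompt_sent", "exit", "conversation_changed", "continuation_blocked"}
ENDS_AUTOMATIC_WAIT_ONLY = {"setting_off", "reset_past_24h"}


def wait_ends(event: str, started_automatically: bool) -> bool:
    """Return True if the event ends the wait without continuing the task."""
    if event in ENDS_ANY_WAIT:
        return True
    # A wait picked from /rate-limit-options survives these two events.
    return started_automatically and event in ENDS_AUTOMATIC_WAIT_ONLY


print(wait_ends("setting_off", started_automatically=True))   # True
print(wait_ends("setting_off", started_automatically=False))  # False
```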

### Start a wait yourself

Claude Code doesn't start the wait on its own in these cases:

* **Remote Control and agent team teammate sessions**: a person at that terminal can still start one.
* **A reset more than 24 hours away**: a weekly limit can reset days out.
* **An Opus or Sonnet limit while you run a model outside that family**: your next turn may not hit that limit. [`opusplan`](/docs/en/model-config#opusplan-model-setting) and other model settings that run plan mode on the limited family don't get this exception.

In those cases, and whenever automatic continue is off, Claude Code opens the usage-limit options menu once per reset window when you hit a limit at your own terminal. Pick the row that starts **Wait here, then continue automatically** to start the wait. In a [Remote Control](/docs/en/remote-control) or [agent team](/docs/en/agent-teams) teammate session, run `/rate-limit-options` yourself to open the menu.

Claude Code doesn't offer the wait at all in these cases:

* **Background sessions and `-p` runs**: the menu row isn't available.
* **API keys, cloud providers, and usage-based billing**: usage there is metered per request.
* **An [LLM gateway](/docs/en/llm-gateway#subscriptions-and-gateways) without a saved claude.ai login**: Claude Code offers the wait only while a saved claude.ai login is the active credential.
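Taken together, these rules decide whether the wait starts on its own, needs you to start it, or isn't offered. The following is a sketch under stated assumptions: `LimitHit`, its fields, and the return labels are hypothetical, and the order of the checks is inferred from the text.

```python
from dataclasses import dataclass


@dataclass
class LimitHit:
    """Hypothetical description of the session when the limit hits."""
    background_or_print: bool = False    # Background session or -p run
    subscription_login: bool = True      # claude.ai login active, not metered per request
    remote_or_teammate: bool = False     # Remote Control or agent team teammate
    hours_to_reset: float = 2.0
    next_turn_limited: bool = True       # False for another model family's limit
    auto_continue_on: bool = True


def wait_mode(hit: LimitHit) -> str:
    """Return how the wait becomes available (check order is an assumption)."""
    if hit.background_or_print or not hit.subscription_login:
        return "not offered"
    if hit.remote_or_teammate:
        return "run /rate-limit-options"
    if hit.auto_continue_on and hit.hours_to_reset <= 24 and hit.next_turn_limited:
        return "automatic"
    return "menu opens"


print(wait_mode(LimitHit()))                     # automatic
print(wait_mode(LimitHit(hours_to_reset=72)))    # menu opens
```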

### Turn automatic continue off

In `/config`, turn off **Continue automatically at usage limit**, or set [`autoContinueAtUsageLimit`](/docs/en/settings-reference#autocontinueatusagelimit) to `false` in your user settings. `/config autoContinueAtUsageLimit=false` also works, including with `-p`, but the `key=value` form can't turn it back on, because the setting grants unattended execution.
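To change the setting from a provisioning script, you can edit the user settings file directly. A minimal sketch, assuming your user settings live in `~/.claude/settings.json` and the file holds a plain JSON object; `disable_auto_continue` is a hypothetical helper.

```python
import json
from pathlib import Path

# Assumption: user settings are stored at this path.
USER_SETTINGS = Path.home() / ".claude" / "settings.json"


def disable_auto_continue(path: Path) -> None:
    """Hypothetical helper: set the key to false and keep all other settings."""
    settings = json.loads(path.read_text(encoding="utf-8")) if path.exists() else {}
    settings["autoContinueAtUsageLimit"] = False
    path.parent.mkdir(parents=True, exist_ok=True)
    path.write_text(json.dumps(settings, indent=2) + "\n", encoding="utf-8")
```

Call `disable_auto_continue(USER_SETTINGS)` to apply it. Reading the file before writing it preserves your other settings.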

## PR review status

When you work on a branch with an open pull request, Claude Code displays a clickable PR link in the footer, such as "PR #446". The link's colored underline shows the review state:

* Green: approved
* Yellow: pending review
* Red: changes requested
* Gray: draft

The badge disappears once the pull request merges or closes.
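To predict which color you'll see, you can map the `pr.review_state` field from the [status line](/docs/en/statusline) data onto the colors. `badge_color` is a hypothetical name.

```python
import json
from typing import Optional


def badge_color(data: dict) -> Optional[str]:
    """Mapping from the status line's JSON fields to the underline color."""
    pr = data.get("pr")
    if pr is None:
        return None  # No PR found, or merged or closed: no badge
    colors = {
        "approved": "green",
        "pending": "yellow",
        "changes_requested": "red",
        "draft": "gray",
    }
    # review_state may be absent even when pr is present.
    return colors.get(pr.get("review_state"))


sample = '{"pr": {"number": 446, "review_state": "approved"}}'
print(badge_color(json.loads(sample)))  # green
```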

`Cmd+click` (macOS) or `Ctrl+click` (Windows/Linux) the link to open the pull request in your browser.

The status refreshes as soon as the session successfully runs `git push` or a `gh pr` command that changes the pull request, such as `gh pr create` or `gh pr merge`.

Claude Code renders the badge as a hyperlink even when it can't detect hyperlink support in your terminal. Detection commonly fails over SSH or in tmux. Set [`FORCE_HYPERLINK=0`](/docs/en/env-vars) to render the badge as plain text.

When you set [`CLAUDE_CODE_DISABLE_NONESSENTIAL_TRAFFIC`](/docs/en/env-vars), Claude Code doesn't check pull request or merge request status.

> [!NOTE]
>
> PR status for GitHub repositories needs a GitHub token. Claude Code finds one based on the remote's host:
>
> * **github.com**: `GH_TOKEN` or `GITHUB_TOKEN`, or the token saved by `gh auth login`. Without one, the footer shows `install gh for PR status` when the `gh` CLI isn't installed, or `gh auth login for PR status` when it is
> * **A GitHub Enterprise host set as `GH_HOST`**: `GH_ENTERPRISE_TOKEN` or `GITHUB_ENTERPRISE_TOKEN`, or the token saved by `gh auth login --hostname <host>`. Without one, the footer shows the same hints
> * **Any other GitHub host**: the token saved by `gh auth login --hostname <host>`. Without one, Claude Code shows no badge and no hint
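The token lookup in the note can be sketched as a function that returns whether a token is found and which footer hint, if any, appears. The function and parameter names are hypothetical.

```python
def token_lookup(host, env, gh_logins, gh_installed):
    """Hypothetical model: return (token found, footer hint)."""
    if host == "github.com":
        names = ("GH_TOKEN", "GITHUB_TOKEN")
    elif host == env.get("GH_HOST"):
        names = ("GH_ENTERPRISE_TOKEN", "GITHUB_ENTERPRISE_TOKEN")
    else:
        names = ()  # Any other GitHub host uses only the saved login

    if any(env.get(name) for name in names) or host in gh_logins:
        return True, None

    if not names:
        return False, None  # No badge and no hint
    hint = "gh auth login for PR status" if gh_installed else "install gh for PR status"
    return False, hint


print(token_lookup("github.com", {}, set(), gh_installed=False))
# (False, 'install gh for PR status')
```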

### GitLab merge requests

When you work on a branch with an open GitLab merge request, Claude Code shows a clickable `MR !N` badge in the footer slot that otherwise holds the GitHub PR link. The colored underline shows the merge request's state:

* Green: GitLab reports the merge request as mergeable
* Yellow: any other open state
* Gray: draft

The badge disappears once the merge request merges or closes.

The badge refreshes as soon as the session successfully runs `git push` or a `glab mr` command that changes the merge request, such as `glab mr create` or `glab mr merge`.

To get the badge, you need:

* Claude Code v2.1.234 or later
* A repository remote that points at your GitLab host, either gitlab.com or a self-managed instance
* The [`glab` CLI](https://gitlab.com/gitlab-org/cli) on your `PATH`, authenticated with `glab auth login`

Claude Code ignores `glab`'s token environment variables, such as `GITLAB_TOKEN`, when it checks status, so you get no badge from an exported token alone. Claude Code also looks for `glab` and for its login once per session, so restart Claude Code after you install `glab` or run `glab auth login`.
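The requirements and color rules for the badge can be combined into one check. This is an illustrative sketch: the function and its parameters are hypothetical.

```python
from typing import Optional

MIN_VERSION = (2, 1, 234)


def mr_badge_color(
    version: str,
    remote_is_gitlab: bool,
    glab_on_path: bool,
    glab_logged_in: bool,  # From `glab auth login`; an exported token doesn't count
    is_open: bool,
    state: str,  # Sample labels: "draft", "mergeable", or any other open state
) -> Optional[str]:
    """Hypothetical model: return the underline color, or None for no badge."""
    # Compare versions numerically so that 2.1.1000 sorts after 2.1.234.
    new_enough = tuple(int(part) for part in version.split(".")) >= MIN_VERSION
    if not (new_enough and remote_is_gitlab and glab_on_path and glab_logged_in):
        return None
    if not is_open:
        return None  # Merged or closed
    if state == "draft":
        return "gray"
    return "green" if state == "mergeable" else "yellow"


print(mr_badge_color("2.1.234", True, True, True, True, "mergeable"))   # green
print(mr_badge_color("2.1.234", True, True, False, True, "mergeable"))  # None
```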

## Issue reference links

When Claude mentions an issue as `owner/repo#123`, you can click the reference to open it, as long as your terminal supports hyperlinks. If Claude Code doesn't detect hyperlink support in your terminal, set [`FORCE_HYPERLINK`](/docs/en/env-vars) to `1` to turn the links on, or to `0` to keep references as plain text.

You get a link only for the two-part `owner/repo#123` form. These stay plain text:

* A bare `#123`
* A nested GitLab path such as `group/subgroup/project#123`
* Any reference inside a code span or code block
* Any reference in a reply longer than about 1,000 lines or 100,000 characters

Claude Code takes the link's host from the repository your git remote identifies, not from the repository the reference names:

| Your repository's host | Where `owner/repo#123` links |
| :- | :- |
| github.com or a GitHub Enterprise host | `https://<host>/owner/repo/issues/123` |
| gitlab.com | `https://gitlab.com/owner/repo/-/issues/123` |
| bitbucket.org, codeberg.org, or gitea.com | No link; the reference stays plain text |
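The reference rules and the table can be sketched as a small link builder. The function name and the `enterprise_hosts` parameter are hypothetical. Hosts the table doesn't list and the reply-length cutoff are left out.

```python
import re
from typing import Optional

# Only the two-part owner/repo#123 form gets a link.
REFERENCE = re.compile(r"([^/#]+)/([^/#]+)#(\d+)")


def issue_link(ref, remote_host, enterprise_hosts=(), in_code=False) -> Optional[str]:
    """Hypothetical model: return the URL for a reference, or None for plain text."""
    match = REFERENCE.fullmatch(ref)  # Rejects "#123" and three-part paths
    if match is None or in_code:
        return None
    owner, repo, number = match.groups()
    # The host comes from your git remote, not from the reference.
    if remote_host == "github.com" or remote_host in enterprise_hosts:
        return f"https://{remote_host}/{owner}/{repo}/issues/{number}"
    if remote_host == "gitlab.com":
        return f"https://gitlab.com/{owner}/{repo}/-/issues/{number}"
    if remote_host in ("bitbucket.org", "codeberg.org", "gitea.com"):
        return None  # No link; the reference stays plain text
    raise ValueError("host not listed in the table")


print(issue_link("owner/repo#123", "gitlab.com"))
# https://gitlab.com/owner/repo/-/issues/123
print(issue_link("group/subgroup/project#123", "gitlab.com"))  # None
```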

## See also

* [Skills](/docs/en/skills) - Custom prompts and workflows
* [Checkpointing](/docs/en/checkpointing) - Rewind Claude's edits and restore previous states
* [CLI reference](/docs/en/cli-reference) - Command-line flags and options
* [Settings](/docs/en/settings) - Configuration options
* [Memory management](/docs/en/memory) - Managing CLAUDE.md files