# Customize keyboard shortcuts
Source: https://code.claude.com/docs/en/keybindings

Customize keyboard shortcuts in Claude Code with a keybindings configuration file.

Run `/keybindings` to create or open your configuration file at `~/.claude/keybindings.json`.

## Configuration file

The keybindings configuration file is a JSON object with a `bindings` array. Each entry in the array is a binding block that specifies a context and a map of keystrokes to actions. Map a keystroke to `null` to unbind it.

> [!NOTE]
>
> Changes to the keybindings file are automatically detected and applied without restarting Claude Code.

| Field | Description |
| :- | :- |
| `$schema` | Optional JSON Schema URL for editor autocompletion |
| `$docs` | Optional documentation URL |
| `bindings` | Array of binding blocks by context |

This example binds `Ctrl+E` to open an external editor in the chat context, and unbinds `Ctrl+S`:

```json theme={null}
{
  "$schema": "https://www.schemastore.org/claude-code-keybindings.json",
  "$docs": "https://code.claude.com/docs/en/keybindings",
  "bindings": [
    {
      "context": "Chat",
      "bindings": {
        "ctrl+e": "chat:externalEditor",
        "ctrl+s": null
      }
    }
  ]
}
```

## Contexts

Each binding block specifies a **context** where the bindings apply:

| Context | Description |
| :- | :- |
| `Global` | Applies everywhere in the app |
| `Chat` | Main chat input area |
| `Autocomplete` | Autocomplete menu is open |
| `Settings` | Settings menu |
| `Confirmation` | Permission and confirmation dialogs |
| `Tabs` | Tab navigation components |
| `PermissionPrompt` | Permission prompt you can [report as unwanted](#permission-actions), or a [`Blocked by auto mode` prompt](/docs/en/auto-mode-config#review-denials) |
| `Help` | Help menu is visible |
| `Transcript` | Transcript viewer |
| `HistorySearch` | History search mode (Ctrl+R) |
| `Task` | A task is running in the foreground |
| `ThemePicker` | Theme picker dialog |
| `Attachments` | Image attachment navigation in select dialogs |
| `Footer` | Footer indicator navigation (tasks, teams, diff, artifacts) |
| `MessageSelector` | Rewind and summarize dialog message selection |
| `DiffDialog` | [Diff viewer](#diff-actions) navigation |
| `DiffPanel` | The [diff panel](/docs/en/interactive-mode#diff-panel) is open |
| `ModelPicker` | Model picker (effort level and session-only model selection) |
| `EffortSlider` | Effort slider opened by `/effort` |
| `Select` | Generic select/list components |
| `Plugin` | Plugin dialog (browse, discover, manage) |
| `AbovePrompt` | The [band above the prompt](#above-prompt-actions), or a button in it, has keyboard focus |
| `AbovePromptInput` | An input field in the band above the prompt or in a mod's pane has keyboard focus |
| `AbovePromptSelect` | A select in the band above the prompt or in a mod's pane has keyboard focus |
| `Pane` | A pane drawn by a [mod](/docs/en/plugins/mods/interface#know-which-keys-your-mod-can-receive) has keyboard focus |
| `PaneField` | An input field or select in a mod's pane has keyboard focus |
| `Agents` | [Agent view](/docs/en/agent-view) (`claude agents`) |
| `Scroll` | Conversation scrolling and text selection in fullscreen mode |
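
Because each block applies only in its own context, one key can run different actions in different places. This minimal sketch uses one block per context. The `Meta+E` key is an arbitrary choice for illustration, not a default:

```json theme={null}
{
  "bindings": [
    {
      "context": "Chat",
      "bindings": {
        "meta+e": "chat:externalEditor"
      }
    },
    {
      "context": "ThemePicker",
      "bindings": {
        "meta+e": "theme:editCustom"
      }
    }
  ]
}
```

The defaults reuse keys the same way: `Ctrl+T` is `app:toggleTodos` in `Global` and `theme:toggleSyntaxHighlighting` in `ThemePicker`.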

Before v2.1.205, a `Doctor` context and a `doctor:fix` action existed for the `/doctor` diagnostics screen.

## Available actions

Actions follow a `namespace:action` format, such as `chat:submit` to send a message or `app:toggleTodos` to show or hide Claude's to-do checklist. Each context supports its own set of actions.

### App actions

Actions available in the `Global` context:

| Action | Default | Description |
| :- | :- | :- |
| `app:interrupt` | Ctrl+C | Cancel current operation |
| `app:exit` | Ctrl+D | Exit Claude Code. Press twice within 800ms to confirm |
| `app:redraw` | (unbound) | Force terminal redraw |
| `app:toggleTodos` | Ctrl+T | Toggle visibility of Claude's to-do checklist. This is not the [`/tasks`](/docs/en/commands#all-commands) background-task view |
| `app:toggleTranscript` | Ctrl+O | Toggle verbose transcript |
| `app:openArtifact` | Ctrl+] | Reopen the session's most recent [artifact](/docs/en/artifacts#create-an-artifact) |
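
An action marked (unbound) has no key until you assign one, and moving a default takes two entries: one to unbind the old key and one to bind the new key. This sketch does both, assuming `Meta+R` and `Meta+L` are free in your terminal (both are illustrative choices):

```json theme={null}
{
  "bindings": [
    {
      "context": "Global",
      "bindings": {
        "meta+r": "app:redraw",
        "ctrl+t": null,
        "meta+l": "app:toggleTodos"
      }
    }
  ]
}
```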

### History actions

Actions for navigating command history:

| Action | Default | Description |
| :- | :- | :- |
| `history:search` | Ctrl+R | Open history search |
| `history:previous` | Up | Previous history item |
| `history:next` | Down | Next history item |

### Chat actions

Actions available in the `Chat` context:

| Action | Default | Description |
| :- | :- | :- |
| `chat:cancel` | Escape | Cancel current input |
| `chat:clearInput` | Ctrl+L | Force a full screen redraw, preserving input and conversation |
| `chat:clearScreen` | Cmd+K | Same as `chat:clearInput`. See [Clear the conversation](/docs/en/fullscreen#clear-the-conversation) for how Cmd+K behaves on iTerm2 |
| `chat:killAgents` | Ctrl+X Ctrl+K | Stop all running [background subagents](/docs/en/sub-agents#run-subagents-in-foreground-or-background) in this session and turn off [artifact auto-replies](/docs/en/artifacts#let-claude-reply-to-comments-on-its-own) for the rest of the session. Press the shortcut twice within 3 seconds to confirm. You can press it while a background subagent's permission prompt is open |
| `chat:cycleMode` | Shift+Tab | Cycle permission modes |
| `chat:modelPicker` | Meta+P | Open model picker |
| `chat:increaseEffort` | Shift+Up, Ctrl+X =, Ctrl+X Ctrl+= | Move to the next higher effort level for the current session. See the [shortcut requirements](/docs/en/model-config#change-the-effort-level-with-keyboard-shortcuts) |
| `chat:decreaseEffort` | Shift+Down, Ctrl+X -, Ctrl+X Ctrl+-, Ctrl+X Ctrl+\_ | Move to the next lower effort level for the current session. See the [shortcut requirements](/docs/en/model-config#change-the-effort-level-with-keyboard-shortcuts) |
| `chat:fastMode` | Meta+O | Toggle fast mode |
| `chat:thinkingToggle` | Meta+T | Toggle extended thinking |
| `chat:workflowKeywordToggle` | Meta+W | Dismiss or restore the [`ultracode` keyword](/docs/en/workflows#dismiss-or-turn-off-the-keyword) in the current prompt |
| `chat:submit` | Enter | Submit message |
| `chat:queueSubmit` | Ctrl+X Enter | Submit the message, marked to wait its turn: while Claude is working, Claude Code [queues it](/docs/en/interactive-mode#queue-messages-while-claude-works) and never interrupts the turn. Unlike `chat:submit`, it submits the draft even while an autocomplete suggestion is highlighted. Requires v2.1.247 or later |
| `chat:sendNow` | Ctrl+Enter, Ctrl+X Ctrl+S | Send your [queued messages](/docs/en/interactive-mode#queue-messages-while-claude-works), and your draft with them, right away. [When Claude Code sends what you queued](/docs/en/interactive-mode#when-claude-code-sends-what-you-queued) covers what happens to the turn Claude is working on. When nothing is running, the key submits the draft, and in [shell mode](/docs/en/interactive-mode#shell-mode-with-prefix) it only queues the command. Terminals that don't report extended keys deliver `Ctrl+Enter` as plain `Enter`, so `Ctrl+X Ctrl+S` is the binding that works in any terminal. Requires v2.1.275 or later |
| `chat:newline` | Ctrl+J | Insert a newline without submitting |
| `chat:undo` | Ctrl+\_, Ctrl+Shift+- | Undo last action |
| `chat:externalEditor` | Ctrl+G, Ctrl+X Ctrl+E | Open in external editor. The [agent view dispatch input](/docs/en/agent-view#keyboard-shortcuts) follows this action's single-keystroke bindings too |
| `chat:stash` | Ctrl+S | Stash current prompt |
| `chat:imagePaste` | Ctrl+V (Alt+V on Windows and WSL) | Paste image from clipboard. On WSL, both shortcuts are bound by default |
| `command:<name>` | (unbound) | Run the [command](/docs/en/commands) `/<name>`. For example, `"meta+g": "command:compact"` in a `Chat` block makes `Meta+G` run `/compact` |
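
As one possible setup, this sketch swaps the default submit and newline keys and adds the `/compact` shortcut from the last row of the table. It assumes the Enter key is written as `enter` in the file:

```json theme={null}
{
  "bindings": [
    {
      "context": "Chat",
      "bindings": {
        "enter": "chat:newline",
        "ctrl+j": "chat:submit",
        "meta+g": "command:compact"
      }
    }
  ]
}
```

Binding `chat:submit` to another key in the same block means you still have a way to send a message after `Enter` starts inserting newlines.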

### Autocomplete actions

Actions available in the `Autocomplete` context:

| Action | Default | Description |
| :- | :- | :- |
| `autocomplete:accept` | Tab | Accept suggestion |
| `autocomplete:dismiss` | Escape | Dismiss menu |
| `autocomplete:previous` | Up | Previous suggestion |
| `autocomplete:next` | Down | Next suggestion |

### Confirmation actions

Actions available in the `Confirmation` context:

| Action | Default | Description |
| :- | :- | :- |
| `confirm:yes` | Enter | Confirm action |
| `confirm:no` | Escape | Decline action |
| `confirm:previous` | Up | Previous option |
| `confirm:next` | Down | Next option |
| `confirm:nextField` | Tab | In the `/fast` dialog, turn fast mode on or off |
| `confirm:previousField` | (unbound) | Claude Code doesn't respond to this action, and a `keybindings.json` that names it remains valid |
| `confirm:toggle` | Space | Toggle selection |
| `confirm:cycleMode` | Shift+Tab | On a file permission prompt, close an open [comment field](/docs/en/permissions#add-a-comment-when-you-answer-a-permission-prompt). With no field open, select the option that allows the action for the rest of the session, when the prompt offers that option |

Before v2.1.257, a `confirm:toggleExplanation` action, bound to `Ctrl+E` by default, showed a model-generated explanation of the command on Bash and PowerShell permission prompts.

Dialogs use `confirm:yes` and `confirm:no` to accept and cancel even when they don't ask a yes-or-no question. If you bind a bare letter such as `y` or `n` in this context, the letter also acts on dialogs that never show it as a key. A dialog that shows `y` and `n` as its keys reads those letters itself and needs no binding.

In most dialogs, pressing `Ctrl+C` or `Ctrl+D` twice closes the dialog instead of exiting Claude Code. The hint after the first press says whether the second press closes the dialog or exits. Both keys are [reserved](#reserved-shortcuts) and can't be rebound.

This example binds `y` to `confirm:yes` and `n` to `confirm:no`:

```json theme={null}
{
  "bindings": [
    {
      "context": "Confirmation",
      "bindings": {
        "y": "confirm:yes",
        "n": "confirm:no"
      }
    }
  ]
}
```

With these bindings, `y` and `n` still type as letters while a [text field](#text-fields) has focus.

Before v2.1.280, `y` was also bound to `confirm:yes` and `n` to `confirm:no` by default. If you created your `keybindings.json` with `/keybindings` before v2.1.280, the file lists both bindings and they stay in effect until you delete those two lines.

### Permission actions

Actions for permission dialogs:

| Action | Default | Description |
| :- | :- | :- |
| `permission:toggleDebug` | (unbound) | Claude Code doesn't respond to this action, and a `keybindings.json` that names it remains valid |
| `permissionPrompt:reportUnwanted` | Ctrl+X R, Ctrl+X Ctrl+R | Report a permission prompt as unwanted when it shows the `report unwanted prompt` hint. The prompt still waits for your answer. To rebind this action, use the `PermissionPrompt` context and only letter keys, with Ctrl or Alt on the first key. Requires v2.1.335 or later. The Ctrl+X Ctrl+R default requires v2.1.337 or later |
| `permissionPrompt:allowBlocked` | Ctrl+X Y | Allow the command shown in a [`Blocked by auto mode` prompt](/docs/en/auto-mode-config#review-denials). When the prompt offers `always allow` or `allow for this session`, this action chooses that option. To rebind this action, use the `PermissionPrompt` context, with Ctrl or Alt on the first key. Requires v2.1.345 or later |
| `permissionPrompt:allowBlockedOnce` | Ctrl+X O | Choose the `allow once` option for the command shown in a `Blocked by auto mode` prompt. To rebind this action, use the `PermissionPrompt` context, with Ctrl or Alt on the first key. Requires v2.1.345 or later |
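
This sketch follows the rebinding rules in the table: it uses the `PermissionPrompt` context, puts Ctrl on the first key of each chord, and uses only letter keys. The second keys, `U` and `A`, are illustrative choices, and each action still needs the version listed for it:

```json theme={null}
{
  "bindings": [
    {
      "context": "PermissionPrompt",
      "bindings": {
        "ctrl+x u": "permissionPrompt:reportUnwanted",
        "ctrl+x a": "permissionPrompt:allowBlockedOnce"
      }
    }
  ]
}
```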

### Transcript actions

Actions available in the `Transcript` context:

| Action | Default | Description |
| :- | :- | :- |
| `transcript:toggleShowAll` | Ctrl+E | Toggle showing all content |
| `transcript:exit` | q, Ctrl+C, Escape | Exit transcript view |

`transcript:toggleShowAll` applies in the classic renderer only; in [fullscreen rendering](/docs/en/fullscreen), the transcript viewer doesn't offer a show-all toggle.

### History search actions

Actions available in the `HistorySearch` context:

| Action | Default | Description |
| :- | :- | :- |
| `historySearch:next` | Ctrl+R | Next match |
| `historySearch:accept` | Escape, Tab | Accept selection |
| `historySearch:cancel` | Ctrl+C | Cancel search |
| `historySearch:execute` | Enter | Execute selected command |
| `historySearch:cycleScope` | Ctrl+S | Cycle scope: session, project, everywhere |

`historySearch:accept`, `historySearch:cancel`, and `historySearch:execute` take effect only in the classic renderer's inline search. That search covers prompts from all projects. `historySearch:cycleScope` takes effect only in [fullscreen rendering](/docs/en/fullscreen), where `Ctrl+R` opens a search dialog instead and `Ctrl+S` cycles its scope. In the dialog, `Enter` or `Tab` places the highlighted match in the prompt input and `Esc` cancels.
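
If you use fullscreen rendering and want scope cycling on a different key, a block along these lines should work. `Meta+S` is an illustrative choice:

```json theme={null}
{
  "bindings": [
    {
      "context": "HistorySearch",
      "bindings": {
        "ctrl+s": null,
        "meta+s": "historySearch:cycleScope"
      }
    }
  ]
}
```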

### Task actions

Actions available in the `Task` context:

| Action | Default | Description |
| :- | :- | :- |
| `task:background` | Ctrl+B, Ctrl+X Ctrl+B | Background current task |

### Theme actions

Actions available in the `ThemePicker` context:

| Action | Default | Description |
| :- | :- | :- |
| `theme:toggleSyntaxHighlighting` | Ctrl+T | Toggle syntax highlighting |
| `theme:editCustom` | Ctrl+E | Edit the highlighted [custom theme](/docs/en/terminal-config#create-a-custom-theme) |

### Help actions

Actions available in the `Help` context:

| Action | Default | Description |
| :- | :- | :- |
| `help:dismiss` | Escape | Close help menu |

### Tabs actions

Actions available in the `Tabs` context:

| Action | Default | Description |
| :- | :- | :- |
| `tabs:next` | Tab, Right | Next tab |
| `tabs:previous` | Shift+Tab, Left | Previous tab |

In a tabbed dialog, `tabs:next` and `tabs:previous` switch tabs while the tab row has focus. In some dialogs, such as `/help` and `/sandbox`, the tab-switching keys also work from inside the tab's content.

`Up` and `Down` move focus between the tab row and the tab's content, and a list in the content responds to keys only while it has focus.
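
This sketch adds vi-style `h` and `l` keys for switching tabs. The letters are illustrative, and it assumes the dialogs you use don't already read them for something else:

```json theme={null}
{
  "bindings": [
    {
      "context": "Tabs",
      "bindings": {
        "h": "tabs:previous",
        "l": "tabs:next"
      }
    }
  ]
}
```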

### Attachments actions

Actions available in the `Attachments` context:

| Action | Default | Description |
| :- | :- | :- |
| `attachments:next` | Right | Next attachment |
| `attachments:previous` | Left | Previous attachment |
| `attachments:remove` | Backspace, Delete | Remove selected attachment |
| `attachments:exit` | Down, Escape | Exit attachment navigation |

### Footer actions

Actions available in the `Footer` context:

| Action | Default | Description |
| :- | :- | :- |
| `footer:next` | Right | Next footer item |
| `footer:previous` | Left | Previous footer item |
| `footer:up` | Up, Ctrl+P | Navigate up in footer (deselects at top) |
| `footer:down` | Down, Ctrl+N | Navigate down in footer |
| `footer:openSelected` | Enter | Open selected footer item |
| `footer:clearSelection` | Escape | Clear footer selection |
| `footer:close` | x | Stop the selected [agent](/docs/en/sub-agents#observe-and-steer-running-forks) or [workflow](/docs/en/workflows#manage-runs), or dismiss its row if it's no longer running |
| `footer:dismiss` | (unbound) | Binding a key to this action has no effect, and a `keybindings.json` that names it remains valid. Before v2.1.281, Backspace and Delete were bound to it and dismissed the selected artifact link from the footer |

While a footer item is selected, such as a row in the agent panel below the prompt, `Enter` opens it even when you rebind `Enter` in the `Chat` context to `chat:queueSubmit` or `chat:newline`.

`Chat` bindings on keys the `Footer` context doesn't bind, such as `Shift+Tab` for `chat:cycleMode`, keep working while an item is selected.
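
Since `footer:close` can stop a running agent or workflow, you might prefer a key that is harder to press by accident. This sketch moves it from `x` to `Shift+X`, an illustrative choice:

```json theme={null}
{
  "bindings": [
    {
      "context": "Footer",
      "bindings": {
        "x": null,
        "shift+x": "footer:close"
      }
    }
  ]
}
```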

### Message selector actions

In the message list of the [rewind menu](/docs/en/checkpointing), you move through messages and pick one with the [Select actions](#select-actions) and their default keys. Your `Select` bindings for those actions apply there too. The `MessageSelector` context has no actions or default bindings of its own. Use it to change a key for this list alone, by binding a Select action such as `select:accept` in a `MessageSelector` block.

This example binds `o` to pick the highlighted message in the rewind menu, without changing any other list:

```json theme={null}
{
  "bindings": [
    {
      "context": "MessageSelector",
      "bindings": {
        "o": "select:accept"
      }
    }
  ]
}
```

Before v2.1.283, this list ignored `Select` bindings and had its own actions: `messageSelector:up`, `messageSelector:down`, `messageSelector:top`, `messageSelector:bottom`, and `messageSelector:select`. If your `keybindings.json` binds one of those names, the binding keeps working in this list as the Select action that does the same thing. `Home` and `End` jump to either end of the list; before v2.1.283, keys such as `Shift+K` and `Shift+J` did that by default.
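
To get similar jump keys back for this list alone, you can bind the matching Select actions. This sketch assumes you want `Shift+K` to jump to the first message and `Shift+J` to the last:

```json theme={null}
{
  "bindings": [
    {
      "context": "MessageSelector",
      "bindings": {
        "shift+k": "select:first",
        "shift+j": "select:last"
      }
    }
  ]
}
```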

### Diff actions

These actions reach only Claude Code's earlier diff viewer, which `/diff` opens outside [fullscreen rendering](/docs/en/fullscreen) after you disable the [`cc-plugin-diff` mod](/docs/en/plugins/mods/overview#mods-built-into-claude-code) in `/plugin`. While that mod is enabled, `/diff` opens the [diff dialog](/docs/en/interactive-mode#diff-dialog) instead.

Actions available in the `DiffDialog` context:

| Action | Default | Description |
| :- | :- | :- |
| `diff:dismiss` | Escape | Close diff viewer; from the detail view, returns to the file list instead |
| `diff:previousSource` | Left | Previous diff source |
| `diff:nextSource` | Right | Next diff source |
| `diff:previousFile` | Up, K | Previous file in the file list; scroll up one line in the detail view |
| `diff:nextFile` | Down, J | Next file in the file list; scroll down one line in the detail view |
| `diff:back` | (unbound) | Go back in diff viewer. Escape performs the back action via `diff:dismiss`. The previous default of Left in the detail view was removed in v2.1.203 |

The file list also responds to the [Select actions](#select-actions), through their default keys and your `Select` bindings. `select:previous` and `select:next` move to the previous and next file, and `Enter` opens the selected file's diff through `select:accept`. To change one of those keys for the file list alone, bind the Select action in a `DiffDialog` block.
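
For example, this sketch opens the selected file with `l` and goes back with `h`, without changing any other list. Both letters are illustrative choices:

```json theme={null}
{
  "bindings": [
    {
      "context": "DiffDialog",
      "bindings": {
        "l": "select:accept",
        "h": "diff:back"
      }
    }
  ]
}
```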

Before v2.1.283, the file list ignored `Select` bindings, and `Enter` opened the selected file's diff through a separate `diff:viewDetails` action. If your `keybindings.json` binds `diff:viewDetails`, the binding keeps working in the file list as `select:accept`.

The diff detail view also binds pager-style keys to the standard [scroll actions](#scroll-actions). These bindings are part of the `DiffDialog` context and apply only in the detail view; the `Scroll` context defaults listed under [Scroll actions](#scroll-actions) are unchanged.

| Action | Default | Description |
| :- | :- | :- |
| `scroll:pageUp` | PageUp | Scroll up half a viewport |
| `scroll:pageDown` | PageDown | Scroll down half a viewport |
| `scroll:fullPageUp` | Shift+Space, B | Scroll up a full viewport |
| `scroll:fullPageDown` | Space | Scroll down a full viewport |
| `scroll:top` | G, Home | Jump to the top |
| `scroll:bottom` | Shift+G, End | Jump to the bottom |

### Diff panel actions

Actions for the [diff panel](/docs/en/interactive-mode#diff-panel) that `/diff` opens in fullscreen rendering. `app:cycleDiffBase` is in the `DiffPanel` context, which is active while the panel is open; the others are `Global`.

The built-in [`cc-plugin-diff` mod](/docs/en/plugins/mods/overview#mods-built-into-claude-code) draws this panel and handles `app:cycleDiffBase`, `app:diffFileListUp`, and `app:diffFileListDown`. `app:toggleReplTab`, `app:toggleDiffNoiseFilter`, and `app:toggleDiffPreSession` reach only Claude Code's earlier panel, which `/diff` opens after you disable `cc-plugin-diff` in `/plugin`.

| Action | Default | Description |
| :- | :- | :- |
| `app:toggleReplTab` | (unbound) | Open or close the diff panel |
| `app:cycleDiffBase` | Ctrl+X B | Cycle the panel's comparison base: this session, uncommitted, then branch |
| `app:diffFileListUp` | Ctrl+Up, Meta+Up | Scroll the panel's file list up when it overflows |
| `app:diffFileListDown` | Ctrl+Down, Meta+Down | Scroll the panel's file list down when it overflows |
| `app:toggleDiffNoiseFilter` | (unbound) | Show or hide test and generated files in the panel |
| `app:toggleDiffPreSession` | (unbound) | Expand or collapse the changes from before this session |
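
These actions share the `app:` namespace but belong to two contexts, so rebinding them can take two blocks. In this sketch, `Ctrl+X V`, `Meta+K`, and `Meta+J` are illustrative keys, not defaults:

```json theme={null}
{
  "bindings": [
    {
      "context": "DiffPanel",
      "bindings": {
        "ctrl+x v": "app:cycleDiffBase"
      }
    },
    {
      "context": "Global",
      "bindings": {
        "meta+k": "app:diffFileListUp",
        "meta+j": "app:diffFileListDown"
      }
    }
  ]
}
```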

### Model picker actions

Actions available in the `ModelPicker` context:

| Action | Default | Description |
| :- | :- | :- |
| `modelPicker:decreaseEffort` | Left | Decrease effort level |
| `modelPicker:increaseEffort` | Right | Increase effort level |
| `modelPicker:thisSessionOnly` | s | Apply highlighted model to this session only |

### Effort slider actions

Actions available in the `EffortSlider` context, the slider that opens when you run `/effort` with no arguments. The slider's Enter and Escape keys can't be rebound.

| Action | Default | Description |
| :- | :- | :- |
| `effortSlider:decreaseEffort` | Left | Move the slider to the next lower effort level. Requires v2.1.284 or later |
| `effortSlider:increaseEffort` | Right | Move the slider to the next higher effort level. Requires v2.1.284 or later |
| `effortSlider:toggleUltracode` | Tab | Turn [ultracode](/docs/en/workflows#let-claude-decide-with-ultracode) on or off for this session, when the slider [offers it](/docs/en/model-config#when-ultracode-is-available). Requires v2.1.284 or later |
| `effortSlider:thisSessionOnly` | s | Apply the focused [effort level](/docs/en/model-config#adjust-effort-level) to this session only. Requires v2.1.257 or later |

### Select actions

Actions available in the `Select` context:

| Action | Default | Description |
| :- | :- | :- |
| `select:next` | Down, J, Ctrl+N | Next option |
| `select:previous` | Up, K, Ctrl+P | Previous option |
| `select:pageUp` | PageUp | Move up one page of options |
| `select:pageDown` | PageDown | Move down one page of options |
| `select:first` | Home | First option |
| `select:last` | End | Last option |
| `select:accept` | Enter | Accept selection |
| `select:cancel` | Escape | Cancel selection |

In list panels such as `/skills`, `/mcp`, and `/tasks`, Claude Code applies your `select:pageUp`, `select:pageDown`, `select:first`, and `select:last` bindings. In most other lists, your `select:first` and `select:last` bindings apply, and the PageUp and PageDown keys page through the options.

Before v2.1.280, those other lists ignored Home, End, and your `select:first` and `select:last` bindings.

Before v2.1.283, the `/mcp` tool list paged with fixed PageUp and PageDown keys regardless of your bindings.
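
This sketch adds pager-style jump keys to lists that honor `select:first` and `select:last`. `g` and `Shift+G` are illustrative choices, and it assumes the lists you use don't already read `g` for something else:

```json theme={null}
{
  "bindings": [
    {
      "context": "Select",
      "bindings": {
        "g": "select:first",
        "shift+g": "select:last"
      }
    }
  ]
}
```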

### Plugin actions

Actions available in the `Plugin` context:

| Action | Default | Description |
| :- | :- | :- |
| `plugin:toggle` | Space | Toggle plugin selection |
| `plugin:install` | I | Install selected plugins |
| `plugin:favorite` | F | Favorite the selected plugin so it sorts near the top of the Installed tab |

### Above-prompt actions

Actions for the band above the prompt, the shared strip where [mods](/docs/en/plugins/mods/interface#pick-where-to-draw) draw buttons, input fields, and selects. `abovePrompt:toggle` and `abovePrompt:focus` apply in the `Chat` context. The other actions apply in the [context](#contexts) of whatever has keyboard focus in the band or a pane.

| Action | Default | Description |
| :- | :- | :- |
| `abovePrompt:toggle` | Ctrl+X Ctrl+A | Collapse the band to a one-row hint, or expand it again |
| `abovePrompt:focus` | Ctrl+X Tab | Move keyboard focus into the band, then to each open [pane](#pane-actions), and from the last pane back to the prompt |
| `abovePrompt:next` | Tab | Focus the next control |
| `abovePrompt:previous` | Shift+Tab | Focus the previous control |
| `abovePrompt:press` | Enter | Press the focused button, submit the focused input field, or pick the highlighted option in a select |
| `abovePrompt:leave` | Escape | Return keyboard focus to the prompt |
| `abovePrompt:highlightNext` | Down | Highlight the next option in a focused select |
| `abovePrompt:highlightPrevious` | Up | Highlight the previous option in a focused select |

In the [`AbovePrompt` context](#contexts), Right and Left also run `abovePrompt:next` and `abovePrompt:previous` by default, and Space also runs `abovePrompt:press`.

The `AbovePrompt` context also binds Up, Down, PageUp, PageDown, Home, and End to the [pane scroll actions](#pane-actions) `pane:scrollUp` through `pane:bottom`. To change one of those keys for the band, bind the scroll action in an `AbovePrompt` block.
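
This sketch scrolls the band with `k` and `j`. The letters are illustrative, and it assumes no mod in the band uses them as hotkeys:

```json theme={null}
{
  "bindings": [
    {
      "context": "AbovePrompt",
      "bindings": {
        "k": "pane:scrollUp",
        "j": "pane:scrollDown"
      }
    }
  ]
}
```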

### Pane actions

Actions for a pane drawn by a [mod](/docs/en/plugins/mods/interface#know-which-keys-your-mod-can-receive). The scroll, resize, and close actions apply in the `Pane` [context](#contexts). `pane:close` also applies in the `PaneField` context, so it works while one of the pane's fields has focus. `pane:next` and `pane:previous` apply in the `Global` context while more than one pane is open.

| Action | Default | Description |
| :- | :- | :- |
| `pane:scrollUp` | Up | Scroll the pane up when it has more rows than it can show |
| `pane:scrollDown` | Down | Scroll the pane down when it has more rows than it can show |
| `pane:pageUp` | PageUp | Scroll the pane up a page |
| `pane:pageDown` | PageDown | Scroll the pane down a page |
| `pane:top` | Home | Jump to the top of the pane |
| `pane:bottom` | End | Jump to the bottom of the pane |
| `pane:grow` | Ctrl+X Left, Ctrl+X Up | Give the pane more room: width when it sits beside the transcript, height when it sits above the prompt |
| `pane:shrink` | Ctrl+X Right, Ctrl+X Down | Give the pane less room: width when it sits beside the transcript, height when it sits above the prompt |
| `pane:close` | Ctrl+X X | Close the pane |
| `pane:next` | (unbound) | Show the next open pane |
| `pane:previous` | (unbound) | Show the previous open pane |

The `Pane` context also binds Tab, Shift+Tab, Enter, and Escape to the same [above-prompt actions](#above-prompt-actions) as the band. A pane's input fields and selects use the `AbovePromptInput` and `AbovePromptSelect` contexts. [Keyboard focus and hotkeys](/docs/en/plugins/mods/interface#know-which-keys-your-mod-can-receive) lists what each key does in a pane.
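
`pane:next` and `pane:previous` have no default keys and go in a `Global` block rather than a `Pane` block. This sketch uses `Ctrl+X N` and `Ctrl+X P`, illustrative chords chosen to match the `Ctrl+X` prefix of the resize and close shortcuts:

```json theme={null}
{
  "bindings": [
    {
      "context": "Global",
      "bindings": {
        "ctrl+x n": "pane:next",
        "ctrl+x p": "pane:previous"
      }
    }
  ]
}
```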

### Settings actions

Actions available in the `Settings` context. The `select:accept` and `confirm:no` actions are reused from the [Select](#select-actions) and [Confirmation](#confirmation-actions) contexts with Settings-specific behavior: each setting takes effect as soon as you change it, so Escape closes the panel with your changes saved rather than declining them.

| Action | Default | Description |
| :- | :- | :- |
| `settings:search` | / | Enter search mode |
| `settings:periodDay` | D | Show the last 24 hours in the [`/usage` plan breakdown](/docs/en/costs#plan-usage-breakdown) |
| `settings:periodWeek` | W | Show the last 7 days in the `/usage` plan breakdown |
| `settings:sortByTokens` | T | Toggle sorting the `/skills` list by token count |
| `settings:retry` | R | Retry loading usage data on error |
| `settings:fixUsage` | F | Send your session the [`/usage` recommendations](/docs/en/costs#apply-recommendations-with-the-fix-shortcut) Claude Code can apply, when the `/usage` footer offers a fix. Requires v2.1.305 or later |
| `select:accept` | Enter, Space | Change the selected setting or open its submenu |
| `confirm:no` | Escape | Close the panel. Changes are already saved |

### Agents actions

Actions available in the `Agents` context, which applies in [agent view](/docs/en/agent-view), opened with `claude agents`. Requires v2.1.257 or later.

| Action | Default | Description |
| :- | :- | :- |
| `agents:switchView` | Ctrl+S | Switch [session grouping](/docs/en/agent-view#organize-the-list) between state and directory |
| `agents:togglePin` | Ctrl+T | [Pin or unpin](/docs/en/agent-view#organize-the-list) the selected session |
| `agents:find` | Ctrl+F | Find sessions by name, with the [`n:` filter](/docs/en/agent-view#filter-sessions). Requires v2.1.288 or later |
| `agents:rename` | Ctrl+R | [Rename](/docs/en/agent-view#organize-the-list) the selected session. Requires v2.1.288 or later |
| `agents:previousGroup` | Ctrl+Up, Meta+Up | Jump to the previous [group header](/docs/en/agent-view#organize-the-list). Requires v2.1.288 or later |
| `agents:nextGroup` | Ctrl+Down, Meta+Down | Jump to the next group header. Requires v2.1.288 or later |

While agent view is open, Claude Code uses the `Agents` binding for any key the `Agents` context binds, and it ignores a `Chat` or `Global` binding on the same key. For example, pressing Ctrl+S in agent view switches the session grouping rather than triggering the default `chat:stash`.

The dispatch input's external-editor shortcut isn't an `Agents` action. Agent view follows the `Chat` context's `chat:externalEditor` binding, Ctrl+G by default.

Bindings fire on single keystrokes in agent view, so the Ctrl+X Ctrl+E chord bound to `chat:externalEditor` doesn't open the editor there.
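
To change the editor shortcut in agent view, these rules suggest binding `chat:externalEditor` in a `Chat` block to a single keystroke that the `Agents` context doesn't bind. This sketch uses `Meta+E` as an illustrative key:

```json theme={null}
{
  "bindings": [
    {
      "context": "Chat",
      "bindings": {
        "meta+e": "chat:externalEditor"
      }
    }
  ]
}
```

A key such as `Ctrl+S` wouldn't work for this, because agent view uses its own `agents:switchView` binding for that key.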

### Voice actions

Actions available in the `Chat` context when [voice dictation](/docs/en/voice-dictation) is enabled:

| Action | Default | Description |
| :- | :- | :- |
| `voice:pushToTalk` | Space | Dictate a prompt. Hold or tap depending on `/voice` mode |
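
To dictate with a key other than Space, a `Chat` block like this sketch should work. It assumes the Space key is written as `space` in the file, and `Meta+K` is an illustrative replacement:

```json theme={null}
{
  "bindings": [
    {
      "context": "Chat",
      "bindings": {
        "space": null,
        "meta+k": "voice:pushToTalk"
      }
    }
  ]
}
```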

### Scroll actions

Actions available in the `Scroll` context when [fullscreen rendering](/docs/en/fullscreen) is enabled:

| Action | Default | Description |
| :- | :- | :- |
| `scroll:lineUp` | `wheelup` | Scroll up one line. Mouse wheel scrolling triggers this action |
| `scroll:lineDown` | `wheeldown` | Scroll down one line. Mouse wheel scrolling triggers this action |
| `scroll:pageUp` | PageUp | Scroll up half the viewport height |
| `scroll:pageDown` | PageDown | Scroll down half the viewport height |
| `scroll:top` | Ctrl+Home | Jump to the start of the conversation |
| `scroll:bottom` | Ctrl+End | Jump to the latest message and re-enable auto-follow |
| `scroll:halfPageUp` | (unbound) | Scroll up half the viewport height. Same behavior as `scroll:pageUp`, provided for vi-style rebinds |
| `scroll:halfPageDown` | (unbound) | Scroll down half the viewport height. Same behavior as `scroll:pageDown`, provided for vi-style rebinds |
| `scroll:fullPageUp` | (unbound) | Scroll up the full viewport height |
| `scroll:fullPageDown` | (unbound) | Scroll down the full viewport height |
| `selection:copy` | Ctrl+Shift+C, Cmd+C | Copy the selected text to the clipboard |
| `selection:clear` | (unbound) | Clear the active text selection. Requires v2.1.234 or later |
| `selection:extendLeft` | Shift+Left | Extend the active selection one column left. At an empty prompt with nothing selected, show a cursor in the conversation. Arrow keys move the cursor, and Shift+arrow keys select text. The cursor requires v2.1.348 or later |
| `selection:extendRight` | Shift+Right | Extend the active selection one column right |
| `selection:extendUp` | Shift+Up | Extend the active selection one row up. Scrolls the viewport when the selection reaches the top edge |
| `selection:extendDown` | Shift+Down | Extend the active selection one row down. Scrolls the viewport when the selection reaches the bottom edge |
| `selection:extendLineStart` | Shift+Home | Extend the active selection to the start of the line |
| `selection:extendLineEnd` | Shift+End | Extend the active selection to the end of the line |
| `selection:openLink` | Ctrl+] | Open the link under the cursor that `selection:extendLeft` shows. Requires v2.1.348 or later |
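
This sketch approximates vi-style half-page scrolling. vi uses `Ctrl+U` and `Ctrl+D`, but `Ctrl+D` is reserved and can't be rebound, so the example substitutes `Meta+U` and `Meta+D` as illustrative keys. It assumes you don't rely on them for editing the prompt:

```json theme={null}
{
  "bindings": [
    {
      "context": "Scroll",
      "bindings": {
        "meta+u": "scroll:halfPageUp",
        "meta+d": "scroll:halfPageDown"
      }
    }
  ]
}
```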

## Keystroke syntax

### Modifiers

Use modifier keys with the `+` separator:

* `ctrl` or `control` - Control key
* `shift` - Shift key
* `alt`, `opt`, `option`, or `meta` - Alt key on Windows and Linux, Option key on macOS
* `cmd`, `command`, `super`, or `win` - Command key on macOS, Windows key on Windows, Super key on Linux

The `cmd` group is only detected in terminals that report the Super modifier, such as those supporting the Kitty keyboard protocol or xterm's `modifyOtherKeys` mode. Most terminals do not send it, so use `ctrl` or `meta` for bindings you want to work everywhere.

For example:

```text theme={null}
ctrl+k          Ctrl + K
shift+tab       Shift + Tab
meta+p          Option + P on macOS, Alt + P elsewhere
ctrl+shift+c    Multiple modifiers
```
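
Because many terminals never report the `cmd` modifier, one option is to bind the same action twice: once on `cmd` and once on a portable modifier. This is a minimal sketch, and the choice of `e` as the key is illustrative.

```json theme={null}
{
  "bindings": [
    {
      "context": "Chat",
      "bindings": {
        "cmd+e": "chat:externalEditor",
        "meta+e": "chat:externalEditor"
      }
    }
  ]
}
```

In a terminal that doesn't send Super, the `cmd+e` entry shouldn't fire, and `meta+e` remains as the fallback.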

### Uppercase letters

Claude Code parses key names case-insensitively, so `K` is the same binding as `k` and `ctrl+K` is the same as `ctrl+k`. To bind Shift and a letter, write `shift+k`.
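
As a minimal sketch, this binds Alt+Shift+N (Option+Shift+N on macOS) by spelling out `shift`. The key choice is illustrative and assumes your terminal reports that combination.

```json theme={null}
{
  "bindings": [
    {
      "context": "Chat",
      "bindings": {
        "meta+shift+n": "chat:newline"
      }
    }
  ]
}
```

Writing `meta+N` instead would be parsed as `meta+n`, with no Shift.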

### Non-US keyboard layouts

Write the key names in Ctrl shortcuts as Latin characters, even when your active keyboard layout types non-Latin characters.

How Claude Code matches the key you press to a binding depends on the kind of layout:

* Under a non-Latin layout such as Cyrillic, matching depends on the terminal. If the terminal uses the Kitty keyboard protocol and reports the key's US-layout position, Claude Code matches Ctrl shortcuts by that position: with a Russian layout active, pressing Ctrl and the physical W key triggers `ctrl+w`. If the terminal doesn't report the position, Claude Code matches whatever the terminal sends for the keypress: an ASCII control code triggers the Latin shortcut, and a keypress that arrives as the Cyrillic character matches no binding
* Under layouts that rearrange Latin letters, such as AZERTY, Claude Code matches the letter that the key types, so pressing Ctrl and the key labeled A triggers `ctrl+a`
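
As a minimal sketch for a Russian layout, where the physical E key types `у`, write the binding with the Latin `e`. The key and action pairing is illustrative.

```json theme={null}
{
  "bindings": [
    {
      "context": "Chat",
      "bindings": {
        "ctrl+e": "chat:externalEditor"
      }
    }
  ]
}
```

This binding should fire on Ctrl plus the physical E key when the terminal reports the key's US-layout position or sends the ASCII control code. On AZERTY, the same entry matches the key labeled E.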

### Chords

Chords are sequences of keystrokes separated by spaces:

```text theme={null}
ctrl+k ctrl+s   Press Ctrl+K, release, then Ctrl+S
```

Press each keystroke within 3 seconds of the one before it. If you wait longer, Claude Code cancels the chord and shows a brief notice saying so.
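
In the configuration file, a chord is a single key string with a space between its keystrokes. This is a minimal sketch, and the `ctrl+k ctrl+e` chord is an illustrative choice, not a default.

```json theme={null}
{
  "bindings": [
    {
      "context": "Chat",
      "bindings": {
        "ctrl+k ctrl+e": "chat:externalEditor"
      }
    }
  ]
}
```

With this binding in place, `ctrl+k` becomes a chord prefix in `Chat`, so pick a first keystroke you don't rely on by itself.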

### Special keys

* `escape` or `esc` - Escape key
* `enter` or `return` - Enter key
* `tab` - Tab key
* `space` - Space bar
* `up`, `down`, `left`, `right` - Arrow keys
* `pageup`, `pagedown` - Page Up and Page Down keys
* `home`, `end` - Home and End keys
* `backspace`, `delete` - Backspace and Delete keys
* `wheelup`, `wheeldown` - Mouse wheel scroll events
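
Special key names combine with modifiers the same way letters do. This minimal sketch binds Alt+Enter (Option+Enter on macOS) to insert a newline. The key choice is illustrative and assumes your terminal reports that combination.

```json theme={null}
{
  "bindings": [
    {
      "context": "Chat",
      "bindings": {
        "meta+enter": "chat:newline"
      }
    }
  ]
}
```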

## Unbind default shortcuts

To unbind a default shortcut, map its keystroke to `null` instead of an action name:

```json theme={null}
{
  "bindings": [
    {
      "context": "Chat",
      "bindings": {
        "ctrl+s": null
      }
    }
  ]
}
```

This also works for chord bindings. Unbinding every chord that shares a prefix frees that prefix for use as a single-key binding. A chord in any active context keeps its prefix reserved, so you must unbind each chord in the context that defines it.

Claude Code binds these default chords on the `ctrl+x` prefix, by context:

* `Chat`: `ctrl+x ctrl+k`, `ctrl+x ctrl+e`, `ctrl+x enter`, `ctrl+x ctrl+a`, `ctrl+x ctrl+s`, `ctrl+x tab`, `ctrl+x ctrl+=`, `ctrl+x ctrl+-`, `ctrl+x ctrl+_`, `ctrl+x =`, and `ctrl+x -`
* `Task`: `ctrl+x ctrl+b`
* `PermissionPrompt`: `ctrl+x r` in v2.1.335 or later, `ctrl+x ctrl+r` in v2.1.337 or later, and `ctrl+x y` and `ctrl+x o` in v2.1.345 or later
* `DiffPanel`: `ctrl+x b`
* `Pane`: `ctrl+x left`, `ctrl+x right`, `ctrl+x up`, `ctrl+x down`, and `ctrl+x x`
* `PaneField`: `ctrl+x x`

Some of these chords require a minimum version:

* `ctrl+x enter`: v2.1.247 or later
* `ctrl+x b`, `ctrl+x ctrl+a`, and `ctrl+x tab`: v2.1.260 or later
* `ctrl+x ctrl+s`: v2.1.275 or later

To reclaim `ctrl+x` itself as a single-key binding, unbind all of these chords, then bind `ctrl+x` to an action. This example binds it to `chat:newline`:

```json theme={null}
{
  "bindings": [
    {
      "context": "Task",
      "bindings": {
        "ctrl+x ctrl+b": null
      }
    },
    {
      "context": "PermissionPrompt",
      "bindings": {
        "ctrl+x r": null,
        "ctrl+x ctrl+r": null,
        "ctrl+x y": null,
        "ctrl+x o": null
      }
    },
    {
      "context": "DiffPanel",
      "bindings": {
        "ctrl+x b": null
      }
    },
    {
      "context": "Pane",
      "bindings": {
        "ctrl+x left": null,
        "ctrl+x right": null,
        "ctrl+x up": null,
        "ctrl+x down": null,
        "ctrl+x x": null
      }
    },
    {
      "context": "PaneField",
      "bindings": {
        "ctrl+x x": null
      }
    },
    {
      "context": "Chat",
      "bindings": {
        "ctrl+x ctrl+k": null,
        "ctrl+x ctrl+e": null,
        "ctrl+x enter": null,
        "ctrl+x ctrl+a": null,
        "ctrl+x ctrl+s": null,
        "ctrl+x tab": null,
        "ctrl+x ctrl+=": null,
        "ctrl+x ctrl+-": null,
        "ctrl+x ctrl+_": null,
        "ctrl+x =": null,
        "ctrl+x -": null,
        "ctrl+x": "chat:newline"
      }
    }
  ]
}
```

If you unbind some but not all chords on a prefix, pressing the prefix still enters chord-wait mode for the remaining bindings.
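
This minimal sketch shows the partial case. It unbinds only `ctrl+x ctrl+e`, chosen here for illustration, and leaves the other `ctrl+x` chords in place.

```json theme={null}
{
  "bindings": [
    {
      "context": "Chat",
      "bindings": {
        "ctrl+x ctrl+e": null
      }
    }
  ]
}
```

With this file, pressing Ctrl+X at the prompt should still wait for a second keystroke, because chords such as `ctrl+x ctrl+k` remain bound.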

## Reserved shortcuts

These shortcuts cannot be rebound:

| Shortcut | Reason |
| :- | :- |
| Ctrl+C | Hardcoded interrupt/cancel |
| Ctrl+D | Hardcoded exit |
| Ctrl+M | Claude Code always receives it as Enter |
| Ctrl+\[ | Claude Code always receives it as Escape. In terminals that use the Kitty keyboard protocol, this requires v2.1.242 or later |
| Ctrl+I | Claude Code always receives it as Tab |
| Ctrl+H | Sends the ASCII backspace byte. [How Claude Code reads it on Windows](/docs/en/terminal-config#fix-backspace-deleting-a-whole-word-on-windows) depends on your terminal and the [`CLAUDE_CODE_BS_AS_CTRL_BACKSPACE`](/docs/en/env-vars) environment variable |
| Caps Lock | Not delivered to terminal applications |

## Terminal conflicts

Some shortcuts can conflict with terminal multiplexers or Unix job control:

| Shortcut | Conflict |
| :- | :- |
| Ctrl+B | tmux prefix (press twice to send) |
| Ctrl+A | GNU Screen prefix |
| Ctrl+Z | Unix process suspend (SIGTSTP) |
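
If a multiplexer intercepts a key you need, one workaround is to bind the same action to a key it leaves alone. This minimal sketch assumes that Ctrl+B runs an action named `task:background` in the `Task` context, so confirm the name in the action tables. The `meta+b` key is an illustrative choice.

```json theme={null}
{
  "bindings": [
    {
      "context": "Task",
      "bindings": {
        "meta+b": "task:background"
      }
    }
  ]
}
```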

## Text fields

If you bind a bare letter, digit, or Space, you can still type that character in a text field inside a dialog or panel. One such field is the `Other` answer to a question Claude asks. While the field has focus, a printable key you press without Ctrl, Alt, or Cmd goes to the field, and Claude Code doesn't match it against your bindings.

These keys still run their bindings while the field has focus:

* Keys that don't type a character, such as Enter, Escape, Tab, and the arrow keys
* Any key pressed with Ctrl, Alt, or Cmd
* The second keystroke of a [chord](#chords) already in progress

At the main prompt, Claude Code matches every key against the active contexts, such as `Chat`, and types the key only when no binding takes it.
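
This minimal sketch shows the difference between a bare key and a modified key. Both entries use `select:cancel` in the `Select` context, and the `q` keys are illustrative choices.

```json theme={null}
{
  "bindings": [
    {
      "context": "Select",
      "bindings": {
        "q": "select:cancel",
        "ctrl+q": "select:cancel"
      }
    }
  ]
}
```

While the `Other` field of a question where you select one option has focus, pressing `q` should type the letter, and pressing Ctrl+Q should still run the binding.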

## Vim mode interaction

When you enable vim mode with the Editor mode setting in `/config`, keybindings and vim mode operate independently:

* **Vim mode** works at the text input level: cursor movement, modes, and motions
* **Keybindings** handle actions at the component level, such as toggling todos or submitting a message
* The Escape key in vim mode switches from INSERT to NORMAL mode; it doesn't trigger `chat:cancel`
* Most Ctrl+key shortcuts pass through vim mode to the keybinding system
* Vim keys aren't remappable through the keybindings file. To map a two-key INSERT-mode sequence such as `jj` to Escape, use the [`vimInsertModeRemaps`](/docs/en/interactive-mode#remap-insert-mode-key-sequences) setting
* In vim NORMAL mode, `?` shows the help menu
* In vim NORMAL mode, `/` opens history search, the same as Ctrl+R in standard mode

In vim mode, Escape doesn't immediately cancel a question from its `Other` row. Except in [screen reader mode](/docs/en/accessibility), the row starts in INSERT mode each time you focus it. Pressing Escape in the row switches it to NORMAL mode or drops a half-typed vim command. Press Escape again in NORMAL mode to cancel the question.

### Cancel a question with one key press

To cancel a question with one key press in vim mode, bind another key to `select:cancel` in the `Select` context. You can cancel this way from the `Other` row of a question where you select one option. In [screen reader mode](/docs/en/accessibility) or in a question where you can select several options, the bound key doesn't cancel, so cancel with Escape instead.

Pick a key that you press with Ctrl or Alt. A bare letter or digit [goes to the `Other` row](#text-fields) instead and doesn't reach your bindings. For example, to bind `Ctrl+Q`, add this to `~/.claude/keybindings.json`:

```json theme={null}
{
  "bindings": [
    {
      "context": "Select",
      "bindings": {
        "ctrl+q": "select:cancel"
      }
    }
  ]
}
```

After you save the file, press `Ctrl+Q` in the `Other` row of a question where you select one option. The question closes whether the row is in INSERT or NORMAL mode.

## Validation

Claude Code validates your keybindings and writes a warning to the debug log for:

* Invalid JSON
* Misspelled modifiers, such as `ctl+k`. Claude Code ignores the whole binding. Correct the modifier, in this case to `ctrl+k`.
* A space next to `+` in a key string, such as `ctrl+ k`. Claude Code reads the string as a [chord](#chords) of `ctrl+` followed by `k`. No keypress matches `ctrl+` on its own, so the binding never fires. Remove the space.
* Invalid context names
* Unknown action names, such as a typo of a registered action. Claude Code skips the binding and keeps any default binding for that key in effect.
* Reserved shortcut conflicts
* Duplicate bindings in the same context

Start Claude Code with [`--debug`](/docs/en/cli-reference#cli-flags) to see these warnings.
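
As a minimal sketch, this file is valid JSON but contains three of the mistakes listed above: a misspelled modifier, a space next to `+`, and a misspelled action name. The key choices are illustrative.

```json theme={null}
{
  "bindings": [
    {
      "context": "Chat",
      "bindings": {
        "ctl+k": "chat:newline",
        "ctrl+ e": "chat:externalEditor",
        "ctrl+j": "chat:newlne"
      }
    }
  ]
}
```

The corrected version fixes the modifier, removes the space, and spells the action name in full:

```json theme={null}
{
  "bindings": [
    {
      "context": "Chat",
      "bindings": {
        "ctrl+k": "chat:newline",
        "ctrl+e": "chat:externalEditor",
        "ctrl+j": "chat:newline"
      }
    }
  ]
}
```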