# Output styles
Source: https://code.claude.com/docs/en/output-styles

Change Claude Code's role, tone, and response format with a built-in output style such as Concise or Explanatory, or write a custom style.

An output style is a set of instructions that sets Claude's role, tone, and response format for every response in a session. Claude Code includes four built-in styles besides its default, and you can write your own.

Use an output style to change the way Claude responds and works with you for a whole session, so you don't repeat the request in each prompt. For example, a built-in style can make responses shorter, add an explanation of each change, or have Claude start work without asking routine questions. A custom style can also turn Claude into something other than a software engineer, such as a writing assistant or a data analyst.

* To use a built-in style, pick one from the [built-in output styles](#built-in-output-styles) and [switch to it](#change-your-output-style).
* To write your own instructions, [create a custom output style](#create-a-custom-output-style).

> [!NOTE]
>
> An output style gives Claude instructions to follow. It doesn't guarantee that something always happens or never happens. Some needs fit a different feature:
>
> * For what Claude should know about your project, use [CLAUDE.md](/docs/en/memory).
> * For something that has to happen every time, such as formatting after each edit or blocking a command, use a [hook](/docs/en/hooks-guide).
> * For skills, subagents, and the other options, see [Choose between an output style and other features](#choose-between-an-output-style-and-other-features).

## Built-in output styles

Claude Code starts in the [**Default**](#default) style, its standard instructions for completing software engineering tasks. Each of the four other built-in styles keeps those instructions and adds its own.

This table shows what each style changes about a session and when it fits:

| Style | What changes | Use it when |
| :- | :- | :- |
| [Proactive](#proactive) | Claude starts work right away and makes reasonable assumptions rather than asking about routine decisions | You want Claude to keep working through routine decisions, and you'll correct course if an assumption is wrong |
| [Concise](#concise) | Responses lead with the result and leave out preamble, narration, and recaps | Default responses are longer than you want |
| [Explanatory](#explanatory) | Claude adds short `Insight` blocks that explain the choices behind the code it writes | You're getting to know a codebase or want the reasoning along with the change |
| [Learning](#learning) | Claude explains its choices and leaves small pieces of code for you to write yourself | You want hands-on coding practice while the task still gets done |

### Default

Default means no output style is selected. Claude Code adds no style instructions, and Claude works from Claude Code's standard system prompt, which is written for software engineering tasks.

`default` appears in the `/output-style` list with the other styles, so you [select it the same way](#change-your-output-style).

### Proactive

In the Proactive style, Claude starts implementing as soon as you send a task. It makes reasonable assumptions about routine decisions rather than stopping to ask, and it doesn't switch to plan mode unless you ask for a plan. You can redirect it at any point.

The style's instructions also tell Claude to check with you in the conversation before an action that deletes data or changes a shared or production system. That check is an instruction Claude follows and is separate from permission prompts.

Switching to the Proactive style doesn't change your [permission mode](/docs/en/permission-modes). Your permission mode still decides which tool calls run without asking you, so permission prompts appear the same way they did before you switched.

### Concise

In the Concise style, the first sentence of a response states what happened or what the answer is. Claude leaves out the lead-in, the step-by-step narration, and the closing recap, and answers a simple question in one to three sentences. It does the engineering work as thoroughly as in the Default style.

Claude still writes at full length in these cases:

* **Anything you ask for**: when you ask for an explanation or more detail, Claude answers in full.
* **Anything you need in order to act safely**: error reports, failing test output, security warnings, and confirmations for destructive actions keep their complete content.

### Explanatory

In the Explanatory style, Claude does the task as it would in the Default style and adds short explanations of the reasoning behind its choices. Each explanation appears in the conversation, before or after the code it's about, in a block labeled `Insight`.

An `Insight` block carries two or three points about your codebase or the code Claude wrote, such as this one after adding an API endpoint:

```text
★ Insight ─────────────────────────────────────
- Every route in this repo goes through the withAuth wrapper, so the new endpoint gets session checks without its own middleware.
- Rate limits are set per route in limits.ts, which is why this change adds an entry there rather than a global default.
─────────────────────────────────────────────────
```

### Learning

In the Learning style, Claude adds the same `Insight` blocks as the [Explanatory style](#explanatory) and also asks you to write some of the code. Claude handles routine implementation itself. When it reaches a piece with a real design decision, such as error handling, a data structure, or business logic with more than one valid approach, it leaves a few lines for you.

Claude marks the spot with a `TODO(human)` comment in the file, then sends a request that says what's already built, what to write, and what to weigh:

```text
● Learn by Doing

Context: The upload form is in place and calls validateFile() before accepting a file. Size and type checks work for images, but the switch statement has no handling for documents yet.

Your Task: In upload.js, implement the case "document" branch inside validateFile(). Look for TODO(human).

Guidance: Decide on a size limit for documents and whether the file extension has to match the MIME type. Return {valid: boolean, error?: string}.
```

Claude then stops and waits. Write your code at the `TODO(human)` comment and tell Claude when you're done. Claude responds with one `Insight` about your code and continues the task.
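
If you lose track of the spot Claude left for you, a plain text search for the marker finds it. This is a minimal sketch: the `find_markers` helper, the skipped directory names, and the sample file contents are illustrative assumptions, not part of Claude Code.

```python
import tempfile
from pathlib import Path

MARKER = "TODO(human)"
SKIP_DIRS = {".git", "node_modules"}  # Assumption: directories not worth scanning


def find_markers(root):
    """Hypothetical helper: list (relative path, line number, text) per marker."""
    root = Path(root)
    hits = []
    for path in sorted(root.rglob("*")):
        relative = path.relative_to(root)
        if not path.is_file() or SKIP_DIRS.intersection(relative.parts):
            continue
        try:
            text = path.read_text(encoding="utf-8")
        except (UnicodeDecodeError, OSError):
            continue  # Skip binary or unreadable files
        for number, line in enumerate(text.splitlines(), start=1):
            if MARKER in line:
                hits.append((relative.as_posix(), number, line.strip()))
    return hits


# Demo against a throwaway directory with an illustrative upload.js
with tempfile.TemporaryDirectory() as tmp:
    Path(tmp, "upload.js").write_text(
        'case "document":\n  // TODO(human)\n', encoding="utf-8"
    )
    print(find_markers(tmp))  # [('upload.js', 2, '// TODO(human)')]
```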

## Change your output style

Pick a style with the `/output-style` command, a menu, or a settings file. The command and both menus save your choice to `.claude/settings.local.json` at the [local project level](/docs/en/settings).

* **`/output-style` command**: run `/output-style <style>` to switch, for example `/output-style concise`. With no argument, the command lists the styles you can pick and marks the current one.

  The command also works in [non-interactive mode](/docs/en/headless) and Agent SDK sessions, and from the mobile app or web via [Remote Control](/docs/en/remote-control#limitations), where you can list and select only [built-in styles](#built-in-output-styles). Requires Claude Code v2.1.269 or later.
* **Terminal menu**: run `/config` and select **Output style** to pick a style from a menu.
* **VS Code extension**: open the [command menu](/docs/en/vs-code-settings#command-menu) with `/` and select **Output styles** to pick a style, including your custom styles. Requires Claude Code v2.1.257 or later.
* **Desktop app**: set the `outputStyle` field in a settings file such as `.claude/settings.local.json`, the same file the terminal menu writes. When you run `/config` in the Desktop app, Claude Code [opens **Settings > Code** or **Settings > Claude Code**](/docs/en/desktop#what’s-not-available-in-desktop) rather than a menu.

To set a style without the menu, edit the `outputStyle` field directly in a settings file:

```json
{
  "outputStyle": "Explanatory"
}
```

In the `outputStyle` field, match the letter case of the style's name, such as `Proactive`, `Concise`, `Explanatory`, or `Learning`. The `/output-style` command ignores case.
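
If you script this edit, keep the file's other keys and write the name in the right case. This is a minimal sketch, assuming the settings file is plain JSON; `set_output_style` is a hypothetical helper, not a Claude Code API.

```python
import json
import tempfile
from pathlib import Path

BUILT_IN = ("Proactive", "Concise", "Explanatory", "Learning")


def set_output_style(settings_path, style):
    """Hypothetical helper: set outputStyle and preserve every other key."""
    # Fix the case of built-in names; write any other name exactly as given
    canonical = {name.lower(): name for name in BUILT_IN}.get(style.lower(), style)
    path = Path(settings_path)
    # Assumption: an existing file holds a plain JSON object
    settings = json.loads(path.read_text(encoding="utf-8")) if path.exists() else {}
    settings["outputStyle"] = canonical
    path.parent.mkdir(parents=True, exist_ok=True)
    path.write_text(json.dumps(settings, indent=2) + "\n", encoding="utf-8")
    return settings


# Demo in a throwaway directory so no real settings change
with tempfile.TemporaryDirectory() as tmp:
    target = Path(tmp, ".claude", "settings.local.json")
    print(set_output_style(target, "concise"))  # {'outputStyle': 'Concise'}
```

Custom style names pass through unchanged, so you still need to match their case yourself.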

To make a style your default across projects, set `outputStyle` in `~/.claude/settings.json`. A project's own settings files [take precedence](/docs/en/settings#settings-precedence) over that value.
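
The lookup can be modeled as taking the first file that sets the field. This simplified sketch assumes the order local project file, shared project file (`.claude/settings.json`), then user file, and it ignores any other settings source. The `configured_style` helper is hypothetical.

```python
import json
import tempfile
from pathlib import Path


def configured_style(project_dir, home_dir):
    """Hypothetical helper: return the first outputStyle found, or None."""
    # Assumption: highest precedence first; other sources are not modeled
    candidates = (
        Path(project_dir, ".claude", "settings.local.json"),
        Path(project_dir, ".claude", "settings.json"),
        Path(home_dir, ".claude", "settings.json"),
    )
    for path in candidates:
        if path.is_file():
            style = json.loads(path.read_text(encoding="utf-8")).get("outputStyle")
            if style:
                return style
    return None  # No file selects a style


def write_json(path, data):
    """Create parent directories, then write data as JSON."""
    path.parent.mkdir(parents=True, exist_ok=True)
    path.write_text(json.dumps(data), encoding="utf-8")


with tempfile.TemporaryDirectory() as tmp:
    project, home = Path(tmp, "project"), Path(tmp, "home")
    write_json(home / ".claude" / "settings.json", {"outputStyle": "Concise"})
    print(configured_style(project, home))  # Concise
    write_json(project / ".claude" / "settings.local.json", {"outputStyle": "Learning"})
    print(configured_style(project, home))  # Learning
```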

When you switch styles mid-session, Claude uses the new style starting with your next message. For what that first message costs in prompt caching, see [Changing output style](/docs/en/prompt-caching#changing-output-style). Before v2.1.251, the new style applied only after you ran `/clear` or started a new session.

## Create a custom output style

A custom output style is a Markdown file: frontmatter for metadata, then the instructions for Claude.

In the VS Code extension, you can also create the file from the [**Output styles** menu](/docs/en/vs-code-settings#command-menu) rather than writing it yourself. This requires Claude Code v2.1.261 or later.

**1. Create a Markdown file**

Save the file in the directory for one of three levels. The file name becomes the style name unless you set `name` in the frontmatter.

* User: `~/.claude/output-styles`
* Project: `.claude/output-styles`
* Managed policy: `.claude/output-styles` inside the [managed settings directory](/docs/en/managed-settings#delivery-mechanisms)

Project output styles load from every `.claude/output-styles/` between the working directory and the repository root. When more than one of these nested directories defines a style with the same name, Claude Code uses the one closest to the working directory.
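
One way to picture this rule is a walk from the working directory up to the repository root, where the first file seen for a name wins. This sketch assumes style files end in `.md` and uses the file name without its extension as the style name, ignoring any `name` frontmatter. The `project_styles` helper and the sample paths are hypothetical.

```python
import tempfile
from pathlib import Path


def project_styles(cwd, repo_root):
    """Hypothetical helper: map each style name to its nearest defining file."""
    # Assumption: cwd is repo_root itself or a directory inside it
    cwd, repo_root = Path(cwd).resolve(), Path(repo_root).resolve()
    styles = {}
    for directory in (cwd, *cwd.parents):
        style_dir = directory / ".claude" / "output-styles"
        if style_dir.is_dir():
            for file in sorted(style_dir.glob("*.md")):
                # setdefault keeps the first entry, which is the closest one
                styles.setdefault(file.stem, file)
        if directory == repo_root:
            break  # Don't look above the repository root
    return styles


with tempfile.TemporaryDirectory() as tmp:
    repo = Path(tmp).resolve()
    app = repo / "packages" / "app"
    # Define a style named "terse" at both the root and the nested package
    for base in (repo, app):
        (base / ".claude" / "output-styles").mkdir(parents=True)
        (base / ".claude" / "output-styles" / "terse.md").write_text("Be brief.\n")
    winner = project_styles(app, repo)["terse"]
    print(winner.relative_to(repo).as_posix())
    # packages/app/.claude/output-styles/terse.md
```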

**2. Add frontmatter and instructions**

Decide whether to keep Claude Code's software engineering instructions. Set `keep-coding-instructions: true` if you're changing how Claude communicates but still want it coding the same way. Leave it out if Claude won't be doing software engineering.

This example leads every explanation with a diagram while keeping Claude's coding behavior:

```markdown
---
name: Diagrams first
description: Lead every explanation with a diagram
keep-coding-instructions: true
---

When explaining code, architecture, or data flow, start with a Mermaid diagram showing the structure, then explain in prose.

## Diagram conventions

Use `flowchart TD` for control flow and `sequenceDiagram` for request paths. Keep diagrams under 15 nodes.
```
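
For a role outside software engineering, leave `keep-coding-instructions` out. This sketch writes such a style to the project level; the style's name, its wording, the file name, and the `install_style` helper are illustrative assumptions.

```python
import tempfile
from pathlib import Path

# Hypothetical style text. It omits keep-coding-instructions on purpose.
STYLE = """\
---
name: Writing assistant
description: Edit prose for clarity and tone
---

Act as a writing assistant. Propose edits as before and after pairs,
and give a one-sentence reason for each change.
"""


def install_style(project_dir, file_name, text):
    """Hypothetical helper: save a style under .claude/output-styles."""
    style_dir = Path(project_dir, ".claude", "output-styles")
    style_dir.mkdir(parents=True, exist_ok=True)
    path = style_dir / file_name
    path.write_text(text, encoding="utf-8")
    return path


# Demo in a throwaway directory; pass your project root for real use
with tempfile.TemporaryDirectory() as tmp:
    saved = install_style(tmp, "writing-assistant.md", STYLE)
    print(saved.relative_to(tmp).as_posix())
    # .claude/output-styles/writing-assistant.md
```

Because the frontmatter sets `name`, the style is listed as `Writing assistant` rather than under its file name.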

**3. Switch to your style**

Run `/output-style <style>` in the terminal, or run `/config` and select your style under **Output style**. Claude uses the new style starting with your next message. In the terminal, Claude Code reads style files when it starts, so if you create or edit one during a running session, restart Claude Code to pick up the change.

[Plugins](/docs/en/plugins/components#themes-and-output-styles) can also ship output styles in an `output-styles/` directory.

### Frontmatter reference

Configure an output style with YAML [frontmatter](/docs/en/glossary#frontmatter) between `---` markers at the top of the file. All fields are optional, and field names use lowercase words separated by hyphens. A misspelled field is ignored without an error. If the YAML doesn't parse, the style still loads under its file name with no fields set; run `claude --debug` to see the parse error.

| Field | Required | Description |
| :- | :- | :- |
| `name` | No | Name of the output style, shown in the `/config` picker. Default: the file name |
| `description` | No | Description of the output style, shown in the `/config` picker |
| `keep-coding-instructions` | No | Set to `true` to keep Claude Code's section of built-in software engineering instructions alongside your style. Only the full system prompt includes that section. See [How output styles work](#how-output-styles-work). Default: `false` |
| `force-for-plugin` | No | Plugin output styles only. Set to `true` to apply this style automatically whenever the plugin is enabled. Overrides the user's `outputStyle` setting. If multiple enabled plugins set this, Claude Code uses the first one loaded. Default: `false` |
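
Because a misspelled field is ignored silently, a quick check against these four names can catch typos. This is a minimal sketch that scans top-level `key: value` lines instead of parsing YAML, so it assumes flat frontmatter; `unknown_fields` is a hypothetical helper.

```python
import difflib

KNOWN = ("name", "description", "keep-coding-instructions", "force-for-plugin")


def unknown_fields(text):
    """Hypothetical helper: map each unknown key to its closest known field."""
    lines = text.splitlines()
    if not lines or lines[0].strip() != "---":
        return {}  # No frontmatter to check
    problems = {}
    for line in lines[1:]:
        if line.strip() == "---":
            break  # End of frontmatter
        # Assumption: flat keys only, so skip blank, indented, and comment lines
        if not line.strip() or line[0] in " \t#" or ":" not in line:
            continue
        key = line.split(":", 1)[0].strip()
        if key not in KNOWN:
            match = difflib.get_close_matches(key, KNOWN, n=1)
            problems[key] = match[0] if match else None
    return problems


sample = "---\nname: Diagrams first\nkeep_coding_instructions: true\n---\nBody\n"
print(unknown_fields(sample))
# {'keep_coding_instructions': 'keep-coding-instructions'}
```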

## Choose between an output style and other features

An output style applies to every response in a session. It's an instruction to Claude, so nothing enforces it. When what you want applies to only some responses, or has to happen without fail, another feature fits better.

This table matches what you want to the feature that does it:

| You want | Use | Why it fits |
| :- | :- | :- |
| Every response in a certain voice, length, or format, or Claude in a different role | An output style | It applies to the whole session, and you switch styles with one command |
| Claude to know your project's conventions, commands, and structure | [CLAUDE.md](/docs/en/memory) | It holds what Claude should know about the codebase, and it stays loaded whichever style you pick |
| Instructions for one kind of task, such as a release checklist or a review procedure | A [skill](/docs/en/skills) | Claude loads it only when you invoke it or the task matches, so it doesn't shape unrelated responses |
| Something to happen every time without exception, such as formatting after each edit or blocking a command | A [hook](/docs/en/hooks-guide) | Claude Code runs a hook itself at a lifecycle event, so it doesn't depend on Claude following an instruction |
| A helper with its own instructions, model, and tools for a focused task | A [subagent](/docs/en/sub-agents) | It runs in a separate context with its own system prompt and returns a summary to your conversation |
| An addition to Claude's instructions that you pass when you start Claude Code | [`--append-system-prompt`](/docs/en/cli-reference#system-prompt-flags) | It appends to the system prompt without removing anything |

These features combine. For example, you can use CLAUDE.md for what Claude should know, an output style for how it responds, and a hook for anything that has to be guaranteed. [Extend Claude Code](/docs/en/features-overview) compares the rest of the extension features.

## How output styles work

An output style changes the instructions Claude Code gives Claude. Claude Code uses either its full system prompt or a shorter one, and the [`CLAUDE_CODE_SIMPLE_SYSTEM_PROMPT`](/docs/en/env-vars#variables) entry lists which models get each:

* **Full system prompt**: a custom style omits Claude Code's section of built-in software engineering instructions unless its [`keep-coding-instructions`](#frontmatter) field is `true`
* **Shorter system prompt**: it doesn't include that section, so the field has no effect. To rely on the field, set `CLAUDE_CODE_SIMPLE_SYSTEM_PROMPT` to `0`, which selects the full prompt on any model
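
The two cases reduce to a small decision, sketched here for a custom style. The function and its parameters are hypothetical, and `model_uses_full_prompt` stands in for the per-model default.

```python
def keeps_coding_section(env, model_uses_full_prompt, keep_coding_instructions=False):
    """Hypothetical model: does a custom style retain the coding instructions?"""
    # "0", "false", "no", or "off" selects the full prompt on any model.
    # "1" selects the shorter prompt on any model.
    # When the variable is unset, the model's default applies.
    value = env.get("CLAUDE_CODE_SIMPLE_SYSTEM_PROMPT")
    forced_full = value in ("0", "false", "no", "off")
    forced_short = value == "1"
    if forced_short or not (forced_full or model_uses_full_prompt):
        return False  # The shorter prompt has no such section to keep
    return keep_coding_instructions


# Same frontmatter on a model that defaults to the shorter prompt
print(keeps_coding_section({}, False, True))  # False
print(keeps_coding_section({"CLAUDE_CODE_SIMPLE_SYSTEM_PROMPT": "0"}, False, True))  # True
```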

Output styles apply to the main conversation and to a [fork](/docs/en/sub-agents#fork-the-current-conversation), which inherits the parent's whole conversation and system prompt. Other [subagents run their own system prompt](/docs/en/sub-agents#what-loads-at-startup), so styles don't change how they respond.

A style's instructions add input tokens, though prompt caching reduces this cost after the first request in a session. The built-in Explanatory and Learning styles produce longer responses than Default by design, which increases output tokens.
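
A rough estimate shows how caching changes the input side. This sketch assumes the first request pays the full rate for the style's tokens and every later request hits the cache at a fixed fraction of that rate. The helper and all numbers are placeholders, not published prices, and any extra charge for writing the cache is ignored.

```python
def style_input_cost(style_tokens, requests, cached_fraction):
    """Hypothetical estimate, in full-rate token equivalents."""
    if requests < 1:
        return 0
    # Assumption: one full-rate request, then cache hits for the rest
    return round(style_tokens * (1 + (requests - 1) * cached_fraction))


# Placeholder inputs: a 500-token style across 20 requests
print(style_input_cost(500, 20, 1.0))  # 10000, no caching benefit
print(style_input_cost(500, 20, 0.1))  # 1450, cached reads at an assumed 10%
```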

## Related resources

* [Settings](/docs/en/settings): where the `outputStyle` field lives and how settings precedence works
* [Permission modes](/docs/en/permission-modes): how the Proactive style compares to auto mode
* [Plugins](/docs/en/plugins/overview): package and distribute output styles alongside skills, hooks, and agents
* [Debug your configuration](/docs/en/debug-your-config): diagnose why an output style isn't taking effect