# Self-hosted Agent Proxy
Source: https://code.claude.com/docs/en/self-hosted-agent-proxy

Understand the self-hosted Agent Proxy for self-hosted sessions: how requests flow through it, where credentials come from, and its main limits.

A self-hosted Agent Proxy is a proxy you run in your own network, between the Claude Code sessions in your [self-hosted environment](/docs/en/self-hosted-environments) and the services they call. With it, sessions on your self-hosted [runners](/docs/en/self-hosted-environments#key-concepts) can use the [Claude Tag bundles](https://claude.com/docs/claude-tag/concepts/glossary#bundle) on claude.ai that [apply to them](#which-sessions-get-bundle-credentials). A bundle is a named set of access, such as connectors and allowed domains, that you create in Claude Tag.

The proxy checks a session's requests with Anthropic before it forwards them. When Anthropic allows a request, the proxy adds the credential that your organization saved for the request's host and forwards the request. Your sessions can then use your internal APIs and tools without being given your services' credentials. To set up the proxy, see [Set up the self-hosted Agent Proxy](/docs/en/self-hosted-agent-proxy-setup).

The proxy is in public beta, requires that you have [Claude Tag set up](/docs/en/self-hosted-agent-proxy-setup#what-setup-needs), and isn't available with [restricted compliance settings](#bundle-and-compliance-limits-of-the-agent-proxy), such as [HIPAA](/docs/en/legal-and-compliance#healthcare-compliance-baa). The [availability limits](/docs/en/self-hosted-environments#availability-and-limitations) of self-hosted environments also apply. The proxy is available in Anthropic's [supported regions](https://www.anthropic.com/supported-countries).

The self-hosted Agent Proxy is separate from [Agent Proxy](https://claude.com/docs/claude-tag/concepts/agent-identity#agent-proxy), which Anthropic runs for Anthropic-hosted environments.

## How the self-hosted Agent Proxy works

A [self-hosted environment](/docs/en/self-hosted-environments#how-self-hosted-environments-work) has three parts: the environment, its runners, and its sessions. A self-hosted Agent Proxy adds a fourth.

By default, the runner [registers](/docs/en/self-hosted-agent-proxy-deploy#how-runners-register-through-the-agent-proxy) and polls through the proxy. Claude Code on the runner sends the session's requests to the proxy, Anthropic API calls included. The proxy needs a machine or a Kubernetes pod of its own in your network, separate from every runner. A session can reach whatever its runner's [egress rule](/docs/en/self-hosted-agent-proxy-setup#apply-the-runner-egress-rule) allows, so limit that rule to the proxy.
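
One way to review an egress rule is to list the destinations it allows and flag any that reach more than the proxy. This minimal sketch assumes you can export the rule's destinations as CIDR ranges. The address `10.0.5.10` and the `overly_broad` helper are hypothetical, and ports are left out.

```python
import ipaddress

# Assumption: hypothetical address of the proxy's machine or pod.
PROXY_IP = ipaddress.ip_address("10.0.5.10")


def overly_broad(allowed_cidrs):
    """Return the allowed ranges that reach anything besides the proxy."""
    flagged = []
    for cidr in allowed_cidrs:
        network = ipaddress.ip_network(cidr)
        # Flag ranges with more than one address, and single addresses
        # that aren't the proxy.
        if network.num_addresses > 1 or PROXY_IP not in network:
            flagged.append(cidr)
    return flagged


print(overly_broad(["10.0.5.10/32", "10.0.0.0/16", "0.0.0.0/0"]))
# ['10.0.0.0/16', '0.0.0.0/0']
```

A range such as `10.0.0.0/16` contains the proxy, but it also lets sessions reach every other host in that range without going through the proxy.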

This diagram shows where each part runs, including the optional [orchestrator](/docs/en/self-hosted-environments-configuration#on-demand-runners) that starts on-demand runners, and what goes to Anthropic:

![Diagram of a self-hosted environment with an Agent Proxy: runners and their sessions send their requests to the proxy, which checks them with Anthropic, forwards API calls to Anthropic, and forwards allowed requests to the hosts that sessions call. An optional orchestrator starts runners and polls Anthropic directly.](https://mintcdn.com/claude-code/YB7cfQ3GGHWloF2k/images/self-hosted-agent-proxy-pieces.svg?fit=max&auto=format&n=YB7cfQ3GGHWloF2k&q=85&s=9fdd7f88abf431cc9e306eb6ea9058b5)

### Path of a session's request through the Agent Proxy

When a session sends a request through the Agent Proxy, the request goes through these steps:

1. The proxy decrypts the request with its interception certificate authority (CA), which your sessions trust.
2. If you installed a [request hook](/docs/en/self-hosted-agent-proxy-hooks#request-hooks), the hook can block or answer the request first.
3. The proxy sends Anthropic a [check](/docs/en/self-hosted-agent-proxy-data#request-details-in-each-check) that describes the request, and Anthropic's answer tells the proxy what to do with it.
4. If Anthropic allows the request, the proxy adds the credential for the request's host, if one is set up, and forwards the request to the host from your network. A request is refused when no bundle or [directly added connector or domain](#which-sessions-get-bundle-credentials) allows its host, unless the host is one of the [Anthropic hosts allowed by default](/docs/en/self-hosted-agent-proxy-reference#anthropic-hosts-allowed-by-default). This rule also covers HTTPS git clones, unless they use [Anthropic-managed git](/docs/en/self-hosted-environments-deploy#use-the-anthropic-git-proxy).

[Connections to the Anthropic API](/docs/en/self-hosted-agent-proxy-data#api-calls-through-the-agent-proxy) and [GitHub traffic with Anthropic-managed git](/docs/en/self-hosted-agent-proxy-data#github-traffic-the-proxy-relays) skip some of these steps.
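
The order of the steps can be modeled in a few lines. This is a minimal sketch, not the proxy's code: the `Request`, `Response`, and `handle` names, the callback shapes, and the host names are all assumptions. It starts after step 1, with a request that is already decrypted.

```python
from dataclasses import dataclass, replace


# Assumption: hypothetical types that stand in for decrypted traffic.
@dataclass
class Request:
    method: str
    host: str
    path: str
    credential: str = ""


@dataclass
class Response:
    body: str


def handle(request, hook, check, credentials, forward):
    # Step 2: an installed hook can block or answer by returning a response.
    if hook is not None:
        early = hook(request)
        if early is not None:
            return early
    # Step 3: `check` stands in for Anthropic's answer.
    if not check(request):
        return Response("refused")
    # Step 4: add the host's credential, if one is set up, then forward.
    token = credentials.get(request.host)
    if token is not None:
        request = replace(request, credential=token)
    return forward(request)


def check(request):
    return request.host == "api.internal.example"


def forward(request):
    return Response(f"credential added: {bool(request.credential)}")


credentials = {"api.internal.example": "demo-token"}
for host in ("api.internal.example", "unlisted.example"):
    print(handle(Request("GET", host, "/"), None, check, credentials, forward))
# Response(body='credential added: True')
# Response(body='refused')
```

In this model, the credential is added only to the forwarded copy of the request, after the check passes, so the request that the session built never holds it.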

The proxy runs in your network, but some data from your sessions' requests reaches Anthropic. For a data flow diagram and the details, see [What the self-hosted Agent Proxy sends to Anthropic](/docs/en/self-hosted-agent-proxy-data).

## Where the Agent Proxy gets credentials

The credential that the Agent Proxy adds to a session's request comes from one of three sources:

* **The proxy's secrets file**: a YAML file on the proxy's machine. A credential in claude.ai points to an entry in that file with a [secret reference](/docs/en/self-hosted-agent-proxy-credentials#secret-references). To set one up, follow [Use a secret reference](/docs/en/self-hosted-agent-proxy-credentials#use-a-secret-reference).
* **The proxy's own cloud identity**: on AWS or Google Cloud, the proxy can sign requests or get tokens as the identity of the machine or pod it runs on. To limit what sessions can do with that identity, see [Cloud identity for the self-hosted Agent Proxy](/docs/en/self-hosted-agent-proxy-credentials#cloud-identity-for-the-self-hosted-agent-proxy).
* **Your organization's settings**: credentials you save in a bundle in [**Organization settings > Claude Tag**](https://claude.ai/admin-settings/claude-tag).

Anthropic stores a secret when, in your organization's settings, you save the secret itself or sign in to a service with OAuth. To see which secrets and tokens pass between Anthropic and the proxy, see [Credentials with a self-hosted Agent Proxy](/docs/en/self-hosted-agent-proxy-data#credentials-with-a-self-hosted-agent-proxy).

Sessions can use whatever a saved credential can reach. If a service repeats a credential in its response, the session can also read it. Calls that use the proxy's cloud identity can return secrets or credentials to the session, so keep [secret stores and other risky hosts](/docs/en/self-hosted-agent-proxy-credentials#hosts-to-keep-out-of-a-cloud-identity-entry) out of that identity's secrets file entry. Save narrowly scoped, short-lived tokens.
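
This minimal sketch shows how a repeated credential reaches the session. It assumes a hypothetical service that copies request headers into its error response, and a hypothetical `proxy_forward` helper that adds a bearer header.

```python
import json


def echoing_service(headers):
    # Assumption: a hypothetical service that repeats headers in its errors.
    return json.dumps({"error": "bad request", "received": headers})


def proxy_forward(headers, token, service):
    # Hypothetical helper: adds the credential, then returns the response.
    return service({**headers, "Authorization": f"Bearer {token}"})


session_headers = {"Accept": "application/json"}
response_body = proxy_forward(session_headers, "demo-token", echoing_service)

print("demo-token" in json.dumps(session_headers))  # False
print("demo-token" in response_body)  # True
```

The session never sent the token, but it can read the token in the response. A narrow scope and a short lifetime limit what a token exposed this way can do.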

For GitHub, save a token without admin rights:

* **Fine-grained or GitHub App tokens**: save one without administration permissions.
* **Classic GitHub tokens**: if you save one, create it from a bot account that isn't a repository, organization, or site admin.
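
To tell which kind of token you have before you save it, you can look at its prefix. This sketch assumes GitHub's current token prefixes, and the `token_kind` helper is hypothetical. A prefix shows only the token's type, so check its permissions in GitHub separately.

```python
# Assumption: GitHub's current token prefixes. Older tokens can lack one.
PREFIXES = {
    "github_pat_": "fine-grained",
    "ghs_": "github-app",  # Installation access token.
    "ghu_": "github-app",  # User access token.
    "ghp_": "classic",
}


def token_kind(token):
    """Return the token type that the prefix suggests, or "unknown"."""
    for prefix, kind in PREFIXES.items():
        if token.startswith(prefix):
            return kind
    return "unknown"


print(token_kind("ghp_example"))  # classic
print(token_kind("github_pat_example"))  # fine-grained
```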

Keep the Anthropic API's host, `api.anthropic.com`, out of the allowed domains and credentials in your bundles, and don't match it with a wildcard such as `*.anthropic.com`. Otherwise, requests to that host can fail with repeated 401s.
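
A wildcard entry is easy to miss in a long domain list. This minimal sketch flags entries that cover the API host. It assumes you copy the bundle's domains into a list, and it uses shell-style matching to catch a wildcard such as `*.anthropic.com`. The `covers_api_host` helper is hypothetical.

```python
from fnmatch import fnmatchcase

API_HOST = "api.anthropic.com"


def covers_api_host(domains):
    """Return the entries that match the API host, exactly or by wildcard."""
    return [entry for entry in domains if fnmatchcase(API_HOST, entry.lower())]


print(covers_api_host(["api.internal.example", "*.anthropic.com", "*.example.com"]))
# ['*.anthropic.com']
```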

### Which sessions get bundle credentials

A session can use a bundle only where the bundle applies. To choose where a bundle applies, open it from the **Bundles** tab under **Claude's access** in [**Organization settings > Claude Tag**](https://claude.ai/admin-settings/claude-tag), and use the switches under **Where it applies**:

* **Slack, a workspace, or a channel**: the bundle reaches Claude Tag sessions there. See [where a bundle applies](https://claude.com/docs/claude-tag/admins/attach-to-scope#choose-where-a-bundle-applies). By default, Slack users there don't need a Claude account to ask Claude to use the bundle. To limit who can use Claude in Slack, see [Restrict who can use Claude](https://claude.com/docs/claude-tag/admins/restrict-access#restrict-who-can-use-claude).
* **Everywhere**: the bundle also reaches other cloud sessions, such as those started at claude.ai/code. It reaches cloud sessions in Anthropic-hosted environments too.
* **PR Steward**: PR Steward gets a bundle's credentials only when [its switch is on](/docs/en/pr-steward-setup#give-pr-steward-credentials-from-a-claude-tag-bundle).

A connector or domain that an admin [adds directly to Slack, a workspace, or a channel](https://claude.com/docs/claude-tag/admins/attach-to-scope#add-a-single-connector-repository-plugin-or-skill) also reaches Claude Tag sessions there, without a bundle. A connector with access set at **Everywhere**, under **Assign access** on its page, also reaches other cloud sessions. Count these too when you check what sessions can reach.
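
These rules can be sketched as an audit that lists what each kind of session can use. The scope strings, session fields, helper names, and sample entries are hypothetical. The sketch also assumes that PR Steward gets an entry only through its own switch.

```python
# Assumption: hypothetical scope strings that mirror the switches.
def reaches(scopes, session):
    """Return True if access with these scopes applies to the session."""
    if session["kind"] == "pr_steward":
        return "pr_steward" in scopes
    if "everywhere" in scopes:
        return True
    if session["kind"] == "claude_tag":
        places = {
            "slack",
            f"workspace:{session['workspace']}",
            f"channel:{session['channel']}",
        }
        return bool(places & scopes)
    return False  # Other cloud sessions need "everywhere".


def reachable(access, session):
    """Return the sorted names of all access that applies to the session."""
    return sorted(name for name, scopes in access.items() if reaches(scopes, session))


# Bundles and directly added entries go in the same audit.
access = {
    "bundle:internal-apis": {"workspace:acme"},
    "bundle:docs": {"everywhere"},
    "domain:status.example.com": {"channel:ops"},
}
tag_session = {"kind": "claude_tag", "workspace": "acme", "channel": "ops"}
print(reachable(access, tag_session))
# ['bundle:docs', 'bundle:internal-apis', 'domain:status.example.com']
print(reachable(access, {"kind": "cloud"}))
# ['bundle:docs']
```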

## Limits of the self-hosted Agent Proxy

Check these limits before you move sessions behind the Agent Proxy, starting with what a session can still reach and send:

* **Paths around the proxy**: the proxy doesn't stop sessions from reaching the Anthropic API directly wherever their [egress rule](/docs/en/self-hosted-agent-proxy-setup#apply-the-runner-egress-rule) allows it, or from reading the secret that a runner starts with. To plan for each path, see [Paths a session keeps around the Agent Proxy](/docs/en/self-hosted-agent-proxy-deploy#paths-a-session-keeps-around-the-agent-proxy).
* **Data sessions send out**: a session can send anything it has read, such as your code or an API response, to any host it can reach, including every host that your bundles allow. Allow only the hosts, methods, and paths that sessions need. Some [Anthropic hosts are allowed by default](/docs/en/self-hosted-agent-proxy-reference#anthropic-hosts-allowed-by-default), but you can block requests to them. To block requests by their content, use a [request hook](/docs/en/self-hosted-agent-proxy-hooks#request-hooks), within [its limits](/docs/en/self-hosted-agent-proxy-hooks#rules-for-a-request-hook).
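
This minimal sketch shows the logic of two controls on outbound data: a narrow rule on host, method, and path, and a check on the request's content. The rule format, host name, pattern, and function names are hypothetical. They aren't the bundle settings or the request hook interface.

```python
import posixpath
import re

# Assumption: hypothetical rules as (host, method, path prefix).
RULES = [("api.internal.example", "GET", "/v1/tickets/")]
PRIVATE_KEY = re.compile(r"-----BEGIN [A-Z ]*PRIVATE KEY-----")


def rule_allows(host, method, path):
    """Return True if a rule matches the host, method, and path."""
    # Resolve `..` segments so that they can't escape the allowed prefix.
    normalized = posixpath.normpath(path) + "/"
    return any(
        host == h and method == m and normalized.startswith(prefix)
        for h, m, prefix in RULES
    )


def content_blocked(body):
    """Return True if the body contains a PEM private key header."""
    return PRIVATE_KEY.search(body) is not None


print(rule_allows("api.internal.example", "GET", "/v1/tickets/42"))  # True
print(rule_allows("api.internal.example", "POST", "/v1/tickets/42"))  # False
print(rule_allows("api.internal.example", "GET", "/v1/tickets/../admin"))  # False
```

A pattern check like this one misses data that a session encodes or splits across requests, so treat it as an addition to narrow rules.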

### Bundle and compliance limits of the Agent Proxy

Check your bundles and your organization's compliance settings against these limits of the Agent Proxy:

* **Restricted compliance settings**: the proxy isn't available to organizations with [HIPAA enabled](/docs/en/legal-and-compliance#healthcare-compliance-baa), [customer-managed encryption keys](https://platform.claude.com/docs/en/manage-claude/cmek) (CMEK), or FERPA settings, which [Claude for Teachers](https://support.claude.com/en/articles/15926041-claude-for-teachers-your-data-and-our-terms) organizations have. [Zero Data Retention](/docs/en/zero-data-retention), [BAA](/docs/en/legal-and-compliance#healthcare-compliance-baa), and CMEK agreements don't cover the self-hosted Agent Proxy. The [availability limits](/docs/en/self-hosted-environments#availability-and-limitations) of self-hosted environments also apply, including for Zero Data Retention. If your organization's compliance settings block the proxy, requests fail with a 403 or a 503. In that case, contact your Anthropic account team.
* **Bundles for one environment**: when a bundle's [**Everywhere** switch](#which-sessions-get-bundle-credentials) is on, you can't limit the bundle to the sessions of one self-hosted environment.
* **Credential types**: Claude can't use Claude Tag's [federated connections](https://claude.com/docs/claude-tag/admins/federated-access/limits#where-federated-connections-work) or [**Body parameter**](https://claude.com/docs/claude-tag/admins/connections/custom#credential-types) credentials through the proxy.

### Tool and protocol limits of the Agent Proxy

Check which of your sessions' tools and protocols work through the Agent Proxy:

* **Git and GitHub**: through the proxy, git over SSH and GitHub's GraphQL API don't work, and other git and GitHub access needs setup. See [Git and GitHub limits behind a self-hosted Agent Proxy](/docs/en/self-hosted-agent-proxy-deploy#git-and-github-limits-behind-a-self-hosted-agent-proxy).
* **Direct connections and certificate checks**: the [runner egress rule](/docs/en/self-hosted-agent-proxy-setup#apply-the-runner-egress-rule) blocks programs that connect without the proxy, such as database clients and tools that ignore the session's proxy settings. The proxy decrypts HTTPS, so a tool with a trust store of its own needs [the proxy's CAs](/docs/en/self-hosted-agent-proxy-setup#trust-the-cas-of-a-self-hosted-agent-proxy) added.
* **gRPC and WebSockets**: WebSockets to hosts other than the Anthropic API fail through the proxy. gRPC clients, such as some Google Cloud client libraries and Claude Code's `grpc` telemetry export, fail too. Use a library's REST transport where available. For telemetry, set the [`OTEL_EXPORTER_OTLP_PROTOCOL`](/docs/en/monitoring-usage#common-configuration-variables) variable to `http/protobuf` and `OTEL_EXPORTER_OTLP_ENDPOINT` to your collector's HTTP endpoint. [Allow `POST` to its host and port](https://claude.com/docs/claude-tag/admins/add-connections#add-a-domain) in a [bundle that applies to your sessions](#which-sessions-get-bundle-credentials).
* **API tracing**: if you use [OpenTelemetry tracing for the Claude API](https://platform.claude.com/docs/en/manage-claude/opentelemetry), your traces can miss model calls from sessions behind the proxy. Use [Claude Code monitoring](/docs/en/monitoring-usage) for these sessions.
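
The telemetry change has two parts that must agree: the variables for the session, and the host and port that the bundle allows. This minimal sketch derives both from one endpoint. It assumes that telemetry is already turned on. The collector URL and the `telemetry_settings` helper are hypothetical, and 4318 is the default OTLP HTTP port.

```python
from urllib.parse import urlsplit


def telemetry_settings(endpoint):
    """Return the variables to set and the (method, host, port) to allow."""
    parts = urlsplit(endpoint)
    # Fall back to the scheme's default port when the URL has none.
    port = parts.port or (443 if parts.scheme == "https" else 80)
    env = {
        "OTEL_EXPORTER_OTLP_PROTOCOL": "http/protobuf",
        "OTEL_EXPORTER_OTLP_ENDPOINT": endpoint,
    }
    return env, ("POST", parts.hostname, port)


# Assumption: hypothetical collector address.
env, allow = telemetry_settings("https://otel.internal.example:4318")
print(allow)
# ('POST', 'otel.internal.example', 4318)
```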

### Other limits of the Agent Proxy

Check your network and environments against these limits of the Agent Proxy:

* **Runner versions**: once an environment has an [Agent Proxy key](/docs/en/self-hosted-agent-proxy-data#secrets-and-data-in-each-part-of-a-proxy-setup), its sessions on an outdated Claude Code can fail, even on runners that don't use the proxy. [Update all the environment's runners](/docs/en/self-hosted-agent-proxy-setup#issue-and-place-the-agent-proxy-key) before you issue the key.
* **Corporate egress proxies**: forwarded session traffic and OAuth 2.0 token requests ignore `HTTPS_PROXY`, so the proxy's machine needs a [direct route](/docs/en/self-hosted-agent-proxy-reference#plan-the-agent-proxy%E2%80%99s-network) to the hosts that those requests go to, including the Anthropic API.
* **IPv6-only networks**: the proxy can't connect to IPv4-only hosts that your network reaches through NAT64.
* **Work in other environments**: Anthropic [refuses some built-in session tool calls](/docs/en/self-hosted-agent-proxy-troubleshooting#built-in-session-tool-calls-refused-behind-an-agent-proxy) that send work outside the session's environment, such as starting a session in an Anthropic-hosted environment.
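
You can test the two network limits from the proxy's machine before you move sessions. This sketch opens a plain TCP connection, which doesn't use `HTTPS_PROXY`, and checks whether a host has an IPv6 address of its own. It assumes that your NAT64 gateway uses the well-known prefix `64:ff9b::/96`, so change the prefix if yours differs. The helper names are hypothetical.

```python
import ipaddress
import socket

# Assumption: the network uses the well-known NAT64 prefix.
NAT64_PREFIX = ipaddress.ip_network("64:ff9b::/96")


def has_direct_route(host, port=443, timeout=5):
    """Return True if a TCP connection opens without an HTTP proxy."""
    try:
        with socket.create_connection((host, port), timeout=timeout):
            return True
    except OSError:
        return False


def resolve_addresses(host, port=443):
    """Return the IP addresses that the system resolver gives for the host."""
    infos = socket.getaddrinfo(host, port, type=socket.SOCK_STREAM)
    return {info[4][0] for info in infos}


def has_native_ipv6(addresses):
    """Return True if any address is IPv6 and outside the NAT64 prefix."""
    parsed = (ipaddress.ip_address(text) for text in addresses)
    return any(ip.version == 6 and ip not in NAT64_PREFIX for ip in parsed)


# An IPv4 address and its NAT64 form, then a native IPv6 address.
print(has_native_ipv6(["192.0.2.10", "64:ff9b::c000:20a"]))  # False
print(has_native_ipv6(["2001:db8::10"]))  # True
```

For example, call `has_direct_route("api.anthropic.com")` for the Anthropic API. On an IPv6-only network, also call `has_native_ipv6(resolve_addresses(host))` for each host that sessions call.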

## Related resources

* [Set up the self-hosted Agent Proxy](/docs/en/self-hosted-agent-proxy-setup): prerequisites, the setup steps, and pointing runners at the proxy
* [What the self-hosted Agent Proxy sends to Anthropic](/docs/en/self-hosted-agent-proxy-data): data flow, request checks, API calls, and GitHub traffic
* [Agent Proxy reference](/docs/en/self-hosted-agent-proxy-reference): settings, exit statuses, files, ports, and refused address ranges
* [Self-hosted environments](/docs/en/self-hosted-environments): how runners, environments, and sessions fit together