# Credentials for the self-hosted Agent Proxy
Source: https://code.claude.com/docs/en/self-hosted-agent-proxy-credentials

Keep credential values on the self-hosted Agent Proxy's side with secret references, and give the proxy its own AWS or Google Cloud identity.

Set up secret references and the secrets file for the [self-hosted Agent Proxy](/docs/en/self-hosted-agent-proxy), and choose where the proxy reads each value. To give the proxy its own AWS or Google Cloud identity, see [Cloud identity for the self-hosted Agent Proxy](#cloud-identity-for-the-self-hosted-agent-proxy).

## Secret references

A secret reference is an optional way to keep a credential's value on the proxy's side rather than in claude.ai. The credential in claude.ai contains only `secret:<id>`, where the id names an entry in the proxy's secrets file. The proxy reads the value from the [source that the entry names](#value-sources-for-a-secrets-file-entry). It adds the value only to requests to that entry's `allowed_hosts`, and refuses any other request that needs it.

On a VM, write each `file:` value on the proxy's machine in your own terminal. You can also keep a value in a [cloud secret manager](#values-from-a-cloud-secret-manager) that the proxy reads.

In Kubernetes, `file:` and `env:` values come from Secrets:

* **A `file:` value**: from a Secret mounted read-only as a whole volume, because a `subPath` mount doesn't update
* **An `env:` value**: from `secretKeyRef`

To keep a Secret current in Kubernetes, use your own sync process in place of the [root script for other secret managers](#other-secret-managers-through-a-root-script).
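
As a minimal sketch of the `env:` case, this pod spec fragment fills an environment variable from a Secret with `secretKeyRef`. The variable name `EXAMPLE_API_TOKEN` is hypothetical, and the sketch assumes a container named `agent-proxy` and a Secret whose name and key are both `example-api-token`.

```yaml theme={null}
spec:
  containers:
    - name: agent-proxy              # Assumed container name
      env:
        - name: EXAMPLE_API_TOKEN    # Hypothetical variable name
          valueFrom:
            secretKeyRef:
              name: example-api-token   # Assumed Secret name
              key: example-api-token    # Assumed key inside the Secret
```

The matching secrets file entry would use `material: env:EXAMPLE_API_TOKEN`.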

## Use a secret reference

To keep a credential's value on the proxy's side, store it there and add an entry for it to the [secrets file](#secrets-file-entries). Then enter the entry's id on claude.ai in place of the value.

### When the form offers secret references

To save a secret reference on claude.ai, you need the **Use secret references from your self-hosted agent proxy** checkbox on the [custom connector form](https://claude.com/docs/claude-tag/admins/connections/custom).

The form shows the checkbox under these conditions:

* You have permission to manage your whole organization. This is wider than the permission that [saving a reference](#where-a-secret-reference-works) needs.
* You're adding a credential to a [Claude Tag bundle](https://claude.com/docs/claude-tag/concepts/glossary#bundle), or replacing a bundle credential's secret.
* One of your organization's self-hosted environments has an [Agent Proxy key](/docs/en/self-hosted-agent-proxy-setup#issue-and-place-the-agent-proxy-key) that isn't revoked or expired.

> [!WARNING]
>
> If you don't see the checkbox, don't type `secret:<id>` into the value field. Text typed there is saved as the secret itself. Check that an Agent Proxy key exists, and ask someone with permission to manage your whole organization to save the credential.

### Set up an example secret reference

These steps send a bearer token to `api.example.com` from an entry with the id `example-api-token`. The stored value is the whole header value, so the commands write `Bearer ` before the token. For other credential types, see [what each secret value contains](#what-each-secret-value-holds).

In the Kubernetes commands, replace `<context>` and `<namespace>` with the proxy's cluster context and namespace.

To set up the reference, follow these steps:

**1. Save the token script on a VM**

In Kubernetes, skip this step.

On the proxy's VM, save this script as `/usr/local/sbin/save-agent-proxy-secret`, owned by root at mode 755:

```bash theme={null}
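#!/bin/bash
set -eu
umask 077
DIR=/etc/agent-proxy/secrets
# Accept the token only from a terminal, not from a pipe or a file
[ -t 0 ] || { echo 'Run this in a terminal' >&2; exit 1; }
install -d -m 755 "$DIR"
# Read the token without echoing it
read -rs -p 'Token: ' TOKEN
echo
[ -n "$TOKEN" ] || { echo 'No token entered' >&2; exit 1; }
# Write to a temporary file in the same directory, removed if the script fails
TMP=$(mktemp -p "$DIR")
trap 'rm -f "$TMP"' EXIT
# Store the whole header value, including the Bearer prefix
printf 'Bearer %s' "$TOKEN" > "$TMP"
chown agent-proxy:agent-proxy "$TMP"
# Move the finished file into place in one step
mv "$TMP" "$DIR/example-api-token"
echo Saved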
```

The script replaces the file in one step, so the proxy never reads a partly written value.

**2. Store the token on the proxy's side**

Enter the token only when the script or command waits for it, in your own terminal.

> [tab] Linux VM
>
> If `sudo -l` lists `log_input`, `log_ttyin`, or `LOG_INPUT`, `sudo` can record the token. In that case, sign in as root without `sudo`, and run the script without it.
>
> On the proxy's VM, run the script, paste the token, and check that it prints `Saved`:
>
> ```bash theme={null}
> sudo /usr/local/sbin/save-agent-proxy-secret
> ```

> [tab] Kubernetes
>
> In your own Bash terminal, create a Secret that contains the value alone, and paste the token when the command waits:
>
> ```bash theme={null}
> read -rs TOKEN && [ -n "$TOKEN" ] && printf 'Bearer %s' "$TOKEN" | kubectl --context '<context>' -n '<namespace>' create secret generic example-api-token --from-file=example-api-token=/dev/stdin; unset TOKEN
> ```
>
> The command prints `secret/example-api-token created`.

**3. Write the secrets file**

Save the entry as `secrets.yaml`. The entry names where the value is and the host it may go to.

> [tab] Linux VM
>
> The entry names the file that the script wrote:
>
> ```yaml theme={null}
> example-api-token:
>   material: file:/etc/agent-proxy/secrets/example-api-token
>   allowed_hosts: [api.example.com]
> ```
>
> On the proxy's VM, install the file so that the proxy's account can read it but not change it:
>
> ```bash theme={null}
> sudo install -m 640 -o root -g agent-proxy secrets.yaml /etc/agent-proxy/secrets.yaml
> ```

> [tab] Kubernetes
>
> The entry names the path where the pod mounts the Secret:
>
> ```yaml theme={null}
> example-api-token:
>   material: file:/etc/agent-proxy-secrets/example-api-token
>   allowed_hosts: [api.example.com]
> ```
>
> From the folder that contains the file, put it in a ConfigMap:
>
> ```bash theme={null}
> kubectl --context '<context>' -n '<namespace>' create configmap agent-proxy-secrets-file --from-file=secrets.yaml
> ```

**4. Point the proxy at the file and restart it**

If the file doesn't parse, the proxy doesn't start, and a [long outage](/docs/en/self-hosted-agent-proxy-deploy#outages-for-runners-that-register-through-the-agent-proxy) can end running runners. Right after the restart, check that the proxy started.

> [tab] Linux VM
>
> On the proxy's VM, open a drop-in file for the proxy's systemd unit:
>
> ```bash theme={null}
> sudo systemctl edit agent-proxy
> ```
>
> Add these lines and save:
>
> ```ini theme={null}
> [Service]
> Environment=SELF_HOSTED_AGENT_PROXY_SECRETS_FILE=/etc/agent-proxy/secrets.yaml
> ```
>
> On the proxy's VM, restart the proxy:
>
> ```bash theme={null}
> sudo systemctl restart agent-proxy
> ```

> [tab] Kubernetes
>
> If the pod already sets `fsGroup`, keep it. Otherwise, use a group that only the proxy's user is in.
>
> Add these settings to the proxy's pod spec under your container's name, and roll out the changed pod spec:
>
> ```yaml theme={null}
> spec:
>   securityContext:
>     fsGroup: <proxy-group-id>
>   containers:
>     - name: agent-proxy
>       env:
>         - name: SELF_HOSTED_AGENT_PROXY_SECRETS_FILE
>           value: /etc/agent-proxy-config/secrets.yaml
>       volumeMounts:
>         - name: secrets-file
>           mountPath: /etc/agent-proxy-config
>           readOnly: true
>         - name: secret-values
>           mountPath: /etc/agent-proxy-secrets
>           readOnly: true
>   volumes:
>     - name: secrets-file
>       configMap:
>         name: agent-proxy-secrets-file
>     - name: secret-values
>       projected:
>         defaultMode: 0440
>         sources:
>           - secret:
>               name: example-api-token
> ```
>
> For each further Secret, add another item under `sources`.

**5. Check that the proxy started**

Check that [`/readyz`](/docs/en/self-hosted-agent-proxy-troubleshooting#health-checks-for-the-agent-proxy) answers 200. In Kubernetes, [wait for the rollout](/docs/en/self-hosted-agent-proxy-deploy#wait-for-an-agent-proxy-rollout-to-finish) first. If the proxy doesn't start, look for a `secret config:` line in its log, fix the file, and restart the proxy.
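
On a VM, this check can be sketched as a short polling loop. The function name and the retry timing are hypothetical, you supply the full `/readyz` URL for your proxy, and the sketch assumes the `agent-proxy` unit logs to the systemd journal.

```bash theme={null}
# Hypothetical helper: poll a /readyz URL until it answers 200.
# Arguments: the URL, and optionally the number of tries (default 30).
wait_for_ready() {
  local url=$1 tries=${2:-30} code
  for _ in $(seq "$tries"); do
    code=$(curl -s -o /dev/null -w '%{http_code}' --max-time 2 "$url") || true
    if [ "$code" = 200 ]; then
      echo ready
      return 0
    fi
    sleep 2
  done
  # Assumption: the unit logs to the journal. Show any secrets file errors.
  journalctl -u agent-proxy --no-pager -n 200 | grep 'secret config:' >&2 || true
  echo 'not ready' >&2
  return 1
}
```

Call it as `wait_for_ready '<readyz-url>'` right after the restart.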

**6. Add a custom connector to a bundle**

Go to [**Organization settings > Claude Tag**](https://claude.ai/admin-settings/claude-tag) and open a bundle that [applies to your runners' sessions](/docs/en/self-hosted-agent-proxy#which-sessions-get-bundle-credentials). Under **What's in it**, click **Add**, choose **Connector**, and select **Custom connector**.

Set **Credential type** to **Bearer**, and make sure the **Use secret references from your self-hosted agent proxy** checkbox is selected.

**7. Save the reference in the connector**

Keep `Authorization` as the header name, and enter `example-api-token` in the **Secret reference** column. The form saves `secret:example-api-token`.

Enter `api.example.com` in the **Allowed websites** field. The host must be both in that field and in the entry's `allowed_hosts`.

**8. Test the reference from a session**

Replace `<path>` with a read-only path on `api.example.com` that answers 401 without the token.

Start a new session on one of your runners, and send it this prompt:

```text wrap theme={null}
Run curl -sS -o /dev/null -w '%{http_code}\n' https://api.example.com/<path> and tell me what it prints.
```

A 200 means the token works. For a 401, check the stored value, its `Bearer ` prefix, and the **Allowed websites** field. For a 403 or 502, see [If Agent Proxy setup fails](/docs/en/self-hosted-agent-proxy-troubleshooting#if-agent-proxy-setup-fails).

To add or fix an entry later, install the new file or replace the ConfigMap, then restart the proxy. In Kubernetes, restart it with `kubectl rollout restart` on its Deployment, and [wait for the rollout](/docs/en/self-hosted-agent-proxy-deploy#wait-for-an-agent-proxy-rollout-to-finish).
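
A minimal sketch of the Kubernetes update, assuming you run it from the folder that contains `secrets.yaml`. The function name is hypothetical, and you pass your own context, namespace, and Deployment name.

```bash theme={null}
# Hypothetical helper: replace the ConfigMap, restart the proxy, and wait.
# Arguments: cluster context, namespace, Deployment name.
update_secrets_file() {
  local context=$1 namespace=$2 deployment=$3
  # Render the ConfigMap locally, then replace the existing one with it
  kubectl --context "$context" -n "$namespace" create configmap agent-proxy-secrets-file \
    --from-file=secrets.yaml --dry-run=client -o yaml |
    kubectl --context "$context" -n "$namespace" replace -f - &&
    # The proxy reads the secrets file only at start, so restart it
    kubectl --context "$context" -n "$namespace" rollout restart "deployment/$deployment" &&
    kubectl --context "$context" -n "$namespace" rollout status "deployment/$deployment"
}
```

The `&&` chain skips the restart if the replacement fails.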

### Rotate the token of a secret reference

To rotate the example token, store the new value as in the [setup steps](#set-up-an-example-secret-reference) and repeat the session test. Then revoke the old token and test once more. In Kubernetes, add `--dry-run=client -o yaml` to the command that creates the Secret, and pipe its output to `kubectl replace -f -` with the same context and namespace. Put the flags and the pipe before `; unset TOKEN`.
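
The Kubernetes rotation can be sketched as a function. The function name is hypothetical, and it keeps the token in a `local` variable in place of the `unset TOKEN` step.

```bash theme={null}
# Hypothetical helper: replace the example Secret with a new token.
# Arguments: cluster context, namespace. Reads the token from standard input.
rotate_example_token() {
  local context=$1 namespace=$2 token
  read -rs token && [ -n "$token" ] || return 1
  # Render the Secret locally, then replace the existing one with it
  printf 'Bearer %s' "$token" |
    kubectl --context "$context" -n "$namespace" create secret generic example-api-token \
      --from-file=example-api-token=/dev/stdin --dry-run=client -o yaml |
    kubectl --context "$context" -n "$namespace" replace -f -
}
```

Run `rotate_example_token '<context>' '<namespace>'`, and paste the new token when it waits.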

Before the first test, make sure the proxy uses the new value:

* **A `file:` value**: the proxy picks it up without a restart. In a pod, the file changes after a delay that can exceed a minute, so check its modification time first. Before you revoke the old token, run `ls -lL /etc/agent-proxy-secrets/example-api-token` in the proxy's container.
* **An `env:` value or a changed secrets file**: restart the proxy.
* **A [cloud secret manager](#values-from-a-cloud-secret-manager) value**: wait 5 minutes.

### Who can send a secrets file entry

A person allowed to edit credentials saved in your organization's settings can make any reference name any entry. That person can have the entry's secret sent, for example in a bearer header, to every host in its `allowed_hosts`. The secrets file doesn't mark what kind of secret each entry contains.

> [!WARNING]
>
> Give each entry the narrowest list of hosts it needs. A wildcard that covers all of AWS also covers endpoints run by other AWS customers, for example their API Gateway or S3 website hosts. An exact host can be shared too, such as `storage.googleapis.com`, where anyone can own a bucket. For that reason, keep in the file only secrets you'd trust to everyone who can edit credentials.

## Where a secret reference works

A secret reference works only in some fields and sessions, and you need a specific permission to save one:

* **Fields**: a bearer header value, a basic password, an OAuth 2.0 client credentials client secret or private key, or an OAuth 2.0 JWT bearer private key. A reference also works for an AWS SigV4 secret access key, and for a Google Cloud service account key and any additional header values saved with it.
* **Other fields and kinds of reference**: Anthropic refuses a reference in any other field, and any other kind of reference such as `file:<path>`, when you save the credential.
* **OAuth 2.0 client credentials**: when the client secret or private key is a reference, the form doesn't save a credential that also has additional headers. Such a credential with a resource or additional parameters does save, but each request that uses it is refused.
* **Who saves it**: someone with organization-wide permission to manage [Claude Tag](https://claude.com/docs/claude-tag/overview), the Slack integration. Permission for one Slack channel isn't enough. For who sees the checkbox for a reference, see [When the form offers secret references](#when-the-form-offers-secret-references).
* **Which sessions**: a reference works only for sessions through a self-hosted Agent Proxy.

## Secrets file entries

The secrets file is a YAML file on the Agent Proxy's machine. On a VM, make the secrets file mode 640, `root:agent-proxy`, so the proxy's account can read it but not change it. Set the `SELF_HOSTED_AGENT_PROXY_SECRETS_FILE` environment variable to its path. Each entry has an id of up to 256 letters, digits, `.`, `_`, and `-`.

This entry sends an API token from a file to `api.example.com`:

```yaml theme={null}
example-api-token:
  material: file:/etc/agent-proxy/secrets/example-api-token
  allowed_hosts: [api.example.com]
```
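
Because a bad secrets file stops the proxy from starting, it can help to check an id before you add it. This hypothetical helper is a sketch of the id rule, assuming "letters" means ASCII letters. It isn't the proxy's own validation.

```bash theme={null}
# Hypothetical check: 1 to 256 letters, digits, '.', '_', or '-'.
# Assumption: only ASCII letters count.
valid_entry_id() {
  local LC_ALL=C
  [ "${#1}" -le 256 ] && [[ $1 =~ ^[A-Za-z0-9._-]+$ ]]
}
```

For example, `valid_entry_id example-api-token` succeeds, and an id that contains a space or a `/` fails.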

### Hosts a secrets file entry allows

These rules limit where the Agent Proxy sends a secret:

* **`allowed_hosts`**: required. Each item is an exact host with at least one dot, or `*.` and a domain of at least two labels that you control. A bare `*` is refused, and so are wildcards over some shared domains. Don't use a wildcard over a domain where anyone can register a name. This list, not the credential's hosts, decides where a secret may go.
* **Anthropic's hosts**: keep them out of `allowed_hosts`. Otherwise, the secret or a Google Cloud ID token that the proxy creates can reach Anthropic.
* **TLS only**: a request that would carry a saved credential over plain HTTP is refused with HTTP 403, and nothing is sent to the host. `allowed_hosts` doesn't limit the port.

Give each entry the narrowest `allowed_hosts` it needs, for the reasons in [Who can send a secrets file entry](#who-can-send-a-secrets-file-entry). To add a best-effort block on S3 and Cloud Storage copies made with an AWS or Google Cloud key, turn on the [`storage` type of block](#block-dangerous-cloud-calls-from-the-proxy%E2%80%99s-identity).
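
The shape rule for an `allowed_hosts` item can be sketched as one pattern, because an exact host and a wildcard's domain both need at least two labels. The helper is hypothetical, and it assumes ordinary DNS labels of letters, digits, and inner hyphens.

```bash theme={null}
# Hypothetical check of an allowed_hosts item's shape only.
# Assumption: labels are ASCII letters and digits, with hyphens inside.
valid_host_shape() {
  local LC_ALL=C
  local label='[A-Za-z0-9]([A-Za-z0-9-]*[A-Za-z0-9])?'
  # An optional "*." prefix, then two or more labels joined by dots
  local pattern="^(\*\.)?${label}(\.${label})+\$"
  [[ $1 =~ $pattern ]]
}
```

It accepts `api.example.com` and `*.example.com`, and rejects `*`, `*.com`, and `localhost`. It can't tell whether you control a domain or whether the proxy refuses it as shared, so review those by hand.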

### Value sources for a secrets file entry

These rules cover an entry's `material` field and how the Agent Proxy reads the secrets file:

* **`material`**: the value's source: `file:<path>`, `env:<NAME>`, on AWS `aws-secretsmanager:<arn-or-name>`, or on Google Cloud `gcp-secretmanager:projects/<project>/secrets/<secret>/versions/<version>`. Don't write `inline:`, which puts the value in the file. A `file:` value is read on every request, so changes apply without a restart. An `env:` value is read at start.
* **`env:` on a VM**: keep secret values out of the unit's `Environment=` lines. Use `file:` material, or an `EnvironmentFile=` owned by root with mode 600. In that file, systemd can change values that contain backslashes or quotes, so keep `env:` for simple tokens.
* **Reading**: the proxy reads the secrets file only at start, and doesn't start if the file doesn't parse. It refuses with HTTP 502 each request that needs a value that is unreadable, is empty, or contains control characters.
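
For `env:` material on a VM, this minimal sketch writes one value into an `EnvironmentFile=` and refuses values that systemd could change. The function name is hypothetical, and the sketch assumes you run it as root so that root owns the file.

```bash theme={null}
# Hypothetical helper: set NAME=value in an environment file.
# Arguments: file path, variable name. Reads the value from standard input.
# Assumption: run as root, so the new file is owned by root.
save_env_value() {
  local file=$1 name=$2 value tmp
  read -rs value && [ -n "$value" ] || return 1
  case $value in
    *\\* | *\"* | *\'*)
      echo 'Value has a backslash or quote: use file: material' >&2
      return 1
      ;;
  esac
  # mktemp creates the file with mode 600
  tmp=$(mktemp "$file.XXXXXX") || return 1
  # Keep the other variables, and drop any earlier line for this name
  {
    grep -v "^$name=" "$file" 2>/dev/null || true
    printf '%s=%s\n' "$name" "$value"
  } > "$tmp"
  mv "$tmp" "$file"
}
```

Name the same path in the unit's `EnvironmentFile=` line, use `env:<NAME>` as the entry's `material`, and restart the proxy.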

## What each secret value holds

Store each secret value in the format that its credential type needs, because the Agent Proxy removes trailing newlines and reads the rest as stored:

* **Bearer**: the whole header value with its prefix, such as `Bearer ` followed by the token.
* **Basic**: the password alone. The username is typed in the form as plain text, and must not be empty or hold a colon or a control character. The proxy joins the two with a colon and sends `Authorization: Basic`.
* **OAuth 2.0 client credentials**: the client secret. For a client secret or any private key, JWT bearer included, the id's `allowed_hosts` must list both the token URL's host and every host the credential is used for. If either is missing, the proxy refuses the request.
* **A private key**: for client credentials or JWT bearer, the unencrypted key's PEM text, base64-encoded with no line breaks. Use `base64 -w0 <key-file>` on Linux, or `base64 -i <key-file>` on macOS. Use an RSA key of 2048 to 4096 bits in PKCS #1 or PKCS #8 form. Client credentials also accept an EC key on P-256, P-384, or P-521 in SEC 1 or PKCS #8 form.
* **AWS SigV4**: the whole credential as one line of JSON with `access_key_id` and `secret_access_key`, and `session_token` if it has one. For a SigV4 credential that contains a reference, put any session token in this JSON, because the credential saves none.
* **Google Cloud service account key**: the key file, as JSON or base64 on one line. The entry's `allowed_hosts` must list `oauth2.googleapis.com` and the hosts the tokens go to, such as hosts behind Identity-Aware Proxy (IAP), for which the proxy creates ID tokens from the key.
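
Two of these formats can be sketched as small Linux helpers that print the value to store. Both function names are hypothetical, and the first assumes the AWS values contain no quotes or backslashes, so they need no JSON escaping.

```bash theme={null}
# Hypothetical helper: build the one-line AWS SigV4 JSON value.
# Reads the access key id, the secret access key, and an optional session
# token from standard input, one per line.
# Assumption: the values contain no characters that JSON must escape.
sigv4_value() {
  local key_id secret session=''
  read -rs key_id && read -rs secret || return 1
  read -rs session || true
  if [ -n "$session" ]; then
    printf '{"access_key_id":"%s","secret_access_key":"%s","session_token":"%s"}' \
      "$key_id" "$secret" "$session"
  else
    printf '{"access_key_id":"%s","secret_access_key":"%s"}' "$key_id" "$secret"
  fi
}

# Hypothetical helper: base64-encode a PEM key on one line, after checking
# that OpenSSL can load it without a passphrase.
private_key_value() {
  openssl pkey -in "$1" -noout -passin pass: && base64 -w0 "$1"
}
```

Redirect the output into the secret's file or pipe it to `kubectl`, so that the value never prints to the terminal.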

### Enter and check each secret value

Enter each value yourself, and never put it on a command line or in chat. Pass any value longer than a short token, such as a private key's base64 text, on standard input from a file or a pipe. A terminal truncates a typed or pasted line at 4,095 characters on Linux and at 1,024 on macOS.

Check each value as the proxy's account, without printing it. Check the value's size, or for a private key, run `base64 -d <file> | openssl pkey -noout -passin pass:`.
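
A minimal sketch of a size check that also looks for the problems behind an HTTP 502: an unreadable file, an empty value, or control characters. The helper is hypothetical and approximates the proxy's rules rather than reproducing them.

```bash theme={null}
# Hypothetical check: print a secret file's size without printing its value.
check_secret_file() {
  local file=$1 value LC_ALL=C
  [ -r "$file" ] || { echo 'not readable' >&2; return 1; }
  # Command substitution drops trailing newlines. Map NUL bytes to another
  # control character first, because Bash would silently drop them too.
  value=$(tr '\000' '\001' < "$file")
  [ -n "$value" ] || { echo 'empty' >&2; return 1; }
  if [[ $value == *[[:cntrl:]]* ]]; then
    echo 'contains control characters' >&2
    return 1
  fi
  echo "${#value} bytes"
}
```

To run it as the proxy's account, use `sudo -u agent-proxy bash -c "$(declare -f check_secret_file); check_secret_file <file>"`.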

## Values from a cloud secret manager

On AWS or Google Cloud, the Agent Proxy reads values from [AWS Secrets Manager](#aws-secrets-manager-references) or [Google Cloud Secret Manager](#google-cloud-secret-manager-references) itself. For any other secret manager, [copy each secret into a file with a root script](#other-secret-managers-through-a-root-script).

### AWS Secrets Manager references

On AWS, the Agent Proxy reads AWS Secrets Manager itself, with these requirements and limits:

* **The `material` value**: `aws-secretsmanager:<arn-or-name>`, with the secret's ARN, or its name in the region that the `AWS_REGION` variable sets. Add `#<key>` to send one string field of a secret that contains a JSON object.
* **The identity**: on a VM, the instance profile, unless [another source](#where-the-agent-proxy-finds-its-aws-identity) supplies one. In Kubernetes, [give the proxy's pod its own IAM role](#where-the-agent-proxy-finds-its-aws-identity) through EKS Pod Identity or IAM roles for service accounts (IRSA). The identity needs `secretsmanager:GetSecretValue` on those secrets alone, and `kms:Decrypt` on a customer managed key. Any process on the VM can use that identity, so for `aws-secretsmanager:` material, grant it nothing else.
* **With an `identity: aws_credentials` entry**: sessions' calls use the identity that reads these secrets. Apply the [AWS limits](#limit-aws-permissions-for-session-calls), and keep [Secrets Manager and other risky hosts](#hosts-to-keep-out-of-a-cloud-identity-entry) out of that entry.
* **The network**: outbound 443 to the region's Secrets Manager endpoint, or a VPC endpoint for it.
* **Caching**: the proxy reuses each value for 5 minutes, so a rotated or revoked value can stay in use for up to 5 minutes.
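
These entries sketch both forms of the `material` value. The ids, the secret name, and the `token` key are hypothetical, and `<secret-arn>` stands for your secret's ARN.

```yaml theme={null}
# Hypothetical entry: the whole secret, named by its ARN
example-token-by-arn:
  material: aws-secretsmanager:<secret-arn>
  allowed_hosts: [api.example.com]
# Hypothetical entry: one string field of a JSON secret, named in AWS_REGION
example-token-field:
  material: aws-secretsmanager:example-api-credentials#token
  allowed_hosts: [api.example.com]
```

Leave no space before `#<key>`, because YAML reads a `#` after a space as the start of a comment.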

### Google Cloud Secret Manager references

On Google Cloud, the Agent Proxy reads Secret Manager as its own Google Cloud identity, with these requirements and limits:

* **The `material` value**: `gcp-secretmanager:projects/<project>/secrets/<secret>/versions/<version>`, where the version is a number or an alias such as `latest`. The proxy doesn't start when this value omits the version.
* **The identity**: on a VM, the attached service account, unless a [credential file](#google-cloud-identity-for-the-agent-proxy) names another. In Kubernetes, [set up Workload Identity](#google-cloud-identity-for-the-agent-proxy) so that the proxy reads secrets as its Kubernetes service account's identity. Grant the identity the Secret Manager Secret Accessor role on those secrets alone, and give the VM the `cloud-platform` scope. Any process on the VM can use that identity, so for `gcp-secretmanager:` material, grant it nothing else.
* **Workload Identity**: in Kubernetes, check that nothing else can run as that namespace and service account in any cluster sharing that workload identity pool.
* **With an `identity: gcp_access_token` entry**: sessions' calls use the identity that reads these secrets. Apply the [Google Cloud limits](#limit-google-cloud-roles-for-session-calls), and keep [Secret Manager and other risky hosts](#hosts-to-keep-out-of-a-cloud-identity-entry) out of that entry.
* **The network**: outbound 443 to `secretmanager.googleapis.com`, which works through Private Google Access.
* **Caching**: the proxy reuses each value for 5 minutes, so a new version behind `latest` takes effect, and a disabled one stops, within 5 minutes.
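
To grant the role on one secret rather than on the whole project, you can bind it at the secret. This sketch assumes the `gcloud` CLI and the role id `roles/secretmanager.secretAccessor`. The function name is hypothetical.

```bash theme={null}
# Hypothetical helper: grant read access to one secret, then print the
# matching material line for the secrets file.
# Arguments: project, secret name, IAM member such as serviceAccount:<email>.
grant_secret_access() {
  local project=$1 secret=$2 member=$3
  gcloud secrets add-iam-policy-binding "$secret" \
    --project="$project" \
    --member="$member" \
    --role=roles/secretmanager.secretAccessor > /dev/null &&
    # The version part is required, so name the latest alias
    printf 'material: gcp-secretmanager:projects/%s/secrets/%s/versions/latest\n' \
      "$project" "$secret"
}
```

Repeat the call for each secret that the proxy reads.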

### Other secret managers through a root script

For a secret manager other than AWS Secrets Manager or Google Cloud Secret Manager, write a root script that copies each secret into a file. Name each file with `file:` in the secrets file.

The script must meet these requirements:

* **Access**: it signs in as the VM's own identity, which may read those secrets alone. Any process on the VM can use that identity, so grant it nothing else.
* **Files**: it writes each value to `/run/agent-proxy-secrets/<id>`, mode 600, owned by the proxy's account, in a directory of mode 755, `root:root`. It writes to a temporary file there, made under `umask 077`, then moves it into place. It doesn't log values.
* **Revoked secrets**: it keeps the last file on a failure that means "try again later", such as a timeout. On any other failure, such as a deleted or disabled secret, it removes the file, so a revoked secret stops being sent.
* **Service**: it's owned by root and runs from its own root service, at boot before the proxy starts and then on a timer. Don't run it from the proxy's unit. A rotated-out or revoked value can stay in use for up to one interval, and longer while fetches keep failing for a reason that means "try again later".
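
The file and revocation requirements can be sketched as follows. `fetch_secret` is a hypothetical placeholder for your secret manager's client, and exit status 75 for "try again later" is a convention chosen for this sketch. The service and timer units aren't shown.

```bash theme={null}
#!/bin/bash
set -u
umask 077
DIR=/run/agent-proxy-secrets
OWNER=agent-proxy:agent-proxy

# Hypothetical placeholder: replace the body with your secret manager's client.
# It must print the value and return 0, return 75 for "try again later",
# or return any other status for a deleted, disabled, or denied secret.
fetch_secret() {
  return 75
}

sync_secret() {
  local id=$1 tmp status=0
  # Run as root, this makes the directory root:root with mode 755
  install -d -m 755 "$DIR" || return 1
  tmp=$(mktemp -p "$DIR") || return 1
  fetch_secret "$id" > "$tmp" || status=$?
  # Move a non-empty value into place in one step
  if [ "$status" -eq 0 ] && [ -s "$tmp" ] &&
    chown "$OWNER" "$tmp" && mv "$tmp" "$DIR/$id"; then
    return 0
  fi
  rm -f "$tmp"
  if [ "$status" -eq 75 ]; then
    echo "$id: temporary failure, kept the last file" >&2
  else
    # Any other failure removes the file, so the proxy stops sending the value
    rm -f "$DIR/$id"
    echo "$id: removed" >&2
  fi
  return 1
}

# Sync each id passed as an argument, and continue after a failure
for id in "$@"; do
  sync_secret "$id" || true
done
```

The script logs only ids and outcomes, never values.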

## Refuse secrets from your organization's settings

To refuse secrets saved in your organization's settings, set `SELF_HOSTED_AGENT_PROXY_ACCEPT_INLINE_SECRETS` to `false` in the proxy's environment. By default, the proxy accepts the secrets and tokens that Anthropic sends from credentials saved in your organization's settings. With `false`, the proxy tells Anthropic, and Anthropic then refuses each request through that proxy that needs one of these:

* A secret saved in your organization's settings
* A header value that a rule in a bundle adds
* A token for an OAuth sign-in
* A token made from a saved private key or service account key

The proxy itself also refuses any such value it's sent. It still gets the [Anthropic tokens it keeps](/docs/en/self-hosted-agent-proxy-deploy#how-runners-register-through-the-agent-proxy), which are the runner and session tokens that the Anthropic API accepts directly. Credentials that use a secret reference to the secrets file still work.

With the setting at `false`, Anthropic still stores what you save in your organization's settings. By default, [checks](/docs/en/self-hosted-agent-proxy-data#request-details-in-each-check) still carry the values your sessions' own requests hold, such as cookies, API keys in headers other than `Authorization`, and tokens in query strings.
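
On a VM, one way to apply the setting is a systemd drop-in file. This sketch assumes the unit is `agent-proxy.service` and that you run it as root. The function name and the drop-in file's name are hypothetical.

```bash theme={null}
# Assumption: the proxy's unit is agent-proxy.service
DROPIN_DIR=/etc/systemd/system/agent-proxy.service.d

# Hypothetical helper: write the drop-in file, reload systemd, and restart.
refuse_inline_secrets() {
  install -d -m 755 "$DROPIN_DIR" &&
    printf '[Service]\nEnvironment=SELF_HOSTED_AGENT_PROXY_ACCEPT_INLINE_SECRETS=false\n' \
      > "$DROPIN_DIR/refuse-inline-secrets.conf" &&
    systemctl daemon-reload &&
    systemctl restart agent-proxy
}
```

The value isn't a secret, so it can go in an `Environment=` line.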

## Cloud identity for the self-hosted Agent Proxy

You can give the [self-hosted Agent Proxy](/docs/en/self-hosted-agent-proxy) its own AWS or Google Cloud identity, and use that identity from entries in the proxy's [secrets file](#secrets-file-entries).

> [!WARNING]
>
> By default, sessions can make the calls that the proxy's cloud identity has permission for on the hosts that its secrets file entry lists, including writes and secret reads. Before you add the entry, apply the [AWS](#limit-aws-permissions-for-session-calls) or [Google Cloud](#limit-google-cloud-roles-for-session-calls) limits, including these:
>
> * **Roles**: don't grant Owner, Editor, or administrator-level roles or policies, or rights to manage IAM.
> * **Compute**: don't grant rights to change VMs, read disks, or deploy or run code in any account or project that hosts the proxy, a runner, or the [orchestrator](/docs/en/self-hosted-environments-configuration#on-demand-runners). The same limit applies in an account or project that has the proxy's cloud identity or secrets.
> * **Secrets**: grant read access to the secrets the proxy reads and no others, and keep [secret stores and other risky hosts](#hosts-to-keep-out-of-a-cloud-identity-entry) out of the entry.
> * **Blocks**: set the `SELF_HOSTED_AGENT_PROXY_BLOCK_DANGEROUS_CLOUD_CALLS` environment variable to `all`, or to a list of types if sessions need calls that `all` blocks. [These blocks](#block-dangerous-cloud-calls-from-the-proxy%E2%80%99s-identity) are off by default and best effort, so rely on the identity's permissions as the limit.
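
In Kubernetes, turning on every block might look like this pod spec fragment, assuming the proxy's container is named `agent-proxy`.

```yaml theme={null}
spec:
  containers:
    - name: agent-proxy   # Assumed container name
      env:
        - name: SELF_HOSTED_AGENT_PROXY_BLOCK_DANGEROUS_CLOUD_CALLS
          value: all
```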

## The proxy's own AWS identity

On AWS, to have the Agent Proxy sign sessions' requests as its AWS identity, set `identity: aws_credentials` in a secrets file entry, in place of its `material` field. The proxy then signs a request as that identity when the request's credential, saved in your organization's settings, uses the proxy's AWS identity.

The proxy signs only for that entry's `allowed_hosts`, which must be exact hosts, and the secrets file may contain only one such entry. In Kubernetes, [give the proxy's pod its own IAM role](#where-the-agent-proxy-finds-its-aws-identity) before you add this entry.
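
A minimal sketch of such an entry, limited to one bucket's own S3 host. The id, the bucket name, and the region are hypothetical.

```yaml theme={null}
# Hypothetical id, bucket, and region
aws-identity:
  identity: aws_credentials
  # Exact hosts only: no wildcards in this type of entry
  allowed_hosts: [example-bucket.s3.us-east-1.amazonaws.com]
```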

### Save a credential for the AWS identity entry

Restart the proxy after you add or change the entry. Then add a new custom connector to a bundle, as in the [example steps](#set-up-an-example-secret-reference) and under [the same conditions](#when-the-form-offers-secret-references). Fill in these fields, then click **Connect**:

* **Credential type**: **AWS attached IAM role**, in the list's **Self-hosted agent proxy** group
* **Allowed websites**: the entry's hosts

### Where the Agent Proxy finds its AWS identity

The Agent Proxy needs an AWS identity for [`aws-secretsmanager:` material](#aws-secrets-manager-references) or an `identity: aws_credentials` entry, and finds it as the AWS SDK does. Its sources include EKS Pod Identity, an IAM role for its service account, an ECS task role, the EC2 instance profile, and `AWS_*` environment variables set for it. Don't give the proxy's account a person's sign-in or access keys.

The proxy refuses a profile that uses IAM Identity Center, `aws login`, or `credential_process`. In Kubernetes, give the proxy's pod its own IAM role through EKS Pod Identity or IAM roles for service accounts (IRSA). If the pod has no role or other AWS credentials of its own and can reach instance metadata, the proxy uses the node's role.
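
With EKS Pod Identity, the link between the pod's service account and its role can be sketched with the AWS CLI. The function name is hypothetical, and the sketch assumes the cluster runs the EKS Pod Identity Agent and the role's trust policy allows `pods.eks.amazonaws.com`.

```bash theme={null}
# Hypothetical helper: give the proxy's service account its own IAM role.
# Arguments: cluster name, namespace, service account, role ARN.
# Assumption: the Pod Identity Agent and the role's trust policy are in place.
associate_proxy_role() {
  aws eks create-pod-identity-association \
    --cluster-name "$1" \
    --namespace "$2" \
    --service-account "$3" \
    --role-arn "$4"
}
```

Restart the proxy's pods afterward so that new pods pick up the association.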

### Limit AWS permissions for session calls

For sessions' calls, grant the proxy's AWS identity only what the calls need, within these limits:

* **Compute**: don't grant the rights ruled out in [Protect the Agent Proxy VM and its disk](/docs/en/self-hosted-agent-proxy-setup#protect-the-agent-proxy-vm-and-its-disk). Don't let it manage VMs or deploy or run code in any account that has the proxy, its identity, its secrets, a runner, or the [orchestrator](/docs/en/self-hosted-environments-configuration#on-demand-runners).
* **Policies and roles**: don't grant administrator-level policies, such as `AdministratorAccess`, or CloudFormation actions. Don't grant `iam:PassRole` on the proxy's role, the orchestrator's role, or any role that can read the proxy's secrets or a proxy, runner, or orchestrator disk. Don't let it assume any of these roles or change code that runs under them.
* **Sharing**: don't let it set resource policies or object ACLs, share resources, export data, or change or bypass S3 Object Lock retention and legal hold settings.
* **Data**: list each bucket's own S3 host in the entry, grant S3 access per bucket and prefix, and keep S3 Block Public Access on. A [Claude Tag bundle](https://claude.com/docs/claude-tag/concepts/glossary#bundle)'s [path limits](/docs/en/self-hosted-agent-proxy-setup#hosts-that-sessions-reach-through-the-agent-proxy) don't check the object that a copy reads or the objects that a batch delete removes. To refuse S3 copies and batch deletes, turn on the [`storage` type of block](#types-of-cloud-call-the-agent-proxy-can-block).

Read-only policies for Amazon ECR, AWS CodeArtifact, and Amazon S3 can include calls that return a token. Such a token works outside the proxy until it expires, for up to 12 hours. Omit those calls from the identity's policy unless sessions need them. The [`credentials` type of block](#types-of-cloud-call-the-agent-proxy-can-block) covers the ECR, CodeArtifact, S3 Access Grants, and S3 Express token calls.
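
As a sketch of granting S3 access per bucket and prefix, this hypothetical helper prints a read-only IAM policy that names only two actions. It assumes the standard `aws` partition and that sessions need only to list and read objects.

```bash theme={null}
# Hypothetical helper: print a policy that reads one prefix of one bucket.
# Arguments: bucket name, prefix without a trailing slash.
# Assumption: sessions need only s3:GetObject and s3:ListBucket.
s3_read_policy() {
  local bucket=$1 prefix=$2
  cat <<EOF
{
  "Version": "2012-10-17",
  "Statement": [
    {
      "Effect": "Allow",
      "Action": "s3:GetObject",
      "Resource": "arn:aws:s3:::$bucket/$prefix/*"
    },
    {
      "Effect": "Allow",
      "Action": "s3:ListBucket",
      "Resource": "arn:aws:s3:::$bucket",
      "Condition": { "StringLike": { "s3:prefix": "$prefix/*" } }
    }
  ]
}
EOF
}
```

Naming each action, rather than using a pattern such as `s3:Get*`, keeps the token-returning calls out of the policy.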

## Google Cloud identity for the Agent Proxy

The Agent Proxy needs a Google Cloud identity when your secrets file [reads Google Cloud Secret Manager](#google-cloud-secret-manager-references) or [adds Google Cloud tokens](#google-cloud-tokens-from-the-proxy%E2%80%99s-identity) to sessions' requests. Otherwise, skip this section.

Give the proxy a service account, not a person's sign-in. It finds the account as Google Cloud's Application Default Credentials do:

* **On a Google Cloud VM or in GKE**: unless the `GOOGLE_APPLICATION_CREDENTIALS` environment variable is set, the proxy uses the VM's attached service account, or the Kubernetes service account's identity with Workload Identity. It gets either one from the metadata server. In GKE, set up Workload Identity for the proxy's Kubernetes service account, because without it the proxy can use the node's service account.
* **From a credential file**: set the `GOOGLE_APPLICATION_CREDENTIALS` environment variable to the file's path, such as on a machine outside Google Cloud. The proxy starts even with a bad file, so send a test request.
* **Network**: the proxy reaches the metadata server over plain HTTP. Over HTTPS, it reaches `secretmanager.googleapis.com` and the token hosts that its credential file names, such as `oauth2.googleapis.com`, `sts.googleapis.com`, and `iamcredentials.googleapis.com`. These calls work through Private Google Access.
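
To catch a fallback to the node's service account, you can ask the metadata server which identity it hands out. This hypothetical helper is a sketch that assumes `curl` is available where the proxy runs and that `GOOGLE_APPLICATION_CREDENTIALS` isn't set.

```bash theme={null}
# Hypothetical check: compare the metadata server's default identity with the
# one you expect. Argument: the expected identity.
# Assumption: GOOGLE_APPLICATION_CREDENTIALS isn't set for the proxy.
expect_gcp_identity() {
  local actual
  actual=$(curl -sf -H 'Metadata-Flavor: Google' \
    http://metadata.google.internal/computeMetadata/v1/instance/service-accounts/default/email) ||
    return 1
  echo "$actual"
  [ "$actual" = "$1" ]
}
```

Run it on the proxy's VM, or in a pod that uses the proxy's Kubernetes service account.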

A credential file can hold a service account key, a Workload Identity Federation configuration, or a service account impersonation configuration whose source is one of those two. For federation, the token must come from a file or from a URL on a loopback or link-local IP address. The proxy refuses AWS, executable, and certificate sources.

ID tokens with federation need `service_account_impersonation_url` in the file. For impersonation, or for ID tokens with federation, the source credentials or federated principal need the Service Account Token Creator role on the service account.
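
A minimal sketch of that grant, bound on the one service account rather than on the project. It assumes the `gcloud` CLI and the role id `roles/iam.serviceAccountTokenCreator`. The function name is hypothetical.

```bash theme={null}
# Hypothetical helper: let one principal create tokens for one service account.
# Arguments: project, service account email, IAM member string of the source
# credentials or federated principal.
grant_token_creator() {
  gcloud iam service-accounts add-iam-policy-binding "$2" \
    --project="$1" \
    --member="$3" \
    --role=roles/iam.serviceAccountTokenCreator
}
```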

## Google Cloud tokens from the proxy's identity

To add Google Cloud tokens to sessions' requests, set `identity: gcp_access_token` or `identity: gcp_id_token` in a secrets file entry, in place of its `material` field.

With such an entry, the Agent Proxy creates a token as its own Google Cloud identity, and adds it to requests to the entry's hosts. The secrets file may contain only one entry of each kind.

This example has one entry of each kind:

```yaml theme={null}
gcp-access:
  identity: gcp_access_token
  allowed_hosts: [storage.googleapis.com, bigquery.googleapis.com]
  scopes: [https://www.googleapis.com/auth/cloud-platform]
gcp-id:
  identity: gcp_id_token
  allowed_hosts: [example.com]
```

In a `gcp_access_token` entry, the `scopes` field limits the scopes that a request may ask for. To limit what a token can do, rely on the [identity's roles](#limit-google-cloud-roles-for-session-calls), not on `scopes`. In a `gcp_id_token` entry, the `audiences` field can name, for each allowed host, the only audiences that a token for that host may be for. With none listed, the audience must be the host's own URL.

Limit each entry's hosts by its type:

* **`gcp_access_token`**: list only Google's API hosts, because the proxy refuses calls to other hosts. A Private Service Connect endpoint under a DNS name of your own isn't a Google API host.
* **`gcp_id_token`**: keep Google's API hosts out of `allowed_hosts`, because most blocks for dangerous cloud calls don't cover that entry.
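
A minimal sketch that checks parsed secrets file entries against these host limits and the limit of one entry of each kind. It assumes that a Google API host is any name under `googleapis.com`, which may not match the proxy's own definition. The function name and the sample entries are hypothetical.

```python
from collections import Counter

KINDS = ("gcp_access_token", "gcp_id_token")


def entry_problems(entries: dict[str, dict]) -> list[str]:
    """Hypothetical helper: check Google Cloud token entries from a secrets file."""
    counts = Counter(entry.get("identity") for entry in entries.values())
    problems = [f"more than one {kind} entry" for kind in KINDS if counts[kind] > 1]

    for name, entry in entries.items():
        kind = entry.get("identity")
        for host in entry.get("allowed_hosts", []):
            # Assumption: Google API hosts are the names under googleapis.com.
            google_api = host.endswith(".googleapis.com")
            if kind == "gcp_access_token" and not google_api:
                problems.append(f"{name}: {host} is not a Google API host")
            if kind == "gcp_id_token" and google_api:
                problems.append(f"{name}: remove Google API host {host}")
    return problems


# Hypothetical entries, each with a host that belongs in the other entry.
swapped = {
    "gcp-access": {"identity": "gcp_access_token", "allowed_hosts": ["example.com"]},
    "gcp-id": {"identity": "gcp_id_token", "allowed_hosts": ["storage.googleapis.com"]},
}
for problem in entry_problems(swapped):
    print(problem)
```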

### Save a credential for a Google Cloud token entry

Restart the proxy after you add or change the entry. Then add a new custom connector to a bundle, as in the [example steps](#set-up-an-example-secret-reference) and under [the same conditions](#when-the-form-offers-secret-references). Enter the entry's hosts in the **Allowed websites** field.

Set **Credential type** to the type that matches the entry's `identity` value, from the list's **Self-hosted agent proxy** group. Fill in that type's field, then click **Connect**:

* **`gcp_access_token`**: choose **GCP workload identity access token**. If the entry lists `scopes`, enter only scopes from that list in **OAuth scopes (optional)**. Leave the field empty only if the entry allows the default scope, `https://www.googleapis.com/auth/cloud-platform`.
* **`gcp_id_token`**: choose **GCP workload identity IAP**. Enter the audience that your service expects in **Audience**, or leave the field empty to use the first host's URL. Every host gets this audience, so list it in the entry's `audiences` field for each host whose URL differs from it and for each host that already has audiences listed.
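
To compare what you enter in the form with the entry, a sketch like this one may help. It takes each host's URL and the audiences already listed for each host as input. The function names, hosts, and URLs are hypothetical.

```python
DEFAULT_SCOPE = "https://www.googleapis.com/auth/cloud-platform"


def scopes_fit(entered: list[str], entry_scopes: list[str]) -> bool:
    """Hypothetical helper: for an entry that lists scopes, do the form's scopes fit that list?"""
    # An empty field falls back to the default scope.
    return set(entered or [DEFAULT_SCOPE]) <= set(entry_scopes)


def hosts_missing_audience(
    host_urls: dict[str, str], audiences: dict[str, list[str]], audience: str = ""
) -> list[str]:
    """Hypothetical helper: hosts that still need the audience listed."""
    audience = audience or next(iter(host_urls.values()))  # empty field: first host's URL
    missing = []
    for host, url in host_urls.items():
        listed = audiences.get(host, [])  # audiences already listed for this host
        needs_listing = bool(listed) or audience != url
        if needs_listing and audience not in listed:
            missing.append(host)
    return missing


# With Audience left empty, the second host also gets the first host's URL.
print(hosts_missing_audience({"a.example.com": "<url-of-a>", "b.example.com": "<url-of-b>"}, {}))
# ['b.example.com']
```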

### Limit Google Cloud roles for session calls

For sessions' calls, grant the proxy's Google Cloud identity only what the calls need, within these limits:

* **Identities**: don't let it run code or commands as itself, as the [orchestrator](/docs/en/self-hosted-environments-configuration#on-demand-runners), or as any identity with access to the proxy's secrets or a proxy, runner, or orchestrator disk. Don't let it impersonate those identities.
* **Projects**: don't let it deploy code in a project that has the proxy, its service account, its secrets, a runner, or the orchestrator. For model calls in any project, use a custom role with `aiplatform.endpoints.predict`, because `roles/aiplatform.user` can also run training jobs.
* **Roles**: don't grant it Service Account User or Service Account Token Creator on itself, the orchestrator's service account, or their project, folder, or organization. Don't grant Owner, Editor, or any role that grants roles or creates service account keys. Leave in place the Token Creator grant that a [credential file](#google-cloud-identity-for-the-agent-proxy)'s federation or impersonation needs. Don't let sessions use the federated principal or source credentials that have that grant.
* **Data**: grant access per bucket or dataset, without admin roles. To let sessions run BigQuery queries, also grant BigQuery Job User on a project. Turn on uniform bucket-level access and public access prevention for buckets that sessions can write to.
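
For model calls, a minimal sketch of the custom role's definition, assuming sessions need only the predict permission. The title and description are hypothetical.

```python
import json

# Title and description are hypothetical; the permission is the one named above.
role = {
    "title": "Agent Proxy predict only",
    "description": "Model calls without training jobs",
    "stage": "GA",
    "includedPermissions": ["aiplatform.endpoints.predict"],
}

print(json.dumps(role, indent=2))
```

Save the output to a file and pass it to `gcloud iam roles create` with `--project` and `--file`. Add a permission only when a session's call needs it.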

A [bundle's method and path limits](/docs/en/self-hosted-agent-proxy-setup#hosts-that-sessions-reach-through-the-agent-proxy) check only what a request shows, so a batch or copy request can act on other objects the identity can reach. To refuse batch requests, turn on at least one [type of block](#types-of-cloud-call-the-agent-proxy-can-block). The `storage` type also covers some Cloud Storage copies.

Don't grant the proxy's Google Cloud identity the rights ruled out in [Protect the Agent Proxy VM and its disk](/docs/en/self-hosted-agent-proxy-setup#protect-the-agent-proxy-vm-and-its-disk), such as reading disks. Check roles at each level, from each VM's disk and service account up to the organization. Check read-only roles too, because some include read access to disks.
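
One way to start that review is to scan each level's IAM policy, such as the output of `gcloud projects get-iam-policy PROJECT_ID --format=json`, for roles that these limits rule out. In this sketch, the role list is an incomplete assumption, and the function, service account, and policies are hypothetical. It matches direct grants by role name only, so it misses grants through groups and roles that include disk access.

```python
# Assumption: an incomplete list of predefined roles that the limits rule out.
RULED_OUT = {
    "roles/owner",
    "roles/editor",
    "roles/iam.serviceAccountUser",
    "roles/iam.serviceAccountTokenCreator",
    "roles/iam.serviceAccountKeyAdmin",
    "roles/resourcemanager.projectIamAdmin",
    "roles/aiplatform.user",
}


def ruled_out_grants(policies: dict[str, dict], member: str) -> list[tuple[str, str]]:
    """Hypothetical helper: (level, role) pairs granted directly to the member."""
    return [
        (level, binding["role"])
        for level, policy in policies.items()
        for binding in policy.get("bindings", [])
        if member in binding.get("members", []) and binding["role"] in RULED_OUT
    ]


# Hypothetical identity and policies, one policy per level.
proxy = "serviceAccount:proxy@example-project.iam.gserviceaccount.com"
policies = {
    "project": {"bindings": [{"role": "roles/bigquery.jobUser", "members": [proxy]}]},
    "folder": {"bindings": [{"role": "roles/editor", "members": [proxy]}]},
}
print(ruled_out_grants(policies, proxy))  # [('folder', 'roles/editor')]
```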

## Block dangerous cloud calls from the proxy's identity

To add best-effort blocks on sessions' calls that can expose secrets, cloud credentials, or the proxy's machine, set the `SELF_HOSTED_AGENT_PROXY_BLOCK_DANGEROUS_CLOUD_CALLS` environment variable. The variable applies to calls that use an `identity: aws_credentials` or `identity: gcp_access_token` entry, and in part to a `gcp_id_token` entry. By default it's empty and blocks none of these calls.

If you set `all` or list the [`storage` type](#types-of-cloud-call-the-agent-proxy-can-block), S3 and Cloud Storage copies made with another credential, such as a saved key, can also fail. No other type applies to those credentials, so limit them with their own permissions. The blocks are best effort, so rely on the identity's [AWS permissions](#limit-aws-permissions-for-session-calls) or [Google Cloud roles](#limit-google-cloud-roles-for-session-calls) as the limit, and check the [hosts to keep out of the entry](#hosts-to-keep-out-of-a-cloud-identity-entry).

The value to set depends on what sessions do with the identity:

* **S3 reads, Google Cloud `GET` reads, and BigQuery queries only**: set `all`, which blocks every [type of call](#types-of-cloud-call-the-agent-proxy-can-block). Sessions' calls as the AWS identity are then limited to S3 reads on a bucket's own host. With a `gcp_access_token` entry, only BigQuery queries and jobs, and `GET` and `HEAD` reads that no type blocks, go through.
* **Other calls**: list only the [types](#types-of-cloud-call-the-agent-proxy-can-block) whose calls sessions don't need. Omit `read-only` if sessions write, call other AWS services, or send Google Cloud calls as `POST`, such as predictions on Google Cloud's Agent Platform. To block the other four types, set `secrets,credentials,compute,storage`.
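
The two cases can be sketched as one function that starts from every type and drops the types whose calls sessions need. The function name is hypothetical, and the order of the types is an assumption taken from the example value.

```python
TYPES = ["secrets", "credentials", "compute", "storage", "read-only"]


def block_value(omit: set[str]) -> str:
    """Hypothetical helper: build the variable's value without the omitted types."""
    blocked = [kind for kind in TYPES if kind not in omit]
    # With nothing omitted, "all" blocks every type.
    return "all" if blocked == TYPES else ",".join(blocked)


print(block_value(set()))                     # all
print(block_value({"read-only"}))             # secrets,credentials,compute,storage
# S3 copies aren't reads, so allowing them means omitting both types.
print(block_value({"read-only", "storage"}))  # secrets,credentials,compute
```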

To turn on the blocks, [set the variable and restart the proxy](/docs/en/self-hosted-agent-proxy-reference#run-the-agent-proxy-as-a-service). Then check that the proxy's log has an `agent_proxy_dangerous_cloud_calls_blocked` line with the value you set. If the line is missing, the blocks are off, so [update the proxy](/docs/en/self-hosted-agent-proxy-troubleshooting#update-the-agent-proxy-or-replace-its-key).
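
A minimal sketch of that log check, assuming the value appears exactly as you set it on the same line as the event name. The log's format may differ, and the function name is hypothetical.

```python
import re
from collections.abc import Iterable

EVENT = "agent_proxy_dangerous_cloud_calls_blocked"


def blocks_logged(lines: Iterable[str], value: str) -> bool:
    """Hypothetical helper: does any line have the event and the whole value?"""
    # Match the value as a whole, because "all" is also a substring of "calls"
    # and "secrets" is a prefix of "secrets,credentials".
    whole_value = re.compile(rf"(?<![\w,-]){re.escape(value)}(?![\w,-])")
    # Assumption: the event and the value share one line.
    return any(EVENT in line and whole_value.search(line) for line in lines)
```

Pass only the lines written since the last restart, so that a line from an earlier run doesn't count.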

### Types of cloud call the Agent Proxy can block

To block some types of cloud call, set the `SELF_HOSTED_AGENT_PROXY_BLOCK_DANGEROUS_CLOUD_CALLS` environment variable to a comma-separated list, such as `secrets,credentials`. If the list has an unknown value, the proxy doesn't start. Use `all` where you can, because a call of one type can lead to access that another type blocks.

Anthropic's [check of each request](/docs/en/self-hosted-agent-proxy-data#request-details-in-each-check) applies the blocks, so calls can start failing while the proxy's version stays the same. This happens if Anthropic adds calls to a type that you block, or adds a type while you use `all`. To keep a fixed set of types, list them by name.
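
Because an unknown value stops the proxy from starting, you might validate the value before a restart. This sketch assumes exact, lowercase names with no spaces, which may be stricter than the proxy. The function name is hypothetical.

```python
KNOWN_TYPES = {"secrets", "credentials", "compute", "storage", "read-only"}


def parse_blocks(value: str) -> set[str]:
    """Hypothetical helper: return the blocked types, or raise on unknown names."""
    if not value:
        return set()  # the default: no types blocked
    names = set(value.split(","))  # Assumption: no trimming or case folding
    unknown = names - KNOWN_TYPES - {"all"}
    if unknown:
        raise ValueError(f"unknown value: {', '.join(sorted(unknown))}")
    # "all" expands to the types listed here, but it also covers types added later.
    return set(KNOWN_TYPES) if "all" in names else names


print(sorted(parse_blocks("secrets,credentials")))  # ['credentials', 'secrets']
```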

This table gives examples of the services and calls each type blocks:

| Type | AWS | Google Cloud |
| :- | :- | :- |
| `secrets` | Secrets Manager, the Systems Manager API, and KMS | Secret Manager, Parameter Manager, and Cloud KMS |
| `credentials` | STS, IAM, and some calls that return another service's token | STS, IAM, API keys, `setIamPolicy` calls, and services such as Cloud Build and GKE |
| `compute` | EC2 and EBS | Compute Engine calls that write, or that read a VM's serial console output or screenshots |
| `storage` | S3 copies and batch deletes | Some Cloud Storage copies |
| `read-only` | Every call except S3 `GetObject`, `HeadObject`, `HeadBucket`, `ListObjects`, `ListObjectsV2`, and `GetBucketLocation` on a bucket's or access point's own host | Every call except `GET` and `HEAD` reads and BigQuery queries and jobs |

With any type listed, some calls that reach these services indirectly fail too, such as AWS CloudFormation calls, Google Cloud batch requests, and form bodies sent to Google APIs.
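
The AWS side of the `read-only` row can be sketched as an allowlist of S3 actions plus a host check. The sketch assumes that a bucket's or access point's own host means a virtual-hosted-style S3 name, and it ignores variants such as dual-stack hosts. The function and bucket names are hypothetical.

```python
import re

S3_READS = {
    "GetObject", "HeadObject", "HeadBucket",
    "ListObjects", "ListObjectsV2", "GetBucketLocation",
}
# Assumption: "own host" means the bucket or access point name is part of the host.
OWN_HOST = re.compile(r".+\.s3(-accesspoint)?(\.[a-z0-9-]+)?\.amazonaws\.com")


def passes_read_only(action: str, host: str) -> bool:
    """Hypothetical model of which AWS calls the read-only type lets through."""
    return action in S3_READS and OWN_HOST.fullmatch(host) is not None


print(passes_read_only("GetObject", "my-bucket.s3.us-east-1.amazonaws.com"))  # True
print(passes_read_only("PutObject", "my-bucket.s3.us-east-1.amazonaws.com"))  # False
# A path-style request goes to the shared S3 host, not the bucket's own host.
print(passes_read_only("GetObject", "s3.us-east-1.amazonaws.com"))            # False
```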

On Google Cloud, the `read-only` type has these limits:

* **Secret and credential reads**: on its own, it allows `GET` calls that other types block, such as Secret Manager reads. List it with the other types, or set `all`.
* **BigQuery**: queries and jobs can still write or export data, even with `all`. Grant the identity no BigQuery roles beyond BigQuery Data Viewer and BigQuery Job User. Those roles still allow exports, and a job can write to any dataset or bucket that grants the identity write access. Use [VPC Service Controls](https://docs.cloud.google.com/bigquery/docs/vpc-sc) to limit where data can go.
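
A simplified model of both limits, covering only the `secrets` and `read-only` types. The function name is hypothetical, and Anthropic's check looks at more than this sketch does.

```python
# Examples of the services that the secrets type covers on Google Cloud.
SECRET_SERVICES = {
    "Secret Manager",
    "Parameter Manager",
    "Cloud KMS",
}


def is_blocked(types: set[str], method: str, service: str, bigquery_job: bool) -> bool:
    """Hypothetical model of two block types for a gcp_access_token entry."""
    if "secrets" in types and service in SECRET_SERVICES:
        return True
    if "read-only" in types and method not in ("GET", "HEAD"):
        return not bigquery_job
    return False


secret = ("GET", "Secret Manager", False)
job = ("POST", "BigQuery", True)

print(is_blocked({"read-only"}, *secret))             # False: a GET read passes
print(is_blocked({"read-only", "secrets"}, *secret))  # True
print(is_blocked({"read-only", "secrets"}, *job))     # False: the job may still write
```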

### Hosts to keep out of a cloud identity entry

Calls that use an `aws_credentials` or `gcp_access_token` entry run as the proxy's cloud identity, so sessions could read its cloud secrets or get cloud credentials that work outside the proxy.

> [!WARNING]
>
> Whether or not you set the `SELF_HOSTED_AGENT_PROXY_BLOCK_DANGEROUS_CLOUD_CALLS` environment variable, keep these kinds of host out of that entry's `allowed_hosts`:
>
> * **Secret and key stores**: such as AWS Secrets Manager, AWS Systems Manager, AWS KMS, Google Cloud Secret Manager, Parameter Manager, and Cloud KMS
> * **Identity services**: such as STS and IAM
> * **AWS CloudFormation**
> * **Services that run commands as the caller**: such as `cloudcli.googleapis.com` and `geminicloudassist.googleapis.com`
> * **Shared hosts**: such as `www.googleapis.com`, which serves several Google APIs
>
> Apply the [AWS](#limit-aws-permissions-for-session-calls) or [Google Cloud](#limit-google-cloud-roles-for-session-calls) limits before you list services that manage VMs or deploy or run code, such as EC2, Lambda, ECS, and Compute Engine. Don't let the identity manage VMs or deploy or run code in any account or project that has the proxy, its identity, its secrets, a runner, or the [orchestrator](/docs/en/self-hosted-environments-configuration#on-demand-runners).
>
> Without the `read-only` type, some of these calls stay unblocked, such as Lambda calls and most ECS calls. Even with `all`, most Compute Engine `GET` reads stay unblocked.
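
A minimal sketch that flags the kinds of host in this warning by the first label of the host name. The label sets are incomplete assumptions based on each service's usual endpoint name, and the function name is hypothetical. An empty result doesn't show that the hosts are safe.

```python
# Assumption: usual endpoint prefixes for the services in the warning.
KEEP_OUT = {
    ".amazonaws.com": {"secretsmanager", "ssm", "kms", "sts", "iam", "cloudformation"},
    ".googleapis.com": {
        "secretmanager", "parametermanager", "cloudkms", "sts", "iam",
        "iamcredentials", "cloudcli", "geminicloudassist", "www",
    },
}


def hosts_to_remove(allowed_hosts: list[str]) -> list[str]:
    """Hypothetical helper: hosts to keep out of a cloud identity entry."""
    flagged = []
    for host in allowed_hosts:
        # Treat an AWS FIPS endpoint, such as kms-fips, as the same service.
        service = host.split(".")[0].removesuffix("-fips")
        for suffix, services in KEEP_OUT.items():
            if host.endswith(suffix) and service in services:
                flagged.append(host)
    return flagged


print(hosts_to_remove(["storage.googleapis.com", "www.googleapis.com", "sts.amazonaws.com"]))
# ['www.googleapis.com', 'sts.amazonaws.com']
```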

## Next steps

* [Hooks and redaction](/docs/en/self-hosted-agent-proxy-hooks): request hooks, redacting header and query values, and stripping headers
* [What the self-hosted Agent Proxy sends to Anthropic](/docs/en/self-hosted-agent-proxy-data): data flow, request checks, API calls, and GitHub traffic
* [Agent Proxy reference](/docs/en/self-hosted-agent-proxy-reference): settings, exit statuses, files, ports, and refused address ranges