# What the self-hosted Agent Proxy sends to Anthropic
Source: https://code.claude.com/docs/en/self-hosted-agent-proxy-data

See what a self-hosted Agent Proxy sends to Anthropic, including request checks, API calls, and relayed GitHub traffic, and how to keep values out of that traffic.

The [self-hosted Agent Proxy](/docs/en/self-hosted-agent-proxy) runs in your network, but some data from your sessions' requests reaches Anthropic, including:

* **API calls**: model calls, claude.ai connector calls, token redemption, and the session's transcript of what Claude reads and writes
* **Checks**: descriptions of requests, which the proxy sends before it forwards them. One check can cover a session's connections to the Anthropic API.
* **Relayed GitHub traffic**: in sessions that use [Anthropic-managed git](#github-traffic-the-proxy-relays)

For the records Anthropic can keep, see [What Anthropic keeps from Agent Proxy traffic](#what-anthropic-keeps-from-agent-proxy-traffic).

## Data flow through the self-hosted Agent Proxy

Anthropic tokens are the runner and session tokens that the Anthropic API accepts directly. For what each part, token, and secret is, see [Secrets and data in each part of a proxy setup](#secrets-and-data-in-each-part-of-a-proxy-setup).

This diagram shows the traffic that goes through the proxy, and what each path carries:

![Diagram of data flow between a runner and its session, the self-hosted Agent Proxy, Anthropic, GitHub, and other services and hosts. Arrows A through H are described in the table that follows.](https://mintcdn.com/claude-code/YB7cfQ3GGHWloF2k/images/self-hosted-agent-proxy-data-flow.svg?fit=max\&auto=format\&n=YB7cfQ3GGHWloF2k\&q=85\&s=8f44c60a6566151482455c55e4f2ce11)

The following table lists each arrow in the diagram, with its path and what it carries:

| Arrow | Path | What it carries |
| :- | :- | :- |
| A | Runner and session to the proxy | The session's requests, Anthropic API calls included, and HTTPS clones by a runner without Anthropic-managed git. By default, also the runner's registration and polling. |
| B | Proxy to Anthropic | [Checks](#request-details-in-each-check), which describe a request with details such as method, host, and path. By default, checks also include the query string and header values, including cookies and API keys, but they omit the value of `Authorization`. Checks carry the session's credential. When that credential [works only through the proxy](/docs/en/self-hosted-agent-proxy-deploy#how-runners-register-through-the-agent-proxy), they carry the Anthropic token that the proxy keeps for it instead. Today, checks don't include request or response bodies. |
| C | Anthropic to the proxy | Anthropic's answer to each check, which can carry [secrets and tokens](#credentials-with-a-self-hosted-agent-proxy) from credentials saved in your organization's settings |
| D | Proxy to Anthropic | [API calls](#api-calls-through-the-agent-proxy), including model calls, [claude.ai connector calls](/docs/en/self-hosted-environments-deploy#connector-traffic-leaves-your-network), and the session's transcript. The proxy decrypts them and, on some API routes that include model calls, redeems the session's token for the matching Anthropic token. For a session whose tokens also work without the proxy, such as on a runner that [registers directly](/docs/en/self-hosted-agent-proxy-deploy#register-a-runner-directly-with-anthropic), the proxy can pass the connection through without decrypting it. |
| E | Proxy to Anthropic | [Token redemption](#api-calls-through-the-agent-proxy), which can carry the request's unredacted path, without its query string. When a runner registers, it carries the [secret that the runner starts with](#secrets-and-data-in-each-part-of-a-proxy-setup). |
| F | Proxy to Anthropic | [The proxy's own calls](#calls-the-agent-proxy-makes-for-itself) to get tokens with its key, send heartbeats, and fetch the certificate authority (CA) certificate for the GitHub relay. Also Claude Code's download of the proxy. |
| G | Proxy to Anthropic, then GitHub | [Relayed GitHub traffic](#github-traffic-the-proxy-relays), sent whole, with its headers, cookies, query string, and body, less the headers the proxy removes. Anthropic also receives GitHub's response. |
| H | Proxy to services and hosts, in your network or outside it | Allowed requests, forwarded from your network. Today, bodies pass directly between the proxy and the host, except in relayed GitHub traffic. When the host is Anthropic's, the request reaches Anthropic or [the provider that serves the site](#request-details-in-each-check), body included. |

The proxy doesn't send the following credentials to Anthropic, unless one appears in a response to the session because a service repeats it or a [call that uses the proxy's cloud identity](/docs/en/self-hosted-agent-proxy-credentials#hosts-to-keep-out-of-a-cloud-identity-entry) returns it:

* The credentials of the proxy's own cloud identity
* A secret from the [secrets file](/docs/en/self-hosted-agent-proxy-credentials#secrets-file-entries), or a Google Cloud ID token the proxy creates, when the entry's `allowed_hosts` includes no Anthropic host

What the session reads can reach Anthropic, such as in its [transcript](#api-calls-through-the-agent-proxy). For traffic that doesn't go through the proxy, see [Runner traffic that skips the Agent Proxy](/docs/en/self-hosted-agent-proxy-deploy#runner-traffic-that-skips-the-agent-proxy) and [Paths a session keeps around the Agent Proxy](/docs/en/self-hosted-agent-proxy-deploy#paths-a-session-keeps-around-the-agent-proxy).
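
To see how arrows B, G, and H combine for a single request, the following minimal sketch lists the parts of a request that can reach Anthropic. It assumes default settings with no redaction, stripping, or request hook, and it leaves out connections to the Anthropic API (arrows D and E). The function name and the part labels are hypothetical, not names the proxy uses.

```python
# Hypothetical labels for what a check carries by default (arrow B).
CHECK_PARTS = {"method", "host", "path", "query", "headers"}


def parts_reaching_anthropic(*, relayed_github: bool, anthropic_host: bool) -> set:
    """Return the request parts that can reach Anthropic (hypothetical helper)."""
    parts = set(CHECK_PARTS)
    if relayed_github:
        # Arrow G: the whole request, plus GitHub's response.
        parts |= {"body", "response"}
    if anthropic_host:
        # Arrow H: the forwarded request reaches Anthropic or the site's provider.
        parts.add("body")
    return parts


internal = parts_reaching_anthropic(relayed_github=False, anthropic_host=False)
github = parts_reaching_anthropic(relayed_github=True, anthropic_host=False)
print(sorted(github - internal))  # ['body', 'response']
```

The sketch covers only the proxy's paths. A body that the session reads can still reach Anthropic in the transcript.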

### Secrets and data in each part of a proxy setup

The orchestrator, runner, session, Agent Proxy, and Anthropic each hold different secrets and data:

* **[Orchestrator](/docs/en/self-hosted-environments-configuration#on-demand-runners)**: optional, but recommended. It has your [environment secret](/docs/en/self-hosted-environments#key-concepts), the credential that registers runners. It starts a runner for each queued session that has no runner available. When each runner starts on a different host from the orchestrator, the secret stays off the runners.
* **Runner**: a pod, VM, or container that registers with Anthropic, takes a session, and checks out its repository. It has the secret it starts with: either the environment secret or, for an on-demand runner, the single-use secret that its [`spawn-runner` hook](/docs/en/self-hosted-environments-configuration#the-spawn-runner-hook) receives.
  * **Tokens**: by default, the runner and its sessions hold [tokens that work only through an Agent Proxy](/docs/en/self-hosted-agent-proxy-deploy#how-runners-register-through-the-agent-proxy) for their environment. [Some tokens also work without the proxy](/docs/en/self-hosted-agent-proxy-deploy#paths-a-session-keeps-around-the-agent-proxy).
* **Session**: the Claude Code process that does the work. It runs as the runner's user, and the proxy adds your services' credentials to its requests.
* **Agent Proxy**: has the Agent Proxy key, which identifies the proxy to Anthropic, and any secrets you keep on its machine. It also has the key of its interception CA, which lets it decrypt sessions' requests. Sessions get only that CA's certificate. The proxy keeps the Anthropic tokens for runners and sessions in memory, and sees the secret that a runner starts with.
* **Anthropic**: has the session's queue and transcript, answers the proxy's checks, and stores the credentials you save in your organization's settings.
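
The list above implies that your runner setup decides which parts in your network can see the environment secret. This sketch models that reasoning. It counts a session with its runner, because the session runs as the runner's user, and it doesn't model how the orchestrator's own traffic is routed. All names are hypothetical.

```python
def parts_seeing_environment_secret(
    *, on_demand: bool, shares_orchestrator_host: bool = False,
    registers_through_proxy: bool = True,
) -> set:
    """Return parts in your network that can see the environment secret (hypothetical helper)."""
    if on_demand:
        # On-demand runners start with a single-use secret instead.
        parts = {"orchestrator"}
        if shares_orchestrator_host:
            parts |= {"runner", "session"}  # A different host keeps the secret off runners.
        return parts

    # Otherwise the runner starts with the environment secret itself.
    parts = {"runner", "session"}  # Treat the secret as readable by every session.
    if registers_through_proxy:
        parts.add("agent_proxy")  # The proxy sees the secret a runner starts with.
    return parts


print(sorted(parts_seeing_environment_secret(on_demand=True)))   # ['orchestrator']
print(sorted(parts_seeing_environment_secret(on_demand=False)))  # ['agent_proxy', 'runner', 'session']
```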

## Request details in each check

When a session sends a request over HTTP or HTTPS, the proxy sends Anthropic a check that describes the request before it forwards anything. The proxy decrypts HTTPS connections on any port. Connections to the Anthropic API [can work differently](#api-calls-through-the-agent-proxy).

A check on one request includes these parts:

* **Request details**: the request's method, scheme, host, port, path, and content length, among other details. The check also carries a random request ID and the features the proxy supports.
* **Query string and header values**: by default, the check carries the whole query string and every header the proxy doesn't remove, with its value, including cookies and API keys in headers other than `Authorization`.
* **Names of removed headers**: for the session's `Authorization` header and the headers you [strip](/docs/en/self-hosted-agent-proxy-hooks#redact-or-strip-header-and-query-values), Anthropic gets only the names.
* **The session's credential**: the session sends the proxy a credential that Anthropic issued to it, as `Proxy-Authorization`. The proxy removes that header and sends the credential to Anthropic in a separate field of each check. When the credential works only through the proxy, that field carries the Anthropic token that the proxy keeps for it.

Today, checks don't include request or response bodies, and bodies pass directly between the proxy and the host, except in [GitHub traffic the proxy relays](#github-traffic-the-proxy-relays) to Anthropic. When the host is Anthropic's, such as one [allowed by default](/docs/en/self-hosted-agent-proxy-reference#anthropic-hosts-allowed-by-default), the request reaches Anthropic or the provider that serves the site, body included. For example, a third-party provider serves `code.claude.com/docs` and `claude.com/docs`.
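
The following minimal sketch shows how one request could map to the parts of a check listed in this section. The field names, the function, and the sample values are hypothetical and aren't the proxy's wire format. The sketch also leaves out details a real check carries, such as the features the proxy supports.

```python
import uuid
from urllib.parse import urlsplit


def build_check(method, url, headers, body, stripped=(), kept_token=None):
    """Describe a request without its body (hypothetical field names)."""
    parts = urlsplit(url)
    name_only = {"authorization", *(name.lower() for name in stripped)}
    values, removed, credential = {}, [], None
    for name, value in headers.items():
        key = name.lower()
        if key == "proxy-authorization":
            credential = value  # Moves out of the headers into its own field.
        elif key in name_only:
            removed.append(key)  # Anthropic gets only the name.
        else:
            values[key] = value  # Sent with its value by default.
    return {
        "request_id": str(uuid.uuid4()),  # Placeholder for the random request ID.
        "method": method,
        "scheme": parts.scheme,
        "host": parts.hostname,
        "port": parts.port or (443 if parts.scheme == "https" else 80),
        "path": parts.path,
        "query": parts.query,
        "content_length": len(body),  # The length only, not the body.
        "headers": values,
        "removed_header_names": removed,
        # A credential that works only through the proxy is replaced by the kept token.
        "credential": kept_token or credential,
    }


check = build_check(
    "POST",
    "https://api.example.com/orders?token=abc",
    {
        "Authorization": "Bearer secret",
        "Proxy-Authorization": "session-credential",
        "X-Api-Key": "key-123",
    },
    b'{"id": 1}',
)
print(check["headers"])  # {'x-api-key': 'key-123'}
print(check["query"])    # token=abc
```

In this example, the `Authorization` value stays out of the check, while the key in `X-Api-Key` and the token in the query string are included.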

### Where a session's Authorization header goes

The proxy forwards a session's own `Authorization` header only to the request's own host.

A program in a session can send a sign-in it can read, such as a `.netrc` entry or a command-line tool's token, to an allowed HTTPS host. When no saved credential is added for that host, the proxy forwards the sign-in.

The proxy removes the header in these cases:

* On requests to `anthropic.com`, `claude.ai`, `claude.com`, and their subdomains, except `api.anthropic.com`
* On requests to github.com and its subdomains, and to the hosts GitHub uses for user content and its container registry
* On plain HTTP
* By default, on requests the proxy adds a saved credential to
* On every request the proxy decrypts, if you [strip](/docs/en/self-hosted-agent-proxy-hooks#redact-or-strip-header-and-query-values) `Authorization`. A saved credential that sets `Authorization` is still added. If you strip `Authorization`, runners need to [register directly](/docs/en/self-hosted-agent-proxy-deploy#register-a-runner-directly-with-anthropic).
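
These cases can be sketched as one decision for an allowed request that the proxy decrypts. The function is hypothetical, and it assumes default handling of saved credentials. `githubusercontent.com` and `ghcr.io` are domains that GitHub uses for user content and its container registry.

```python
REMOVED_DOMAINS = (
    "anthropic.com", "claude.ai", "claude.com", "github.com",
    "githubusercontent.com", "ghcr.io",  # GitHub user content and container registry.
)


def forwards_session_authorization(
    scheme, host, *, saved_credential_added=False, authorization_stripped=False
):
    """Return True if the session's own Authorization header is kept (hypothetical helper)."""
    host = host.lower()
    if scheme != "https" or saved_credential_added or authorization_stripped:
        return False
    if host == "api.anthropic.com":
        return True  # Exempt from the host rule. API calls have their own token handling.
    # Match a listed domain or any of its subdomains.
    return not any(host == d or host.endswith("." + d) for d in REMOVED_DOMAINS)


print(forwards_session_authorization("https", "registry.example.com"))  # True
print(forwards_session_authorization("https", "api.github.com"))        # False
print(forwards_session_authorization("http", "registry.example.com"))   # False
```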

## API calls through the Agent Proxy

With or without the Agent Proxy, what Claude reads and writes in a session reaches Anthropic, for example in the session's transcript. Connections to the Anthropic API skip some of the steps in [Path of a session's request through the Agent Proxy](/docs/en/self-hosted-agent-proxy#path-of-a-session%E2%80%99s-request-through-the-agent-proxy):

* **Decryption of API connections**: the proxy decrypts the connection and can forward requests without a separate check. It redeems the token a runner or session sends for the Anthropic token on some API routes, model calls included. The decrypted traffic includes model calls, [claude.ai connector calls](/docs/en/self-hosted-environments-deploy#connector-traffic-leaves-your-network), and the session's transcript.
* **Tokens that also work without the proxy**: for a session whose tokens also work without the proxy, such as on a runner that [registers directly](/docs/en/self-hosted-agent-proxy-deploy#register-a-runner-directly-with-anthropic), the proxy checks each API connection. It can then pass that connection through without decrypting it.
* **Checks on API connections**: one check can cover a session's connections, and that check doesn't include headers. To redeem a token, the proxy can also send the request's unredacted path, without its query string. When a runner registers, these calls carry the secret that the runner starts with so that Anthropic can check it.
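
The following sketch contrasts the two ways an API connection can be handled and shows what token redemption can send. It shows the case where the proxy passes a connection through, which it can do when the session's tokens also work without the proxy, and a route where tokens are redeemed. The function, its fields, and the route `/v1/example` are hypothetical.

```python
from urllib.parse import urlsplit


def handle_api_connection(url, *, tokens_work_without_proxy):
    """Summarize how an API connection could be handled (hypothetical helper)."""
    if tokens_work_without_proxy:
        # After its check, the proxy can pass the connection through undecrypted.
        return {"decrypted": False, "redemption_path": None}
    # Redemption can carry the unredacted path, but not the query string.
    return {"decrypted": True, "redemption_path": urlsplit(url).path}


url = "https://api.anthropic.com/v1/example/abc123?cursor=xyz"  # Hypothetical route.
result = handle_api_connection(url, tokens_work_without_proxy=False)
print(result)  # {'decrypted': True, 'redemption_path': '/v1/example/abc123'}
```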

### Calls the Agent Proxy makes for itself

The proxy calls the Anthropic API for itself to do these tasks:

* Get short-lived tokens with its key
* Redeem runners' and sessions' credentials for Anthropic tokens
* Send a heartbeat about every 30 seconds with details such as a random ID and its version
* Fetch the CA certificate for the GitHub relay

The running proxy sends no telemetry and calls no other Anthropic address for itself.

Separately, on a VM and in Kubernetes, the proxy's own copy of Claude Code downloads the proxy's binary from the Anthropic API. On a VM, that copy is installed and updated from `claude.ai` and `downloads.claude.ai`. The proxy's [`doctor` command](/docs/en/self-hosted-agent-proxy-troubleshooting#health-checks-for-the-agent-proxy) also checks that it can reach `downloads.claude.ai`.
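
To compare this section with your outbound logs, a minimal sketch like the following collects the Anthropic hosts it names and estimates the heartbeat volume. It uses `api.anthropic.com` for the Anthropic API and counts one heartbeat about every 30 seconds, so the total is approximate. The function and platform labels are hypothetical, and the result isn't a complete egress allowlist.

```python
def anthropic_hosts_for_proxy(platform, *, runs_doctor=False):
    """Return Anthropic hosts contacted for the proxy's own needs (hypothetical helper)."""
    # Tokens, heartbeats, the relay CA, and the binary use the Anthropic API.
    hosts = {"api.anthropic.com"}
    if platform == "vm":
        hosts |= {"claude.ai", "downloads.claude.ai"}  # Claude Code install and updates.
    if runs_doctor:
        hosts.add("downloads.claude.ai")  # Reachability check.
    return hosts


# One heartbeat about every 30 seconds, over a 24-hour day.
heartbeats_per_day = 24 * 60 * 60 // 30
print(heartbeats_per_day)                               # 2880
print(sorted(anthropic_hosts_for_proxy("kubernetes")))  # ['api.anthropic.com']
```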

## GitHub traffic the proxy relays

[Anthropic-managed git](/docs/en/self-hosted-environments-deploy#use-the-anthropic-git-proxy) is the git access that claude.ai sets up for a session, on runners started with `--use-anthropic-git-proxy` or `CLAUDE_RUNNER_USE_GIT_PROXY=1`. In a session that uses Anthropic-managed git, the proxy relays the session's GitHub traffic to Anthropic, and Anthropic makes each request with the session's Anthropic-managed git access. This works for `git`, `gh`, and any other program in the session that trusts the proxy's interception CA.
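
To find runners whose sessions can have GitHub traffic relayed, you could inspect how each runner is started. This minimal sketch looks for the flag or the environment variable named above. The function is hypothetical.

```python
def opts_into_managed_git(args, env):
    """Return True if a runner's launch settings opt in (hypothetical helper)."""
    # Look for the flag or CLAUDE_RUNNER_USE_GIT_PROXY=1.
    return (
        "--use-anthropic-git-proxy" in args
        or env.get("CLAUDE_RUNNER_USE_GIT_PROXY") == "1"
    )


print(opts_into_managed_git([], {"CLAUDE_RUNNER_USE_GIT_PROXY": "1"}))  # True
print(opts_into_managed_git([], {}))                                    # False
```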

The following list shows which hosts the relay covers, what Anthropic receives from each request, and what the proxy removes:

* **Relayed hosts**: the proxy decrypts the session's requests to github.com, which serves git, and to GitHub's API, upload, and archive hosts. Relayed requests can also include those to a GitHub Enterprise host your organization has registered with Claude, even in a session whose repositories are [all on github.com](/docs/en/self-hosted-environments-deploy#use-the-anthropic-git-proxy). The proxy sends each of those requests to Anthropic whole, and Anthropic makes the request as the session's GitHub identity.
* **What Anthropic receives**: Anthropic receives each relayed request with its cookies, the tokens in its query string, and its body, and also GitHub's response.
* **What the proxy removes**: the proxy removes `Authorization`, `Proxy-Authorization`, and the headers you [strip](/docs/en/self-hosted-agent-proxy-hooks#redact-or-strip-header-and-query-values), so a token that a tool sends to GitHub in `Authorization` isn't used. A token that a tool puts in a relayed request's query string or body reaches Anthropic.
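
The following minimal sketch shows which values in a relayed request would reach Anthropic under these rules. The function, the repository path, the `X-Internal-Id` header, and the token values are hypothetical.

```python
def relayed_request(url, headers, body, stripped=()):
    """Return what the relay would send to Anthropic (hypothetical helper)."""
    removed = {"authorization", "proxy-authorization"}
    removed |= {name.lower() for name in stripped}
    kept = {name: value for name, value in headers.items() if name.lower() not in removed}
    # The URL, with its query string, and the body are sent unchanged.
    return {"url": url, "headers": kept, "body": body}


relayed = relayed_request(
    "https://api.github.com/repos/example-org/example-repo?token=in-query",
    {"Authorization": "Bearer in-header", "Cookie": "a=1", "X-Internal-Id": "42"},
    b'{"note": "in-body"}',
    stripped=["X-Internal-Id"],
)
print(relayed["headers"])  # {'Cookie': 'a=1'}
```

Only the `Authorization` token and the stripped header are dropped. The cookie, the token in the query string, and the body all remain.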

## Limit what Anthropic receives from the Agent Proxy

To limit what Anthropic receives, redact or strip values, use a request hook, or keep secrets on the proxy's side:

* **Header and query values**: to keep a header value out of the check, [redact or strip it](/docs/en/self-hosted-agent-proxy-hooks#redact-or-strip-header-and-query-values). You can also redact query values, on a [best-effort basis](/docs/en/self-hosted-agent-proxy-hooks#limits-of-query-redaction). Redaction doesn't apply to request paths or to the [GitHub traffic the proxy relays](#github-traffic-the-proxy-relays).
  * **Forwarded requests**: redaction doesn't change the values in a request the proxy forwards. In a request to one of Anthropic's own hosts, the real values of what you redact still reach Anthropic or [the provider that serves the site](#request-details-in-each-check).
  * **[Claude Tag bundle](https://claude.com/docs/claude-tag/concepts/glossary#bundle) rules**: a rule that blocks requests by comparing a redacted value [stops matching](/docs/en/self-hosted-agent-proxy-hooks#effect-of-redaction-on-bundle-rules).
* **Whole requests**: to keep the proxy from sending a request to Anthropic, use a [request hook](/docs/en/self-hosted-agent-proxy-hooks#request-hooks), which runs for hosts other than `api.anthropic.com`. A request that the hook blocks or answers itself isn't sent to Anthropic, but what the hook returns can appear in the session's transcript. What Claude writes in the session, such as the command that made the request, still reaches Anthropic.
* **Secrets**: to keep a secret on the proxy's side, [use a secret reference](/docs/en/self-hosted-agent-proxy-credentials#use-a-secret-reference). You can also [refuse secrets from your organization's settings](/docs/en/self-hosted-agent-proxy-credentials#refuse-secrets-from-your-organization%E2%80%99s-settings). With that setting, Anthropic still stores what you save in your organization's settings.
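
The following sketch contrasts redacting and stripping by building two views of one request: what the check contains and what the proxy forwards. The function and the header and parameter names are hypothetical, not the proxy's configuration. A stripped header is also removed from the forwarded request, and the sketch uses simple name matching in place of the proxy's best-effort query redaction.

```python
from urllib.parse import parse_qsl, urlencode, urlsplit

PLACEHOLDER = "redacted-by-agent-proxy"  # The value the check gets for a redacted name.


def request_views(url, headers, *, redact=(), strip=(), redact_query=()):
    """Return (check, forwarded) views. Header names in redact and strip are lowercase."""
    parts = urlsplit(url)
    # Stripping removes the header from the forwarded request too.
    kept = {k: v for k, v in headers.items() if k.lower() not in strip}
    pairs = parse_qsl(parts.query, keep_blank_values=True)
    check = {
        "path": parts.path,  # Redaction doesn't apply to paths.
        "query": urlencode([(k, PLACEHOLDER if k in redact_query else v) for k, v in pairs]),
        "headers": {k: PLACEHOLDER if k.lower() in redact else v for k, v in kept.items()},
        "removed_header_names": [k for k in headers if k.lower() in strip],
    }
    # Redaction leaves the forwarded values unchanged.
    return check, {"url": url, "headers": kept}


check, forwarded = request_views(
    "https://api.example.com/items?token=abc&page=2",
    {"X-Api-Key": "key-123", "X-Debug": "1"},
    redact={"x-api-key"},
    strip={"x-debug"},
    redact_query={"token"},
)
print(check["query"])        # token=redacted-by-agent-proxy&page=2
print(forwarded["headers"])  # {'X-Api-Key': 'key-123'}
```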

## Credentials with a self-hosted Agent Proxy

The proxy can add a credential from its secrets file, from its own cloud identity, or from credentials saved in your organization's settings. A secret from the secrets file, or a Google Cloud ID token the proxy creates, isn't sent to Anthropic, except in these cases:

* The entry's `allowed_hosts` includes an Anthropic host.
* A service repeats it in a response to the session.
* A [call that uses the proxy's cloud identity](/docs/en/self-hosted-agent-proxy-credentials#hosts-to-keep-out-of-a-cloud-identity-entry) returns it to the session.

What the session reads can reach Anthropic, such as in its [transcript](#api-calls-through-the-agent-proxy).
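
You can review the first case ahead of time by checking each entry's `allowed_hosts`. This minimal sketch works on entries already parsed from the file, each with its id and its `allowed_hosts`. An item in `allowed_hosts` is an exact host, or `*.` and a domain. The list of Anthropic domains holds the ones named earlier on this page.

```python
# The Anthropic domains named on this page. Subdomains match too.
ANTHROPIC_DOMAINS = ("anthropic.com", "claude.ai", "claude.com")


def is_anthropic_host(host):
    """Match an Anthropic domain or subdomain (hypothetical helper)."""
    host = host.lower()
    if host.startswith("*."):  # Items may use a leading wildcard.
        host = host[2:]
    return any(host == d or host.endswith("." + d) for d in ANTHROPIC_DOMAINS)


def entries_allowing_anthropic(entries):
    """Return ids of entries whose secret may be sent to an Anthropic host."""
    return [
        entry["id"]
        for entry in entries
        if any(is_anthropic_host(host) for host in entry["allowed_hosts"])
    ]


entries = [
    {"id": "internal-api", "allowed_hosts": ["api.example.com"]},
    {"id": "docs", "allowed_hosts": ["code.claude.com"]},
]
print(entries_allowing_anthropic(entries))  # ['docs']
```

A review like this can't catch the other two cases, because they depend on what a service returns at request time.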

Review where each source keeps its secret, and what the proxy gets from it:

* **The proxy's secrets file**: a YAML file on the proxy's machine. Each entry names the hosts that the secret may go to. It also names where the proxy reads the secret, such as a file, an environment variable, AWS Secrets Manager, or Google Cloud Secret Manager. The proxy reads the secret itself. See [the setup steps](/docs/en/self-hosted-agent-proxy-credentials#use-a-secret-reference) and [value sources](/docs/en/self-hosted-agent-proxy-credentials#value-sources-for-a-secrets-file-entry).
* **The proxy's own cloud identity**: on AWS or Google Cloud, the proxy can sign requests or get tokens as the identity of the machine or pod it runs on. For when that identity's credentials can reach Anthropic, see [Data flow through the self-hosted Agent Proxy](#data-flow-through-the-self-hosted-agent-proxy).
  * **Permissions**: when the proxy signs a request with its [AWS identity](/docs/en/self-hosted-agent-proxy-credentials#the-proxy%E2%80%99s-own-aws-identity) or adds a token from its Google Cloud identity, the request gets that identity's permissions. Give the identity only the access that your sessions need.
* **Your organization's settings**: credentials you save in a bundle in [**Organization settings > Claude Tag**](https://claude.ai/admin-settings/claude-tag). Anthropic stores them. A static secret, such as a bearer token, a password, or an AWS secret access key, goes to the proxy when a request needs it.
  * **Tokens from Anthropic**: for a private key or a Google Cloud service account key saved in your organization's settings, the proxy gets only a token made from it, whose lifetime the provider sets. The key stays with Anthropic.
  * **OAuth sign-ins**: for a service your organization signed in to with OAuth as a bundle credential, the proxy gets that service's access token.
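
For credentials saved in your organization's settings, the kind of credential decides whether the proxy gets the saved secret or only a token. This sketch restates that mapping so you can list which saved secrets can reach the proxy's machine as-is. The labels and the function are hypothetical.

```python
# Hypothetical labels for each credential kind and what the proxy gets for it.
PROXY_RECEIVES = {
    "bearer_token": "saved_secret",
    "password": "saved_secret",
    "aws_secret_access_key": "saved_secret",
    "private_key": "derived_token",              # The key stays with Anthropic.
    "gcp_service_account_key": "derived_token",  # The key stays with Anthropic.
    "oauth_sign_in": "access_token",
}


def sent_as_saved(kinds):
    """Return the kinds whose saved secret itself goes to the proxy."""
    return [kind for kind in kinds if PROXY_RECEIVES[kind] == "saved_secret"]


print(sent_as_saved(["password", "private_key", "oauth_sign_in"]))  # ['password']
```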

## What Anthropic keeps from Agent Proxy traffic

Anthropic can keep [network events](https://claude.com/docs/claude-tag/concepts/data-lifecycle#network-events-from-a-self-hosted-agent-proxy) for requests through the proxy, on a [best-effort basis](https://claude.com/docs/claude-tag/admins/audit#what-the-network-events-export-can-miss). This applies to sessions in [Claude Tag](https://claude.com/docs/claude-tag/overview) and to the sessions and [Claude Tag routines](https://claude.com/docs/claude-tag/users/proactivity#manage-standing-work) they start. For [GitHub traffic that the proxy relays](#github-traffic-the-proxy-relays) to Anthropic, an event includes up to the first 4 KB of the request body and of the response body. See also [usage records](https://claude.com/docs/claude-tag/concepts/data-lifecycle#usage-records-for-a-self-hosted-agent-proxy) for requests that use a saved credential.
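
To estimate whether a value in a relayed body could appear in a network event, you can compare its position with the 4 KB limit. This minimal sketch places a value well inside the limit in one body and well past it in another. The function and sample values are hypothetical.

```python
EVENT_BODY_LIMIT = 4 * 1024  # Up to the first 4 KB of the body.


def may_appear_in_event(body: bytes, value: bytes) -> bool:
    """Return True if any byte of the value's first occurrence is within the limit."""
    start = body.find(value)
    return 0 <= start < EVENT_BODY_LIMIT


early = b"token-123" + b"x" * 5000
late = b"x" * 5000 + b"token-123"
print(may_appear_in_event(early, b"token-123"))  # True
print(may_appear_in_event(late, b"token-123"))   # False
```

The limit applies only to what an event includes. Anthropic still receives the whole relayed body.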

For logs, keys, and other records in all sessions, see [Other records Anthropic keeps for a self-hosted Agent Proxy](https://claude.com/docs/claude-tag/concepts/data-lifecycle#other-records-anthropic-keeps-for-a-self-hosted-agent-proxy).

### Agent Proxy keys and network events in data exports

Your organization's data export can omit Agent Proxy key details and [network events](#what-anthropic-keeps-from-agent-proxy-traffic). This includes the case where your organization used the proxy earlier and now uses [customer-managed encryption keys](https://platform.claude.com/docs/en/manage-claude/cmek) (CMEK).

## Related resources

* [Self-hosted Agent Proxy](/docs/en/self-hosted-agent-proxy): how requests flow through the proxy, where credentials come from, and its main limits
* [Set up the self-hosted Agent Proxy](/docs/en/self-hosted-agent-proxy-setup): prerequisites, the setup steps, and pointing runners at the proxy
* [Agent Proxy reference](/docs/en/self-hosted-agent-proxy-reference): settings, exit statuses, files, ports, and refused address ranges
* [Network events from a self-hosted Agent Proxy](https://claude.com/docs/claude-tag/concepts/data-lifecycle#network-events-from-a-self-hosted-agent-proxy): what Anthropic can keep from requests through the proxy