# Deploy the self-hosted Agent Proxy to production
Source: https://code.claude.com/docs/en/self-hosted-agent-proxy-deploy

Check how runners register through the self-hosted Agent Proxy, plan for open paths and GitHub limits, and run the proxy in a Kubernetes pod.

Check how runners register through the [self-hosted Agent Proxy](/docs/en/self-hosted-agent-proxy), which paths stay open around it, and what works for git and GitHub. To run the proxy in Kubernetes, see [Run the Agent Proxy in a Kubernetes pod](#run-the-agent-proxy-in-a-kubernetes-pod).

## How runners register through the Agent Proxy

By default, a runner that has the [proxy's address](/docs/en/self-hosted-agent-proxy-setup#runner-requirements-behind-the-agent-proxy) registers through the proxy. The runner and its sessions then hold tokens that work only through an Agent Proxy for their environment. The proxy keeps their Anthropic tokens in memory. These are the runner and session tokens that the Anthropic API accepts directly, and the proxy adds them to requests on some API routes, including model calls. [Some tokens also work without the proxy](#paths-a-session-keeps-around-the-agent-proxy).

### Outages for runners that register through the Agent Proxy

While the Agent Proxy is down, a runner that registers through it can't start, and its API calls fail. If the proxy stays down longer than that runner's [lease](/docs/en/self-hosted-environments#session-lifecycle), the runner [can be removed and then exits](/docs/en/self-hosted-environments-deploy#when-the-runner-exits), which interrupts the sessions running on it. A session that resumes on another runner [loses its unpushed work](/docs/en/self-hosted-environments-deploy#resumed-sessions-lose-unpushed-work).

### Register a runner directly with Anthropic

When you register a runner directly, its registration and its own calls to Anthropic skip the Agent Proxy. Its sessions still go through the proxy, with tokens that also work without it.

Keep runners registering through the proxy where you can. A runner that registers directly needs direct access to the Anthropic API, and while that access is open, sessions can [reach the Anthropic API without the proxy](#paths-a-session-keeps-around-the-agent-proxy). If you block GitHub hosts, also check the [limits of those blocks](#limits-of-blocking-github-hosts-at-the-agent-proxy).

Register a runner directly only when you need to, such as in these cases:

* You [strip the `Authorization` header](/docs/en/self-hosted-agent-proxy-hooks#redact-or-strip-header-and-query-values)
* The runner itself can't reach the proxy, or only a [wrapper script](/docs/en/self-hosted-environments-configuration#wrapper-scripts) trusts the proxy's [certificate authorities (CAs)](/docs/en/self-hosted-agent-proxy-setup#trust-the-cas-of-a-self-hosted-agent-proxy)
* A wrapper script, [lifecycle hook](/docs/en/self-hosted-environments-configuration#lifecycle-hooks), or service [verifies, decodes, or exchanges the session token](/docs/en/self-hosted-environments-identity), checks the token's format, or sends it to the Anthropic API directly
* Sessions start a runner of their own

To register runners directly, first reopen their [direct access to the Anthropic API](#runner-traffic-that-skips-the-agent-proxy). Then start them with the `--no-agent-proxy-session-tokens` flag, or set the `SELF_HOSTED_RUNNER_NO_AGENT_PROXY_SESSION_TOKENS` environment variable to `1`. With an [orchestrator](/docs/en/self-hosted-environments-configuration#on-demand-runners), set the flag on the orchestrator, and have your `spawn-runner` hook set the variable on each runner it starts.

> [!NOTE]
>
> If the runner itself can't reach the proxy or doesn't trust its [listener certificate](/docs/en/self-hosted-agent-proxy-setup#make-the-agent-proxy-cas-and-listener-certificate), first reopen direct API access. Then set [`SELF_HOSTED_RUNNER_SKIP_AGENT_PROXY_CHECK=1`](/docs/en/self-hosted-environments-reference#environment-variable-only-settings) on the runner instead of the `--no-agent-proxy-session-tokens` flag or its variable. The runner then registers directly, and the runner and its sessions hold tokens that also work without the proxy. Without `SELF_HOSTED_RUNNER_SKIP_AGENT_PROXY_CHECK`, each session on such a runner fails the runner's [proxy check](/docs/en/self-hosted-agent-proxy-troubleshooting#runners-that-fail-to-reach-an-agent-proxy).

To switch a runner back to registering through the proxy, remove the flag or variable you set and replace the runner. Until it exits, the runner keeps its tokens that also work without the proxy. For when to close direct API access again, see [Apply the runner egress rule](/docs/en/self-hosted-agent-proxy-setup#apply-the-runner-egress-rule).
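The three ways to start a runner set different variables. Before you use either way that registers directly, reopen the runner's direct access to the Anthropic API. With an orchestrator, `direct` also needs the `--no-agent-proxy-session-tokens` flag on the orchestrator. This minimal sketch shows them side by side, for example for a `spawn-runner` hook. The `start_runner` helper and its mode names are hypothetical, and it assumes you pass your own runner command as the remaining arguments:

```bash theme={null}
# start_runner and its mode names are hypothetical.
# Usage: start_runner <proxy|direct|skip-check> <your runner command...>
start_runner() {
  local mode=$1
  shift
  local direct=SELF_HOSTED_RUNNER_NO_AGENT_PROXY_SESSION_TOKENS
  local skip=SELF_HOSTED_RUNNER_SKIP_AGENT_PROXY_CHECK
  case $mode in
    # Default: clear both variables so the runner registers through the proxy.
    proxy) env -u "$direct" -u "$skip" "$@" ;;
    # The runner registers directly but can still reach and trust the proxy.
    direct) env -u "$skip" "$direct=1" "$@" ;;
    # The runner can't reach the proxy or doesn't trust its listener certificate.
    skip-check) env -u "$direct" "$skip=1" "$@" ;;
    *) echo "unknown mode: $mode" >&2; return 2 ;;
  esac
}
```

Each mode unsets the variable it doesn't use, so a value inherited from the hook's environment can't change the result. The helper doesn't inspect your command, so remove the `--no-agent-proxy-session-tokens` flag from it yourself when you use `proxy`.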

### Runner traffic that skips the Agent Proxy

When you apply the [runner egress rule](/docs/en/self-hosted-agent-proxy-setup#apply-the-runner-egress-rule), plan for these sources of traffic that skips the Agent Proxy:

* **The orchestrator and its `spawn-runner` hook**: run them outside what the egress rule selects, on a machine without sessions or in a Kubernetes namespace without runners. Give them direct access to the Anthropic API.
* **Runners that [register directly](#register-a-runner-directly-with-anthropic)**: also allow the Anthropic API's [inbound addresses](https://platform.claude.com/docs/en/api/ip-addresses#inbound-ip-addresses) on 443, with a hosts entry for `api.anthropic.com`. In Kubernetes, apply the [`claude-runner-direct-api` policy](/docs/en/self-hosted-agent-proxy-setup#apply-the-runner-egress-rule) and give those runners its `direct-api` label.
* **Lifecycle hooks' own network calls, SSH clones, and [pushes that the runner makes with your own git credentials](#git-and-github-limits-behind-a-self-hosted-agent-proxy)**: these run as the runner's user, so the egress rule blocks them. A host you open for them is open to sessions too.
  * **Git fetches from [Anthropic-managed git](#git-and-github-limits-behind-a-self-hosted-agent-proxy) at the Anthropic API**: unless the runner registers directly, these can go through the proxy.
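For a runner that registers directly on a VM, the hosts entry could be added with a sketch like this one. The `pin_api_host` helper is hypothetical, and it assumes you take the address from the inbound addresses page:

```bash theme={null}
# pin_api_host is a hypothetical helper.
# Usage: pin_api_host <inbound address> [hosts file]
pin_api_host() {
  local address=$1 hosts=${2:-/etc/hosts}
  # Leave the file alone if an uncommented line already names the host.
  if grep -Eq '^[^#]*[[:space:]]api\.anthropic\.com([[:space:]]|$)' "$hosts"; then
    echo "api.anthropic.com already has an entry in $hosts" >&2
    return 0
  fi
  printf '%s\tapi.anthropic.com\n' "$address" >> "$hosts"
}
```

Writing to `/etc/hosts` needs root. In Kubernetes, the pod's `hostAliases` field adds the same kind of entry.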

### Errors on runners that register through the Agent Proxy

The following table shows the cause or fix for each message or failure on a runner behind the Agent Proxy:

| What you see | Cause or fix |
| :- | :- |
| `decode-token error: this is a proxy session token` | Expected, because the session's token works only through the proxy. If a wrapper script or lifecycle hook needs the claims, [register the runner directly](#register-a-runner-directly-with-anthropic), then start a new session. |
| A runner exits at start with `(HTTP 407)` in an error that names the Agent Proxy | Update every copy of the proxy. Check that the [secret that the runner starts with](/docs/en/self-hosted-agent-proxy-data#secrets-and-data-in-each-part-of-a-proxy-setup) is current, and that the [Agent Proxy key](/docs/en/self-hosted-agent-proxy-setup#issue-and-place-the-agent-proxy-key) is for the same environment. If it still fails, contact your Anthropic account team. Before you opt out as the error suggests, see [Register a runner directly with Anthropic](#register-a-runner-directly-with-anthropic). |
| A runner exits at start, and the proxy `refused the connection (HTTP 403)` | Check whether a device in front of the proxy refused the runner. If not, contact your Anthropic account team, because your organization's compliance settings may not allow the proxy. |
| A runner exits at start, and the proxy `refused the connection (HTTP 503)` | Check the causes listed for `proxy unavailable` in [Errors on requests through the Agent Proxy](/docs/en/self-hosted-agent-proxy-troubleshooting#errors-on-requests-through-the-agent-proxy). |
| A runner under the [egress rule](/docs/en/self-hosted-agent-proxy-setup#apply-the-runner-egress-rule) exits with `RegisterRunner failed: getaddrinfo EAI_AGAIN api.anthropic.com` | The runner is registering directly. Check that it gets the proxy's address. Then check for [an older `claude`](/docs/en/self-hosted-agent-proxy-setup#runner-requirements-behind-the-agent-proxy), including one that a wrapper script starts. [Update every copy of the proxy, then the runner's Claude Code](/docs/en/self-hosted-agent-proxy-troubleshooting#update-the-agent-proxy-or-replace-its-key). Last, check for [settings that make it register directly](#register-a-runner-directly-with-anthropic). Leave DNS closed and `HTTPS_PROXY` unset. |
| 403 `proxy refused: with no live session, this credential carries only its own calls` | Check whether the session has ended. If the runner sent the refused request and you strip the `Authorization` header, register the runner directly. |
| 401 from the Anthropic API in a program that a session started | One cause is a token the program read before the session's token refreshed. Have the session start the program again. |

## Paths a session keeps around the Agent Proxy

Plan for each of these paths, which the Agent Proxy doesn't close:

* **The Anthropic API**: a session can reach it directly wherever the [egress rule](/docs/en/self-hosted-agent-proxy-setup#apply-the-runner-egress-rule) allows it, such as on a runner that [registers directly](#register-a-runner-directly-with-anthropic). While that access is open, don't rely on the proxy to limit where sessions send data.
* **The runner's secret, environment, and files**: a session runs as the runner's user, so it can read the secret that the runner starts with. It may be able to read the runner's environment and any file that user can read. Some tokens on the runner also work without the proxy, including that secret and some of a session's tokens.
  * **What to do**: keep the egress rule in place, and [limit runner privileges, secrets, and host access](/docs/en/self-hosted-agent-proxy-setup#limit-runner-privileges-secrets-and-host-access).
* **DNS, the cloud metadata server, and a pod's own node**: block DNS and metadata for the account or pod that sessions run as. In Kubernetes, some network plugins still let a pod reach its own node, so [test these paths](/docs/en/self-hosted-agent-proxy-setup#check-the-egress-rule-from-a-throwaway-runner).

A lifecycle hook can run a credential helper or filter driver that a session named in git config, as [Git configuration inside lifecycle hooks](/docs/en/self-hosted-environments-configuration#git-configuration-inside-lifecycle-hooks) describes. Treat any credential your hook gives git as one a session can obtain.
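To see which of these settings apply in a checkout, a hook could list them before it runs git. This is a sketch of an audit, not a defense. The `list_git_command_settings` helper is hypothetical, and it covers only credential helpers and filter drivers:

```bash theme={null}
# list_git_command_settings is a hypothetical helper.
# Prints each credential helper and filter command that git sees in a repository,
# with the file that sets it. Returns 1 when there are none.
list_git_command_settings() {
  # --no-pager keeps git from starting a pager named in the same config.
  git --no-pager -C "$1" config --show-origin --get-regexp \
    '^(credential\.(.*\.)?helper|filter\..*\.(clean|smudge|process))$'
}
```

A session that's still running can change the config after the check, so an empty result doesn't protect the hook's credentials.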

### Limits of blocking GitHub hosts at the Agent Proxy

If you block GitHub hosts with [Claude Tag bundle](https://claude.com/docs/claude-tag/concepts/glossary#bundle) rules or a [request hook](/docs/en/self-hosted-agent-proxy-hooks#request-hooks), sessions can keep some GitHub access through Anthropic. On a runner that uses [Anthropic-managed git](/docs/en/self-hosted-agent-proxy-data#github-traffic-the-proxy-relays) or [registers directly](#register-a-runner-directly-with-anthropic), more of that access can stay open, such as calls to the built-in GitHub tools, whose names start with `mcp__github__`.

To limit sessions' GitHub access through Anthropic, keep every runner in the environment [registering through the proxy](#how-runners-register-through-the-agent-proxy) without Anthropic-managed git. On those runners, Claude's calls to the built-in GitHub tools fail unless they start or stop [watching a pull request](/docs/en/claude-code-on-the-web#auto-fix-pull-requests).

## Git and GitHub limits behind a self-hosted Agent Proxy

Through the Agent Proxy, git over SSH and GitHub's GraphQL API don't work, and other git and GitHub access needs setup:

* **Anthropic-managed git**: the git access that claude.ai sets up for a session works for github.com on runners that meet the requirements in [Use the Anthropic git proxy](/docs/en/self-hosted-environments-deploy#use-the-anthropic-git-proxy). If you block GitHub hosts, check the [limits of those blocks](#limits-of-blocking-github-hosts-at-the-agent-proxy) first.
* **Pushes from the runner**: a push to your git host from the `--push-outcome-on-release` flag or a lifecycle hook skips the proxy, so the [egress rule](/docs/en/self-hosted-agent-proxy-setup#apply-the-runner-egress-rule) blocks it. Have the session push its work instead.

### GitHub tokens and saved credentials behind the Agent Proxy

The Agent Proxy handles a `GH_TOKEN` environment variable in a session and a saved GitHub credential in these ways:

* **A `GH_TOKEN` in a session**: the proxy removes the session's `Authorization` header on requests to github.com and its subdomains, so a `GH_TOKEN` in the session doesn't give `gh` access.
* **Saved GitHub credentials**: on github.com's REST API, the proxy refuses known requests that use a saved credential to get a token or secret, delete a repository or organization, or grant lasting access. Requests that grant lasting access include adding a key or a person, and transferring a repository. On other hosts, rely on your rules and the token's own permissions to limit the credential.
* **A GitHub token's permissions**: the proxy sends a saved credential with other requests to github.com, including changes to settings, branch protection, and webhooks. Give the token the fewest permissions it needs, and use a [request hook](/docs/en/self-hosted-agent-proxy-hooks#request-hooks) for any other policy.

### Let sessions open pull requests through the Agent Proxy

To let Claude open pull requests, give sessions access to GitHub's REST API. The `gh pr` commands fail because they call GitHub's GraphQL API, which the proxy doesn't carry. For runners with Anthropic-managed git, see [when Claude gets the built-in `gh api` command](/docs/en/self-hosted-environments-deploy#github-api-access-without-the-github-cli).

On runners without Anthropic-managed git, add two credentials with a [GitHub token without admin rights](/docs/en/self-hosted-agent-proxy#where-the-agent-proxy-gets-credentials) to a [bundle that applies to their sessions](/docs/en/self-hosted-agent-proxy-setup#hosts-that-sessions-reach-through-the-agent-proxy):

* **REST API calls**: a **Bearer** credential for `api.github.com`. Claude can then call the API with `curl`.
* **Branch pushes**: a **Basic** credential for `github.com`, with `x-access-token` as the username and the token as the password.

If you [restrict the credentials' methods](https://claude.com/docs/claude-tag/admins/add-connections#restrict-by-path-or-method), keep `GET` and `POST` allowed. A git push over HTTPS uses both, and opening a pull request is a `POST`.
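As a minimal sketch, a session could open a pull request with `curl` like this. The `open_pull_request` helper is hypothetical. It assumes the session's `curl` already goes through the proxy and trusts its CAs, and that the branch is already pushed:

```bash theme={null}
# open_pull_request is a hypothetical helper.
# Usage: open_pull_request <owner/repo> <head branch> <base branch> <title>
# Assumption: no argument contains a double quote or backslash (no JSON escaping).
open_pull_request() {
  local repo=$1 head=$2 base=$3 title=$4
  # No Authorization header: the saved Bearer credential comes from the proxy.
  printf '{"title":"%s","head":"%s","base":"%s"}' "$title" "$head" "$base" |
    curl -fsS -X POST \
      -H 'Accept: application/vnd.github+json' \
      -H 'Content-Type: application/json' \
      --data @- "https://api.github.com/repos/$repo/pulls"
}
```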

To let Claude use `gh api` with the **Bearer** credential, install the GitHub CLI in the runner image. Set the `GH_TOKEN` environment variable to a placeholder such as `unused` in the runner's environment, because `gh` needs a token to start.
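With that setup, `gh api` can stand in for `gh pr create`, because it calls the REST endpoint instead of GraphQL. This sketch uses a hypothetical `gh_open_pull_request` helper and assumes the branch is already pushed:

```bash theme={null}
# gh_open_pull_request is a hypothetical helper.
# Usage: gh_open_pull_request <owner/repo> <head branch> <base branch> <title>
gh_open_pull_request() {
  # The placeholder only lets gh start. The proxy removes the header gh builds from it.
  GH_TOKEN=${GH_TOKEN:-unused} gh api --method POST "repos/$1/pulls" \
    -f "head=$2" -f "base=$3" -f "title=$4" \
    --jq .html_url # print only the new pull request's URL
}
```

`gh api` builds the JSON body from the `-f` fields, so a title with quotes needs no extra escaping.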

## Run the Agent Proxy in a Kubernetes pod

You can run the [self-hosted Agent Proxy](/docs/en/self-hosted-agent-proxy) in a Kubernetes pod. The proxy is in public beta. Check [its limits](/docs/en/self-hosted-agent-proxy#limits-of-the-self-hosted-agent-proxy) before you set it up. For the steps on a Linux VM, see [Set up the self-hosted Agent Proxy](/docs/en/self-hosted-agent-proxy-setup).

Use a pod only if both of these hold before any key goes into a Secret:

* **Nothing else reads its secrets**: apart from the cluster's own controllers and administrators, no workload or account other than the proxy, in any cluster, can read the Agent Proxy key or the proxy's Secrets. The same applies to each identity that such a workload or account can obtain. None of these workloads, accounts, or identities can obtain the cloud identity of the proxy or its node, run on its node, or reach its disk.
* **Nothing else changes it**: its images are pinned by digest. Apart from the cluster's own controllers and administrators, no other workload or account, and no identity that one of them can obtain, can change the proxy's workload, config, Secrets, or service account. None of them can start or exec into pods in its namespace.

Make sure add-ons such as a network plugin can't read the proxy's Secrets, because an add-on can have access to Secrets in all namespaces by default. If you can't confirm both conditions, use a VM, and don't place the Agent Proxy key in that cluster.
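One way to start this check is to ask the API server what each service account can do in the proxy's namespace. The `audit_proxy_namespace` helper and its list of checks are illustrative, and the sketch assumes your account may impersonate service accounts:

```bash theme={null}
# audit_proxy_namespace is a hypothetical helper; the list of checks is not complete.
# Usage: audit_proxy_namespace <context> <proxy namespace>
audit_proxy_namespace() {
  local context=$1 namespace=$2 accounts account check
  # One "namespace:name" line for each service account in the cluster.
  accounts=$(kubectl --context "$context" get serviceaccounts --all-namespaces \
    -o jsonpath='{range .items[*]}{.metadata.namespace}:{.metadata.name}{"\n"}{end}') || return 1
  for account in $accounts; do
    for check in 'get secrets' 'list secrets' 'watch secrets' 'create pods' \
      'create pods --subresource=exec' 'patch deployments.apps'; do
      # $check is unquoted on purpose, so it splits into separate arguments.
      if kubectl --context "$context" -n "$namespace" auth can-i $check \
        --as "system:serviceaccount:$account" --quiet; then
        echo "$account can $check"
      fi
    done
  done
}
```

Expect the cluster's own controllers in the output, and review every other line. The sketch doesn't cover users, groups, or cloud identities, and a failed impersonation shows up only as an error message, so a short list doesn't confirm either condition.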

If you use a pod and your runners share its cluster, also have an admission policy refuse pods in the runners' namespace that target the proxy's nodes. Expand **how to pass the secret a runner starts with** under [Limit runner privileges, secrets, and host access](/docs/en/self-hosted-agent-proxy-setup#limit-runner-privileges-secrets-and-host-access) for this step and the related namespace settings.

## Requirements for the Agent Proxy pod

In the Agent Proxy's pod, use the command and settings from the proxy's [example systemd service file](/docs/en/self-hosted-agent-proxy-setup#write-the-agent-proxy-service) for a VM. Run the command as the proxy's non-root user, with the [files that the proxy reads](/docs/en/self-hosted-agent-proxy-reference#files-a-self-hosted-agent-proxy-reads).

On a machine you trust, make the proxy's certificate authorities (CAs) and listener certificate as the [VM steps](/docs/en/self-hosted-agent-proxy-setup#make-the-agent-proxy-cas-and-listener-certificate) describe. Run the CA script as yourself, with its `DEST` variable set to a new folder in your home directory and its `OWNER` variable set to your account. Delete the local private keys once they're in their Secrets.

The proxy's image must meet these requirements:

* **Claude Code v2.1.352 or later, not the proxy's binary**: the `run` command downloads the binary at start into `$XDG_DATA_HOME`. It refuses a folder on that path that another user can write, such as the top folder of an `emptyDir`.
* **A user in the image**: an account entry for the proxy's user ID. Without one, [`doctor`](/docs/en/self-hosted-agent-proxy-troubleshooting#health-checks-for-the-agent-proxy) fails its login check.
* **Auto-update off**: in the image's [settings file](/docs/en/self-hosted-agent-proxy-setup#create-the-agent-proxy-account-and-install-its-claude-code) for that user, or with the `DISABLE_AUTOUPDATER` variable in the container's environment.
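To look for a folder that `run` might refuse, you can walk up the download path as the proxy's user inside the container. The `list_shared_folders` helper is hypothetical and needs GNU `find`. Its test for "another user can write" is an assumption, and it may differ from the check that `run` makes:

```bash theme={null}
# list_shared_folders is a hypothetical helper.
# Assumption: a folder counts as shared if its group or others can write to it,
# or if its owner is neither root nor the current user.
list_shared_folders() {
  local dir=$1 me
  me=$(id -u)
  case $dir in /*) ;; *) echo 'pass an absolute path' >&2; return 2 ;; esac
  while :; do
    # Skip folders that don't exist yet, such as before the first download.
    if [ -d "$dir" ]; then
      find -H "$dir" -maxdepth 0 \
        \( -perm /022 -o \( ! -user 0 ! -user "$me" \) \) -print
    fi
    [ "$dir" = / ] && break
    dir=$(dirname "$dir")
  done
}
```

For example, run `list_shared_folders "${XDG_DATA_HOME:-$HOME/.local/share}"`, which falls back to the XDG default folder when the variable is unset.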

### Replicas and Secrets for the Agent Proxy pod

You can run one replica of the Agent Proxy or several, and replicas can share one Agent Proxy key. A Claude Code session can reach any replica behind your Kubernetes Service or load balancer. Give the replicas the same [interception CA and listener certificate](/docs/en/self-hosted-agent-proxy-reference#files-a-self-hosted-agent-proxy-reads), [proxy settings](/docs/en/self-hosted-agent-proxy-reference#proxy-settings), [secrets file](/docs/en/self-hosted-agent-proxy-credentials#secrets-file-entries), and [request hook](/docs/en/self-hosted-agent-proxy-hooks#request-hooks).

With [`/readyz`](/docs/en/self-hosted-agent-proxy-reference#ports-health-checks-and-network) as the readiness probe, set the Service's `publishNotReadyAddresses` field to `true` for one replica, and omit it for several.

The proxy's pod must meet these requirements for its Secrets:

* **Separate Secrets**: one for the Agent Proxy key, one for the interception CA, and one for the TLS files, so you can replace one without reading the others.
* **The key's mount**: mount the key's Secret at a path other than `/etc/agent-proxy/agent-proxy-key`, because `doctor` refuses a Secret volume's linked files there. Set the `SELF_HOSTED_AGENT_PROXY_KEY_FILE` environment variable to the key file.
* **Who reads the Secrets**: the proxy's user, through each Secret's file mode or through a pod group that no other workload or container in the pod shares.

> [!WARNING]
>
> Sessions that use the pod's cloud identity get that identity's permissions. Before you allow that, apply the [cloud identity limits](/docs/en/self-hosted-agent-proxy-credentials#cloud-identity-for-the-self-hosted-agent-proxy) and turn on [best-effort blocks on dangerous cloud calls](/docs/en/self-hosted-agent-proxy-credentials#block-dangerous-cloud-calls-from-the-proxy%E2%80%99s-identity). The limits in [Protect the Agent Proxy VM and its disk](/docs/en/self-hosted-agent-proxy-setup#protect-the-agent-proxy-vm-and-its-disk) also apply to each cluster and cloud account that hosts the proxy, a runner, or the orchestrator.

**Example steps to deploy the proxy's pod, with an image and manifests**

This example runs the proxy in a namespace of its own, `agent-proxy`, for runners in the same cluster. Runners outside the cluster need an internal load balancer in place of the `ClusterIP` Service. Run each `kubectl` command from a shell with access to the cluster, and replace `<context>` with the cluster's context.

To deploy the example, follow these steps:

**1. Create the namespace and Service**

Create the Service first if its IP address goes in the listener certificate or in the runners' hosts entries. Keep it afterward, because a new Service can get a new address.

Save these manifests as `agent-proxy-service.yaml`:

```yaml theme={null}
apiVersion: v1
kind: Namespace
metadata:
  name: agent-proxy
---
apiVersion: v1
kind: ServiceAccount
metadata:
  name: agent-proxy
  namespace: agent-proxy
automountServiceAccountToken: false
---
apiVersion: v1
kind: Service
metadata:
  name: agent-proxy
  namespace: agent-proxy
spec:
  type: ClusterIP
  publishNotReadyAddresses: true # for one replica only; remove for several
  selector:
    app: agent-proxy
  ports:
    - port: 8443
```

Apply the manifests, and note the Service's cluster IP.
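A minimal sketch of both actions, with a hypothetical `create_proxy_service` helper that assumes the file is in the current folder:

```bash theme={null}
# create_proxy_service is a hypothetical helper.
# Usage: create_proxy_service <context>
create_proxy_service() {
  local context=$1
  # Send the apply messages to stderr so stdout holds only the cluster IP.
  kubectl --context "$context" apply -f agent-proxy-service.yaml >&2 &&
    kubectl --context "$context" -n agent-proxy get service agent-proxy \
      -o jsonpath='{.spec.clusterIP}{"\n"}'
}
```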

**2. Store the CA and TLS files**

First confirm that the cluster meets both [pod conditions](#run-the-agent-proxy-in-a-kubernetes-pod). If you haven't yet, [run the CA script](#requirements-for-the-agent-proxy-pod).

In the script's `DEST` folder, create one Secret for the interception CA and one for the TLS files:

```bash theme={null}
kubectl --context '<context>' -n agent-proxy create secret generic agent-proxy-ca --from-file=interception-ca.pem
kubectl --context '<context>' -n agent-proxy create secret generic agent-proxy-tls --from-file=tls.crt --from-file=tls.key
```

Once both Secrets exist, delete `interception-ca.pem` and `tls.key` from the folder, and keep the `.crt` files.
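To avoid deleting a key that never reached the cluster, you could tie the delete to a lookup, as in this sketch. The `delete_local_keys` helper is hypothetical, and it assumes you run it in the `DEST` folder:

```bash theme={null}
# delete_local_keys is a hypothetical helper. Run it in the DEST folder.
# Usage: delete_local_keys <context>
delete_local_keys() {
  # kubectl get fails if either Secret is missing, which skips the rm.
  # -o name keeps the Secrets' contents out of the output.
  kubectl --context "$1" -n agent-proxy get secret agent-proxy-ca agent-proxy-tls \
    -o name > /dev/null &&
    rm -f -- interception-ca.pem tls.key
}
```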

**3. Save the Dockerfile**

On a Linux or macOS machine with Docker, save this `Dockerfile` in an empty folder. For Arm nodes, use `linux-arm64` here and `linux/arm64` in the build command. To verify the download, see [Binary integrity and code signing](/docs/en/setup#binary-integrity-and-code-signing).

The image has Claude Code, CA certificates, `curl`, and a user with a group of its own:

```dockerfile theme={null}
FROM debian:bookworm-slim
ARG CLAUDE_CODE_VERSION
RUN apt-get update && apt-get install -y --no-install-recommends ca-certificates curl \
 && rm -rf /var/lib/apt/lists/*
RUN curl -fsSL "https://downloads.claude.ai/claude-code-releases/${CLAUDE_CODE_VERSION:?set with --build-arg CLAUDE_CODE_VERSION}/linux-x64/claude" \
      -o /usr/local/bin/claude && chmod 755 /usr/local/bin/claude
RUN useradd --uid 10001 --user-group --create-home --home-dir /var/lib/agent-proxy agent-proxy
ENV DISABLE_AUTOUPDATER=1
USER 10001:10001
ENTRYPOINT ["/usr/local/bin/claude", "self-hosted-agent-proxy", "run"]
```

**4. Build and push the image**

In the `Dockerfile`'s folder, build the image from the `latest` channel, with your image registry as `<your-registry>`:

```bash theme={null}
docker build --pull --no-cache --platform linux/amd64 \
  --build-arg CLAUDE_CODE_VERSION="$(curl -fsSL https://downloads.claude.ai/claude-code-releases/latest)" \
  -t '<your-registry>/agent-proxy:latest' .
```

Then push the image with `docker push`, and copy the `sha256:` digest from the last line of the output.
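This sketch pushes the image and prints only the hex part of the digest. The `push_and_print_digest` helper is hypothetical, and it assumes you're already logged in to the registry:

```bash theme={null}
# push_and_print_digest is a hypothetical helper.
# Usage: push_and_print_digest <your-registry>/agent-proxy:latest
push_and_print_digest() {
  local output
  output=$(docker push "$1") || return 1
  # On the last line only, print the 64 hex characters after "sha256:".
  printf '%s\n' "$output" | sed -n '$s/.*sha256:\([0-9a-f]\{64\}\).*/\1/p'
}
```

If it prints nothing, your Docker version may format the last line differently, so read the digest from the `docker push` output yourself.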

**5. Save the Deployment manifest**

In the manifest, replace `<your-registry>` and `<digest>` with your image's values. The manifest already has the `sha256:` prefix, so `<digest>` is only the hex string after it. Replace `<pool-label>`, `<pool-name>`, and `<pool-taint-key>` with the label and taint of a node pool that runs only the proxy.

Save the manifest as `agent-proxy-deployment.yaml`:

```yaml theme={null}
apiVersion: apps/v1
kind: Deployment
metadata:
  name: agent-proxy
  namespace: agent-proxy
spec:
  replicas: 1
  strategy:
    type: Recreate
  selector:
    matchLabels:
      app: agent-proxy
  template:
    metadata:
      labels:
        app: agent-proxy
    spec:
      serviceAccountName: agent-proxy
      automountServiceAccountToken: false
      enableServiceLinks: false
      terminationGracePeriodSeconds: 30
      nodeSelector:
        <pool-label>: <pool-name>
      tolerations:
        - key: <pool-taint-key>
          operator: Exists
          effect: NoSchedule
      securityContext:
        runAsNonRoot: true
        runAsUser: 10001
        runAsGroup: 10001
        fsGroup: 10001
        seccompProfile:
          type: RuntimeDefault
      containers:
        - name: agent-proxy
          image: <your-registry>/agent-proxy@sha256:<digest>
          securityContext:
            allowPrivilegeEscalation: false
            capabilities:
              drop: [ALL]
          env:
            - name: SELF_HOSTED_AGENT_PROXY_KEY_FILE
              value: /etc/agent-proxy-key/agent-proxy-key
            - name: SELF_HOSTED_AGENT_PROXY_CA_FILE
              value: /etc/agent-proxy-tls/interception-ca.pem
            - name: SELF_HOSTED_AGENT_PROXY_TLS_CERT_FILE
              value: /etc/agent-proxy-tls/tls.crt
            - name: SELF_HOSTED_AGENT_PROXY_TLS_KEY_FILE
              value: /etc/agent-proxy-tls/tls.key
            - name: SELF_HOSTED_AGENT_PROXY_LISTEN_ADDR
              value: ":8443"
            - name: SELF_HOSTED_AGENT_PROXY_HEALTH_ADDR
              value: ":8081"
          readinessProbe:
            httpGet:
              path: /readyz
              port: 8081
            timeoutSeconds: 5
          volumeMounts:
            - name: key
              mountPath: /etc/agent-proxy-key
              readOnly: true
            - name: tls
              mountPath: /etc/agent-proxy-tls
              readOnly: true
      volumes:
        - name: key
          secret:
            secretName: agent-proxy-key
            defaultMode: 0440 # the proxy's user reads the file through fsGroup 10001
        - name: tls
          projected:
            defaultMode: 0440
            sources:
              - secret:
                  name: agent-proxy-ca
              - secret:
                  name: agent-proxy-tls
```
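You can fill in the placeholders by hand, or with a sketch like this one. The `fill_deployment` helper is hypothetical, and it assumes no value contains `|`, `&`, or a backslash:

```bash theme={null}
# fill_deployment is a hypothetical helper. It reads stdin and writes stdout.
# Usage: fill_deployment <registry> <digest> <pool label> <pool name> <taint key>
# Assumption: no value contains |, &, or a backslash, which sed treats specially.
fill_deployment() {
  # Drop a leading "sha256:", because the manifest's image line already has it.
  local registry=$1 digest=${2#sha256:} label=$3 pool=$4 taint=$5
  sed -e "s|<your-registry>|$registry|" \
      -e "s|<digest>|$digest|" \
      -e "s|<pool-label>|$label|" \
      -e "s|<pool-name>|$pool|" \
      -e "s|<pool-taint-key>|$taint|"
}
```

Write the output to a different file than the input, because redirecting to the same file empties it before `sed` reads it.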

**6. Adapt and apply the manifest**

Adapt the manifests to your setup:

* **Probes**: use `/readyz` for readiness, not liveness.
* **A request hook**: raise `terminationGracePeriodSeconds` to the hook's [timeout](/docs/en/self-hosted-agent-proxy-reference#proxy-settings) plus 15 seconds when that total is more than 30 seconds.
* **[Several replicas](#replicas-and-secrets-for-the-agent-proxy-pod)**: raise the `replicas` field, set the `strategy` type to `RollingUpdate`, and remove `publishNotReadyAddresses` from the Service.

Then apply the manifests. The pod stays in `ContainerCreating` until the key's Secret exists.
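The grace period rule comes down to the larger of 30 seconds and the hook's timeout plus 15 seconds. This sketch computes it with a hypothetical `grace_period` helper, assuming the timeout is a whole number of seconds:

```bash theme={null}
# grace_period is a hypothetical helper.
# Assumption: the argument is the hook's timeout in whole seconds.
grace_period() {
  local total=$(( $1 + 15 ))
  # Keep the manifest's 30 seconds unless the total is larger.
  echo $(( total > 30 ? total : 30 ))
}

grace_period 10 # prints 30
grace_period 20 # prints 35
```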

**7. Place the key**

First limit the pod's network access, for example with the [example network policy](#network-access-for-the-agent-proxy-pod). Then [place the key](#place-an-agent-proxy-key-in-a-pod) in a Secret named `agent-proxy-key` in the `agent-proxy` namespace.

To update the proxy, follow the [update order](/docs/en/self-hosted-agent-proxy-troubleshooting#update-to-a-newer-agent-proxy-version). Keep the previous digest and its image until a session works through the new pod, so you can [roll back](/docs/en/self-hosted-agent-proxy-troubleshooting#roll-back-an-agent-proxy-update).

### Network access for the Agent Proxy pod

Give the Agent Proxy's pod a fixed address and a reachable health listener, and limit its network access:

* **A fixed address**: put a Service or internal load balancer in front of the pod, so the address that runners use stays the same when the pod is replaced. For runners in the same cluster, see the [runner egress rule](/docs/en/self-hosted-agent-proxy-setup#apply-the-runner-egress-rule).
* **The health listener**: for probes or monitoring, set the `SELF_HOSTED_AGENT_PROXY_HEALTH_ADDR` environment variable to `:8081`, because they can't reach `127.0.0.1` in the pod.
* **Inbound access**: open the listener only to your runners, or to the [TLS terminator](/docs/en/self-hosted-agent-proxy-reference#tls-terminators-in-front-of-a-self-hosted-agent-proxy) in front of it, and the health listener only to your monitoring, probes, and load balancer health checks. Give the pod no public address. Enforce this with a NetworkPolicy that your network plugin enforces over IPv4 and IPv6. For runners outside the cluster, also limit your internal load balancer's source rules to their network.
* **Outbound access**: leave it open, and block the [ranges sessions don't need](/docs/en/self-hosted-agent-proxy-reference#plan-the-agent-proxy%E2%80%99s-network). If you need an allowlist, include the proxy's outbound paths in [Network access for each machine](/docs/en/self-hosted-agent-proxy-setup#network-access-for-each-machine), without `claude.ai` and `downloads.claude.ai`. If the pod has [its own cloud identity](/docs/en/self-hosted-agent-proxy-credentials#cloud-identity-for-the-self-hosted-agent-proxy), keep the endpoint that serves its credentials reachable.

**An example network policy for the proxy's pod, and how to check it**

This policy is for runners in the same cluster, and covers each pod in the proxy's namespace, `agent-proxy` in the example. Fit it to your cluster before you apply it:

* **Runners**: the example allows pods in `claude-runners` with the `app: claude-runner` label. Add that label to the pods that your [`spawn-runner` hook](/docs/en/self-hosted-environments-configuration#the-spawn-runner-hook) starts too.
* **Blocked ranges**: list each [range to block](/docs/en/self-hosted-agent-proxy-reference#plan-the-agent-proxy%E2%80%99s-network) under `except`, for IPv4 and IPv6. Include the cluster's pod and Service ranges, its node and API server addresses, and the cloud metadata address unless the pod's identity uses it.
* **Hosts in the same cluster**: for each one that sessions call, add an `egress` item for its pods and port. If your network plugin matches cluster IPs, also allow the cluster IP of DNS and of those hosts.
* **DNS and monitoring**: match your cluster's DNS, and replace `<monitoring-namespace>`. If no monitoring or load balancer reads port `8081`, delete that whole `ingress` item, its `ports` included.

To apply and check the policy, follow these steps from a shell with access to the cluster:

**1. Save the policy**

Save the policy as `agent-proxy-network.yaml`:

```yaml theme={null}
apiVersion: networking.k8s.io/v1
kind: NetworkPolicy
metadata:
  name: agent-proxy-network
  namespace: agent-proxy
spec:
  podSelector: {}
  policyTypes: [Ingress, Egress]
  ingress:
    - from:
        - namespaceSelector:
            matchLabels:
              kubernetes.io/metadata.name: claude-runners
          podSelector:
            matchLabels:
              app: claude-runner
      ports:
        - port: 8443
    - from:
        - namespaceSelector:
            matchLabels:
              kubernetes.io/metadata.name: <monitoring-namespace>
      ports:
        - port: 8081
  egress:
    - to:
        - namespaceSelector:
            matchLabels:
              kubernetes.io/metadata.name: kube-system
          podSelector:
            matchLabels:
              k8s-app: kube-dns
      ports:
        - port: 53
          protocol: UDP
        - port: 53
          protocol: TCP
    - to:
        - ipBlock:
            cidr: 0.0.0.0/0
            except:
              - <blocked-range>
        - ipBlock:
            cidr: ::/0
            except:
              - <blocked-ipv6-range>
```

**2. Apply the policy**

Apply the saved file with `kubectl apply`.
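This sketch stops before applying a file that still has a placeholder. The `apply_network_policy` helper is hypothetical, and it assumes placeholders look like `<blocked-range>`:

```bash theme={null}
# apply_network_policy is a hypothetical helper.
# Usage: apply_network_policy <context> [file]
apply_network_policy() {
  local context=$1 file=${2:-agent-proxy-network.yaml}
  # Assumption: a placeholder is lowercase letters, digits, and hyphens in angle brackets.
  if grep -n '<[a-z0-9-]*>' "$file" >&2; then
    echo "fill in the placeholders in $file first" >&2
    return 1
  fi
  kubectl --context "$context" apply -f "$file"
}
```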

**3. Check the policy**

Once the pod is ready, check these results:

* The `API:` line of [`doctor`](/docs/en/self-hosted-agent-proxy-troubleshooting#health-checks-for-the-agent-proxy) passes in the proxy's container.
* A runner pod can connect to the proxy's Service on port 8443, and a pod in another namespace can't.
* The proxy's container can't connect to the Kubernetes API, a host in each range you blocked, or any address of its own node.

To test a blocked host from the proxy's container, run `curl --noproxy '*' --connect-timeout 5` against an open HTTPS port, such as `10250` on the node. A certificate error means that the connection got through, so the host isn't blocked. If any check fails, fix the policy and apply it again. Some network plugins still let a pod reach its own node, so if the node's address answers, check the plugin's settings.
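
To run the connection checks the same way each time, you can sort `curl` exit codes into results. This sketch assumes that `curl` is in the pod's default container and that the target port is open. The `probe_from` name is hypothetical:

```bash theme={null}
# Assumption: probe_from is a hypothetical helper, and the container has curl.
probe_from() {
  local context="$1" namespace="$2" pod="$3" url="$4" status=0
  # kubectl exec returns the exit code of the command it runs in the pod.
  kubectl --context "$context" -n "$namespace" exec "$pod" -- \
    curl --noproxy '*' --connect-timeout 5 -s -o /dev/null "$url" || status=$?
  case "$status" in
    # 7: couldn't connect. 28: timed out.
    7|28) echo "blocked" ;;
    # Success, or a TLS, certificate, or reply error after the connection opened.
    0|35|52|56|60) echo "reachable" ;;
    # Anything else, such as a DNS failure or a kubectl error, proves nothing.
    *) echo "inconclusive (exit $status)" ;;
  esac
}
```

For example, `probe_from '<context>' agent-proxy '<proxy-pod>' 'https://<node-address>:10250/'` should report `blocked`, and the same call from a runner pod in `claude-runners` to the proxy's Service on port `8443` should report `reachable`. A closed port also reports `blocked`, so confirm that the port is open from a host the policy doesn't cover.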

To remove the policy, stop the proxy first, and apply a fixed policy before you start it again, so that the proxy never runs without one.
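
That order can be sketched as a function that stops at the first failure. It assumes a Deployment named `agent-proxy` whose pods are the only ones in the namespace, and `replace_network_policy` is a hypothetical name:

```bash theme={null}
# Assumption: replace_network_policy is a hypothetical helper, and the
# agent-proxy namespace holds only the proxy's pods.
replace_network_policy() {
  local context="$1" file="$2" replicas="$3" pods
  kubectl --context "$context" -n agent-proxy scale deployment/agent-proxy --replicas=0 || return 1
  # Wait until every pod is gone before the policy is removed.
  while :; do
    pods=$(kubectl --context "$context" -n agent-proxy get pods -o name) || return 1
    [ -z "$pods" ] && break
    sleep 2
  done
  kubectl --context "$context" -n agent-proxy delete networkpolicy agent-proxy-network || return 1
  # If the apply fails, the proxy stays stopped.
  kubectl --context "$context" apply -f "$file" || return 1
  kubectl --context "$context" -n agent-proxy scale deployment/agent-proxy --replicas="$replicas"
}
```

For example, run `replace_network_policy '<context>' agent-proxy-network.yaml '<replicas>'`. Stopping the proxy is an [outage for runners that register through it](#outages-for-runners-that-register-through-the-agent-proxy), so have the fixed file ready first.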

## Place an Agent Proxy key in a pod

Before you issue the Agent Proxy key, confirm its destination: the cluster context, namespace, and Secret name. Check that `kubectl` reaches that namespace. Issue the key by following the [VM steps](/docs/en/self-hosted-agent-proxy-setup#issue-and-place-the-agent-proxy-key). Type or paste it only in your own terminal, and only into a prompt that reads it without echo.
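
A minimal sketch of that check, assuming your role can read the namespace object and look up Secrets in it. The `check_key_destination` name is hypothetical:

```bash theme={null}
# Assumption: check_key_destination is a hypothetical helper.
check_key_destination() {
  local context="$1" namespace="$2" secret="$3" existing
  # Confirm that the context works and the namespace exists.
  kubectl --context "$context" get namespace "$namespace" -o name >/dev/null || return 1
  if ! kubectl --context "$context" -n "$namespace" auth can-i create secrets --quiet; then
    echo "You can't create Secrets in $namespace." >&2
    return 1
  fi
  # kubectl create fails if the name is taken, so find out before you issue the key.
  existing=$(kubectl --context "$context" -n "$namespace" get secret "$secret" --ignore-not-found -o name) || return 1
  if [ -n "$existing" ]; then
    echo "$secret already exists in $namespace." >&2
    return 1
  fi
  echo "ready"
}
```

For example, run `check_key_destination '<context>' '<namespace>' '<secret>'`.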

Don't write this key, or any private key, into a Secret with `kubectl apply` or `--from-literal`. By default, `kubectl apply` copies the value into the `kubectl.kubernetes.io/last-applied-configuration` annotation, and `--from-literal` puts it on the command line, where shell history and process lists can expose it.

Run this command in your own terminal. It reads the key without echo and creates a new Secret that contains only the key:

```bash theme={null}
read -rs KEY && [ -n "$KEY" ] && printf '%s' "$KEY" | kubectl --context '<context>' -n '<namespace>' create secret generic '<secret>' --from-file=agent-proxy-key=/dev/stdin; unset KEY
```
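
To confirm the result without printing the key, you can list only the names of the Secret's files and annotations. In this sketch, `inspect_key_secret` is a hypothetical helper name:

```bash theme={null}
# Assumption: inspect_key_secret is a hypothetical helper.
inspect_key_secret() {
  local context="$1" namespace="$2" secret="$3" names
  # The template prints map keys only, never their values.
  names=$(kubectl --context "$context" -n "$namespace" get secret "$secret" \
    -o go-template='{{range $k, $v := .data}}file {{$k}}{{"\n"}}{{end}}{{range $k, $v := .metadata.annotations}}annotation {{$k}}{{"\n"}}{{end}}') || return 1
  printf '%s\n' "$names"
  case "$names" in
    *kubectl.kubernetes.io/last-applied-configuration*)
      echo "This annotation can hold a copy of the Secret's data." >&2
      return 1
      ;;
  esac
}
```

For example, run `inspect_key_secret '<context>' '<namespace>' '<secret>'`, and look for `agent-proxy-key` as the only file.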

To replace a file later, create a new Secret with the new file and every other file that the pod reads from the old Secret. Point the pod at the new Secret, and [wait for the rollout](#wait-for-an-agent-proxy-rollout-to-finish). Delete the old Secret only after the `API:` line of `doctor` passes and a session works through the proxy.
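
One way to point the pod at the new Secret is a patch to the Deployment. This sketch assumes that a Deployment named `agent-proxy` mounts the Secret as a `secret` volume, and `switch_secret` is a hypothetical name:

```bash theme={null}
# Assumption: switch_secret is a hypothetical helper, and the pod mounts the
# Secret through a volume whose name you pass in.
switch_secret() {
  local context="$1" volume="$2" new_secret="$3" patch
  # The default strategic merge patch matches volumes by name.
  patch=$(printf '{"spec":{"template":{"spec":{"volumes":[{"name":"%s","secret":{"secretName":"%s"}}]}}}}' "$volume" "$new_secret")
  kubectl --context "$context" -n agent-proxy patch deployment agent-proxy -p "$patch" || return 1
  # The pod template changed, so the Deployment starts a rollout.
  kubectl --context "$context" -n agent-proxy rollout status deployment/agent-proxy
}
```

For example, run `switch_secret '<context>' '<volume>' '<new-secret>'`. Use the exact volume name, because an unknown name adds a second volume and leaves the old one mounted. If you keep the Deployment in a manifest, change the Secret name there too, so that a later apply doesn't restore the old one.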

Once the key is in place, check the proxy in these ways:

* Read the license and beta notices in the log of the pod's first start.
* Run the [health checks](/docs/en/self-hosted-agent-proxy-troubleshooting#health-checks-for-the-agent-proxy).
* Run the listener checks in [Start and check the Agent Proxy](/docs/en/self-hosted-agent-proxy-setup#start-and-check-the-agent-proxy).
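
`kubectl logs` keeps only the current and the previous run of a container, so the log of the first start depends on the restart count. This sketch assumes a pod with one container in the `agent-proxy` namespace, and `first_start_log` is a hypothetical name:

```bash theme={null}
# Assumption: first_start_log is a hypothetical helper, and the pod has one container.
first_start_log() {
  local context="$1" pod="$2" restarts
  restarts=$(kubectl --context "$context" -n agent-proxy get pod "$pod" \
    -o jsonpath='{.status.containerStatuses[0].restartCount}') || return 1
  case "$restarts" in
    # No restart: the current run is the first start.
    0) kubectl --context "$context" -n agent-proxy logs "$pod" ;;
    # One restart: the previous run is the first start.
    1) kubectl --context "$context" -n agent-proxy logs "$pod" --previous ;;
    *)
      echo "kubectl can't show the first start (restart count: $restarts)." >&2
      return 1
      ;;
  esac
}
```

For example, run `first_start_log '<context>' '<pod>'`. After more restarts, look in your log collector if you run one.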

To finish setup, [point your runners at the proxy](/docs/en/self-hosted-agent-proxy-setup#point-runners-at-the-agent-proxy).

## Wait for an Agent Proxy rollout to finish

After you change the Agent Proxy's Deployment, wait for the rollout to finish before you check the proxy. Until then, old pods can serve requests with their old settings, secrets file, and request hook, so a check can pass against an old pod.

From a shell with access to the cluster, wait for the rollout. Replace `<context>`, and change the namespace and Deployment name if yours aren't `agent-proxy`:

```bash theme={null}
kubectl --context '<context>' -n agent-proxy rollout status deployment/agent-proxy
```

After the success message, list the pods with `kubectl get pods` in the same namespace, and [check the proxy](/docs/en/self-hosted-agent-proxy-troubleshooting#health-checks-for-the-agent-proxy) once none is `Terminating`. With several replicas, check each pod by name. If the rollout keeps waiting or a pod shows `CrashLoopBackOff`, read that pod's log for the reason, such as a refused key.
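
Both waits can be combined in one sketch, which treats a pod with a deletion timestamp as `Terminating`. It assumes that the namespace holds only the proxy's pods. The `wait_for_proxy_pods` name and the five-minute timeout are illustrative choices:

```bash theme={null}
# Assumption: wait_for_proxy_pods is a hypothetical helper, and 5m is an arbitrary timeout.
wait_for_proxy_pods() {
  local context="$1" terminating
  # Send progress to stderr so that stdout holds only pod names.
  kubectl --context "$context" -n agent-proxy rollout status deployment/agent-proxy --timeout=5m >&2 || return 1
  # Old pods can still be shutting down after the rollout reports success.
  while :; do
    terminating=$(kubectl --context "$context" -n agent-proxy get pods \
      -o jsonpath='{.items[*].metadata.deletionTimestamp}') || return 1
    [ -z "$terminating" ] && break
    sleep 2
  done
  kubectl --context "$context" -n agent-proxy get pods -o name
}
```

For example, `wait_for_proxy_pods '<context>'` prints the pods to check by name. For a pod in `CrashLoopBackOff`, `kubectl logs --previous` shows the log of the container's previous run.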

## Next steps

* [Set up the self-hosted Agent Proxy](/docs/en/self-hosted-agent-proxy-setup): prerequisites, the setup steps, and pointing runners at the proxy
* [Agent Proxy reference](/docs/en/self-hosted-agent-proxy-reference): settings, exit statuses, files, ports, and refused address ranges
* [Credentials](/docs/en/self-hosted-agent-proxy-credentials): secret references, the secrets file, cloud secret managers, and the proxy's own AWS and Google Cloud identities
* [Updates and troubleshooting](/docs/en/self-hosted-agent-proxy-troubleshooting): new versions, the key, the serving CA, rollbacks, health checks, and error messages
* [Deploy self-hosted environments to production](/docs/en/self-hosted-environments-deploy): hardening, egress, and git for the runner fleet