# Request hooks and redaction for the self-hosted Agent Proxy
Source: https://code.claude.com/docs/en/self-hosted-agent-proxy-hooks

Write a request hook for the self-hosted Agent Proxy, redact header and query values in the proxy's checks, or strip headers from requests.

Write, test, and install a request hook that blocks or answers requests through the [self-hosted Agent Proxy](/docs/en/self-hosted-agent-proxy). You can also [redact header and query values](#redact-or-strip-header-and-query-values) in the checks the proxy sends to Anthropic, or strip headers from requests.

## Request hooks

A request hook is one optional executable named `request`, in the folder that the `SELF_HOSTED_AGENT_PROXY_HOOKS_DIR` environment variable names. It's a program, or a script whose interpreter is on the proxy's machine. The hook runs before Anthropic checks the request, and can block the request or answer it. Put every rule in one hook, and select rules by the request's host.

The proxy runs the hook on requests to every host other than `api.anthropic.com`, including IPv4 addresses, on any port, over TLS or plain HTTP. It decrypts every connection the hook covers. On a port other than 443, a tunnel counts as plain HTTP unless the client opens it with a TLS handshake.

## Where a request hook lives

The Agent Proxy looks for the request hook once, at start, and runs one only when the `SELF_HOSTED_AGENT_PROXY_HOOKS_DIR` environment variable names its folder.

Set the variable and install the hook on a VM or in Kubernetes:

* **On a VM**: add the variable to the proxy's systemd service file, as [Run the Agent Proxy as a service](/docs/en/self-hosted-agent-proxy-reference#run-the-agent-proxy-as-a-service) describes. Install the hook with mode 755 and owner `root:root`, in a folder with the same mode and owner, such as `/etc/agent-proxy/hooks`, so the proxy's account can run it but not change it.
* **In Kubernetes**: add the variable to the pod spec's `env`. Create the folder in the image, and mount the hook into it as the single file `request`, from a ConfigMap marked `immutable: true`, with `subPath: request` and `defaultMode: 0755`.
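
The VM steps can be sketched as a small function that you run as root. The name `install_hook` is hypothetical, and the sketch assumes an `install` command that takes `-d`, `-m`, `-o`, and `-g`, as the GNU coreutils one does:

```sh theme={null}
# Hypothetical helper: install_hook <source file> <hooks folder>. Run as root.
# Assumes an install command with -d, -m, -o, and -g.
install_hook() {
  # Create the folder with mode 755 and owner root:root.
  install -d -m 755 -o root -g root "$2" || return 1
  # Copy the hook in under the name "request", with the same mode and owner.
  install -m 755 -o root -g root "$1" "$2/request" || return 1
  # Print the line to add to the [Service] section of the service file.
  printf 'Environment=SELF_HOSTED_AGENT_PROXY_HOOKS_DIR=%s\n' "$2"
}
```

For example, `install_hook ./request /etc/agent-proxy/hooks` installs a local `request` file and prints the `Environment=` line for that folder.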

The proxy refuses to start if `request` isn't a regular file with an execute bit. It also refuses if the folder, `request`, or any directory above them is group- or world-writable, or owned by anyone but root or the proxy's account. If the folder or `request` doesn't exist, the proxy starts without a hook and logs `agent_proxy_hook_missing`.
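
You can look for these problems before a restart. The following sketch approximates the start-up rules and isn't the proxy's own check. The name `check_hook` is hypothetical:

```sh theme={null}
# Hypothetical helper: check_hook <hooks folder> <proxy account>.
# Prints each problem it finds, and exits 1 if it finds any.
check_hook() (
  dir=$(cd "$1" && pwd -P) || exit 1
  path=$dir/request
  rc=0
  if [ ! -f "$path" ]; then
    echo "not a regular file: $path"
    exit 1
  fi
  # Look for an execute bit for the owner, the group, or others.
  found=$(find "$path" -prune \( -perm -100 -o -perm -010 -o -perm -001 \) -print) || exit 1
  if [ -z "$found" ]; then
    echo "no execute bit: $path"
    rc=1
  fi
  # Walk from the hook up to /, flagging group- or world-writable entries
  # and entries owned by neither root nor the proxy's account.
  while :; do
    found=$(find "$path" -prune \( -perm -020 -o -perm -002 -o \( ! -user root ! -user "$2" \) \) -print) || exit 1
    if [ -n "$found" ]; then
      echo "unsafe mode or owner: $path"
      rc=1
    fi
    if [ "$path" = / ]; then break; fi
    path=$(dirname "$path")
  done
  exit "$rc"
)
```

A folder under `/tmp` typically fails this check, because `/tmp` is usually world-writable.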

## What a request hook reads

The Agent Proxy runs the request hook as the proxy's account, with no arguments and no shell, and with `/` as the working directory. The hook reads the request on standard input, as HTTP/1.1:

* **The request line**: the target in absolute form, with its scheme, host, and port, such as `GET https://git.example.com:443/org/repo/info/refs?service=git-upload-pack HTTP/1.1`. The host is lowercase, without a trailing dot, with an international name in punycode (`xn--`). The query has its real values, redacted parameters included.
* **The headers**: `Host`, then the headers the session sent, without `Proxy-Authorization` or any header listed in `SELF_HOSTED_AGENT_PROXY_STRIP_HEADERS`. The session's `Authorization` header and any redacted headers come with their real values. A repeated header comes as one line, with the value that the proxy forwards.
* **The body**: after an empty line, up to the limit in [`SELF_HOSTED_AGENT_PROXY_HOOK_MAX_BODY_BYTES`](/docs/en/self-hosted-agent-proxy-reference#proxy-settings). A chunked body comes as one chunk. A longer body is truncated for the hook only, and the proxy still forwards the whole body. If the body arrives too slowly, the proxy answers 503 without running the hook.

The hook's environment has three variables: `PATH=/usr/local/bin:/usr/bin:/bin`, `CLAUDE_AGENT_PROXY_REQUEST_ID`, and `CLAUDE_AGENT_PROXY_BODY_TRUNCATED` set to `1` or `0`. The hook doesn't get the [session's credential](/docs/en/self-hosted-agent-proxy-data#request-details-in-each-check).

## How a request hook answers

A request hook answers with its exit code:

* **0 passes**: Anthropic checks the request, as it does without a hook. A hook doesn't need to read standard input to the end.
* **2 blocks**: the session receives a 403, with what the hook wrote on standard error as the body. The body is empty when the hook wrote nothing there. On exit 0 or 2, the proxy ignores standard output.
* **3 responds**: the proxy sends what the hook wrote on standard output to the session, byte for byte, as the whole response, then closes the connection. The proxy adds nothing and checks only that the output isn't empty, so write a complete HTTP/1.1 response.
* **Anything else answers 503**: another exit code, a signal, exit 3 with no output, or no exit within the [timeout](/docs/en/self-hosted-agent-proxy-reference#proxy-settings). At the timeout, the proxy kills the hook's process group. The request doesn't fall back to Anthropic's check.

A hook's answer can't add credentials to the request, change its headers, or change where the proxy sends it.
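
A hook that exits 3 writes the status line, headers, and body itself. The following minimal sketch writes such a hook to a scratch folder. The host `packages.example.com` and the message are hypothetical:

```sh theme={null}
hooks=$(mktemp -d) # scratch folder for trying the hook out
cat > "$hooks/request" <<'EOF'
#!/bin/sh
IFS=' ' read -r method target _ || exit 1
host=${target#*://}
host=${host%%[:/]*}
# Hypothetical host to answer. Every other host passes.
[ "$host" = packages.example.com ] || exit 0
# ASCII only, so the character count equals the byte count.
body='use the internal mirror instead'
printf 'HTTP/1.1 404 Not Found\r\nContent-Type: text/plain\r\nContent-Length: %d\r\nConnection: close\r\n\r\n' "${#body}" || exit 1
# A response to HEAD carries no body.
[ "$method" = HEAD ] || printf '%s' "$body" || exit 1
exit 3
EOF
chmod 755 "$hooks/request"
```

The `Connection: close` header tells the client that the connection ends after this response, which matches what the proxy does.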

## Rules for a request hook

Follow these rules when you write a request hook:

* **Install only a hook you trust**: the hook sees each session's `Authorization` header and request bodies, and it can read the proxy's own files, including its key. Don't let it log or store any of these.
* **Fail closed**: an exit 0 passes the request even if a program the hook started was killed. Put `|| exit 1` on every read and command, and avoid pipelines, because in `sh` a pipeline's status is that of its last command alone. With `grep`, treat only exit 1 as no match, because a higher status means an error.
* **Parse as the proxy forwards**: read the input as bytes, split lines at CRLF only, and split the request line at the ASCII space only. In Go, parse the query with `url.ParseQuery`, and block the request if it returns an error. If a rule checks bodies, read the body even without a `Content-Length` header, because a chunked body comes without it.
  * **Read once**: after the request line, read the headers and body you check with one command, because a later read of standard input can miss them.
* **Queries that servers read differently**: if a rule checks the query, block a query with a raw `#` or `;`, a byte above `0x7F`, or a broken percent escape before you parse it. If a rule checks a parameter, also block a query that repeats that parameter.
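
The query rules can be sketched as a hook that rejects ambiguous queries before it reads a parameter. The rule itself is hypothetical: on `git.example.com`, a `service` parameter must be `git-upload-pack`. The sketch assumes the server matches parameter names in exact case, and it also blocks percent-encoded names so that it doesn't have to decode them:

```sh theme={null}
hooks=$(mktemp -d) # scratch folder for trying the hook out
cat > "$hooks/request" <<'EOF'
#!/bin/sh
LC_ALL=C; export LC_ALL # match bytes, not characters
set -f                  # no file name expansion when the query is split
block() { echo "$1" >&2; exit 2; }

IFS=' ' read -r method target _ || exit 1
host=${target#*://}
host=${host%%[:/]*}
[ "$host" = git.example.com ] || exit 0
case "$target" in *\?*) query=${target#*\?} ;; *) exit 0 ;; esac

case "$query" in
*\#* | *\;*) block "raw # or ; in the query" ;;
*[!!-~]*) block "byte outside printable ASCII in the query" ;;
esac

# Every % must be followed by two hex digits.
rest=$query
while :; do
  case "$rest" in *%*) rest=${rest#*%} ;; *) break ;; esac
  case "$rest" in [0-9A-Fa-f][0-9A-Fa-f]*) ;; *) block "broken percent escape" ;; esac
done

# Hypothetical rule on "service". Assumes the server matches names in exact case.
count=0
IFS='&'
for pair in $query; do
  case "${pair%%=*}" in
  *%*) block "encoded parameter name" ;;
  service) count=$((count + 1)); value=${pair#*=} ;;
  esac
done
[ "$count" -le 1 ] || block "repeated service parameter"
[ "$count" -eq 0 ] || [ "$value" = git-upload-pack ] || block "service not allowed"
exit 0
EOF
chmod 755 "$hooks/request"
```

Because the value must equal one literal string, an encoded spelling of any other service is blocked too.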

### Methods, hosts, and paths a hook matches

Match your request hook's rules to what the server routes on:

* **Method and path overrides**: a server can use the method or path named in a header such as `X-HTTP-Method-Override` or `X-Original-URL`. If a hook rule matches on method or path, or a [Claude Tag bundle](https://claude.com/docs/claude-tag/concepts/glossary#bundle) has method or path limits, [strip](#redact-or-strip-header-and-query-values) the override headers that the server honors. For example, list `X-HTTP-Method*`, `X-Method-Override`, `X-Original-*`, and `X-Rewrite-URL` in `SELF_HOSTED_AGENT_PROXY_STRIP_HEADERS`.
* **`_method` parameters**: for a host that honors a `_method` parameter, match the rule to how that server reads it.
* **Host names as sent**: the hook gets the host name or IPv4 address that the client sent, so a rule on one host name covers only that name. If a block must cover the server, pass only the hosts you list and block the rest.
* **Paths and queries still percent-encoded**: a server can decode the target, drop dot segments, repeated slashes, or `;` parameters, or ignore letter case before it routes the request. Match the form the server routes on and block a path that's still encoded after one decode, or pass only the targets you list and block the rest.
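
Passing only the targets you list avoids most of the guessing about how a server normalizes a path. The following sketch shows that approach for one hypothetical repository, `org/repo` on `git.example.com`. It assumes the override headers are stripped and that the server doesn't honor a `_method` parameter:

```sh theme={null}
hooks=$(mktemp -d) # scratch folder for trying the hook out
cat > "$hooks/request" <<'EOF'
#!/bin/sh
# Assumes override headers are stripped and the server ignores _method.
IFS=' ' read -r method target _ || exit 1
url=${target%%\?*} # drop the query
rest=${url#*://}   # host, port, and path
# Block any path that a server could rewrite before it routes the request.
case "$rest" in
*%* | *\;* | *\#* | *\\* | *//* | */./* | */../* | */. | */..)
  echo "path is not in plain form" >&2
  exit 2
  ;;
esac
# Hypothetical allowlist, matched on method, scheme, host, port, and path.
case "$method $url" in
"GET https://git.example.com:443/org/repo/"*) exit 0 ;;
"POST https://git.example.com:443/org/repo/git-upload-pack") exit 0 ;;
esac
echo "target is not on the allowlist" >&2
exit 2
EOF
chmod 755 "$hooks/request"
```

This hook blocks every other host it sees, IPv4 addresses included, so list each target your sessions need.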

### Truncated bodies, answers, and speed of a hook

When you write a request hook, plan for truncated bodies, answers, and load:

* **A truncated body**: when `CLAUDE_AGENT_PROXY_BODY_TRUNCATED` is `1`, the proxy still forwards the whole body. If a rule reads the body, block such a request.
* **Answer only what any client may see**: a block or an answer comes before any session is checked, so include only what you'd give any client that can reach the proxy. Escape any request text you put in a response.
* **Keep it fast**: when `SELF_HOSTED_AGENT_PROXY_HOOK_MAX_PROCESSES` runs are already in progress, further requests wait, and the proxy answers 503 if no run ends within the [timeout](/docs/en/self-hosted-agent-proxy-reference#proxy-settings).
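
A rule that reads the body has to handle both truncation and a failing command. The following minimal sketch blocks truncated bodies, reads the rest of the input with one command, and treats only `grep` exit 1 as no match. The host `db.example.com` and the text `DROP TABLE` are hypothetical, and the sketch assumes bodies aren't compressed or otherwise encoded:

```sh theme={null}
hooks=$(mktemp -d) # scratch folder for trying the hook out
cat > "$hooks/request" <<'EOF'
#!/bin/sh
IFS=' ' read -r method target _ || exit 1
host=${target#*://}
host=${host%%[:/]*}
# Hypothetical host whose bodies the rule checks.
[ "$host" = db.example.com ] || exit 0
# The proxy forwards the whole body, so block what the hook can't see in full.
if [ "$CLAUDE_AGENT_PROXY_BODY_TRUNCATED" != 0 ]; then
  echo "request body is too large to check" >&2
  exit 2
fi
# One command searches the headers and body. Assumes an unencoded body.
LC_ALL=C grep -q -F -e 'DROP TABLE'
case $? in
0) echo "statement is blocked by our proxy rules" >&2; exit 2 ;;
1) exit 0 ;; # no match
*) exit 1 ;; # grep failed or was killed, so the proxy answers 503
esac
EOF
chmod 755 "$hooks/request"
```

Both block messages are fixed text, so the hook never echoes request content back to a client.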

## Example request hook

This example hook blocks requests with the `DELETE` method to `git.example.com` or to any IPv4 address, and passes everything else on. It assumes the `SELF_HOSTED_AGENT_PROXY_STRIP_HEADERS` environment variable names the [override headers](#methods-hosts-and-paths-a-hook-matches) `X-HTTP-Method*`, `X-Method-Override`, `X-Original-*`, and `X-Rewrite-URL`:

```sh theme={null}
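#!/bin/sh
# Split the request line at spaces only, and fail closed if the read fails.
IFS=' ' read -r method target _ || exit 1
# Drop the scheme, then the port and path, to get the host.
host=${target#*://}
host=${host%%[:/]*}
case "$host" in
git.example.com) ;;
# Any other host with a character besides digits and dots is a name: pass it.
*[!0-9.]*) exit 0 ;;
esac
# Only git.example.com and IPv4 addresses reach this point.
if [ "$method" = DELETE ]; then
  echo "deletes are blocked by our proxy rules" >&2
  exit 2
fi
exit 0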
```

### Test a request hook

After you [install and read](#install-a-request-hook) a request hook, test it before the Agent Proxy starts with it. In the command, replace `<hooks folder>` with the path of the folder you installed the hook in.

As the proxy's account, pipe a sample request into the hook with the two `CLAUDE_AGENT_PROXY_*` environment variables set:

```sh theme={null}
printf '%s\r\n' 'GET https://git.example.com:443/ HTTP/1.1' 'Host: git.example.com' '' | env -i PATH=/usr/local/bin:/usr/bin:/bin CLAUDE_AGENT_PROXY_REQUEST_ID=0 CLAUDE_AGENT_PROXY_BODY_TRUNCATED=0 <hooks folder>/request
```

Run `echo $?` right after the command to see the exit code. The test succeeds when the hook exits 0, 2, or 3 well within its [timeout](/docs/en/self-hosted-agent-proxy-reference#proxy-settings). On exit 3, it must have written a complete HTTP response.
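
To try several requests in a row, you can wrap the same command in a function that compares the exit code with the one you expect. This is a sketch: the name `expect_exit` is hypothetical, it assumes an absolute hook path, and it doesn't measure the timeout:

```sh theme={null}
# Hypothetical helper: expect_exit <hook path> <exit code> <method> <host> <path>.
# Assumes an absolute hook path, because it runs the hook from /.
expect_exit() (
  input=$(mktemp) || exit 1
  printf '%s\r\n' "$3 https://$4:443$5 HTTP/1.1" "Host: $4" '' > "$input"
  got=0
  # Use the working directory and the three variables the proxy gives a hook.
  (cd / && env -i PATH=/usr/local/bin:/usr/bin:/bin \
    CLAUDE_AGENT_PROXY_REQUEST_ID=0 CLAUDE_AGENT_PROXY_BODY_TRUNCATED=0 \
    "$1" < "$input" > /dev/null 2>&1) || got=$?
  rm -f "$input"
  if [ "$got" -eq "$2" ]; then
    echo "ok: $3 $4$5"
  else
    echo "FAIL: $3 $4$5 exited $got, expected $2"
    exit 1
  fi
)
```

For the example hook, `expect_exit <hooks folder>/request 2 DELETE git.example.com /` and `expect_exit <hooks folder>/request 0 GET git.example.com /` cover a block and a pass.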

## Install a request hook

Install a new or changed request hook in a location that the running proxy doesn't use yet. The proxy runs `request` on each request, so a change to the file in use applies before you have read or tested it.

To install the hook, follow these steps:

**1. Install the hook in a new folder or ConfigMap**

Install `request` in a new root-owned hooks folder, or a new ConfigMap, as [Where a request hook lives](#where-a-request-hook-lives) says.

**2. Read and test the hook**

Read the hook before its first run, test runs included: the whole installed `request` file, or the ConfigMap's `request` data, and any file it runs. Check it against [Rules for a request hook](#rules-for-a-request-hook), then [test it](#test-a-request-hook).

**3. Point the proxy at the hook**

Point the `SELF_HOSTED_AGENT_PROXY_HOOKS_DIR` [environment variable](/docs/en/self-hosted-agent-proxy-reference#run-the-agent-proxy-as-a-service) at the new folder, or the pod's mount at the new ConfigMap, and restart the proxy. If the proxy stays down [longer than a runner's lease](/docs/en/self-hosted-agent-proxy-deploy#outages-for-runners-that-register-through-the-agent-proxy), the runner can exit and interrupt its sessions. To restart it in Kubernetes, roll out the changed pod spec, and [wait for the rollout](/docs/en/self-hosted-agent-proxy-deploy#wait-for-an-agent-proxy-rollout-to-finish).

**4. Check the proxy's log**

Check that the proxy's log from that start, through its `agent_proxy_listening` line, has no `agent_proxy_hook_missing` line.
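
One way to script this check is the following sketch. The name `hook_loaded` is hypothetical, and it assumes a file that holds the log from that start onward, with each event name appearing as plain text in its line:

```sh theme={null}
# Hypothetical helper: hook_loaded <log file>.
# Assumes the file begins at the start you are checking.
# Succeeds only if the proxy began listening without reporting a missing hook.
hook_loaded() {
  awk '
    /agent_proxy_hook_missing/ { missing = 1 }
    /agent_proxy_listening/ { listening = 1; exit }
    END { exit !(listening && !missing) }
  ' "$1"
}
```

The function also fails when the log has no `agent_proxy_listening` line yet, so an unfinished start doesn't count as a pass.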

**5. Send a test request**

From a session, send one request that the hook blocks or answers, to a path that doesn't exist or another safe target. Check that its `agent_proxy_hook_answered` log line has a `reason` of `block` or `respond`. A 403 alone can also come from Anthropic's check.

With a request hook, request bodies and the hook's output pass through files in the proxy's temporary folder, `TMPDIR`, which is `/tmp` by default. Put that folder on a disk you trust, with room for `SELF_HOSTED_AGENT_PROXY_HOOK_MAX_PROCESSES` bodies at the hook's body limit, plus the hook's output.
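
As a rough estimate, multiply the number of runs at once by the body limit plus the output of one run. The three numbers in this sketch are hypothetical, not the proxy's defaults, so replace them with your own settings:

```sh theme={null}
# Hypothetical values, not defaults.
max_processes=16     # SELF_HOSTED_AGENT_PROXY_HOOK_MAX_PROCESSES
body_limit=1048576   # SELF_HOSTED_AGENT_PROXY_HOOK_MAX_BODY_BYTES
output_per_run=65536 # your estimate of what one run writes

needed=$((max_processes * (body_limit + output_per_run)))
echo "needed: $needed bytes" # needed: 17825792 bytes

# Show the free space of the temporary folder, in units of 1024 bytes.
df -Pk "${TMPDIR:-/tmp}" | awk 'NR == 2 { print "free: " $4 " KiB" }'
```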

## Redact or strip header and query values

To keep a header value out of [Anthropic's check](/docs/en/self-hosted-agent-proxy-data#request-details-in-each-check), redact or strip it. You can also redact query values, on a [best-effort basis](#limits-of-query-redaction).

Each redact or strip setting is an environment variable. Before you redact a value, check its [effect on bundle rules](#effect-of-redaction-on-bundle-rules). Then set the variable in the proxy's [systemd service file or pod spec](/docs/en/self-hosted-agent-proxy-reference#run-the-agent-proxy-as-a-service), and restart the proxy.

The following table shows what the check, the host, and your [request hook](#request-hooks) get with each setting:

| Setting | What Anthropic's check gets | What the host and your request hook get |
| :- | :- | :- |
| `SELF_HOSTED_AGENT_PROXY_REDACT_HEADERS` | Each listed header with `redacted-by-agent-proxy` as its value | The real value |
| `SELF_HOSTED_AGENT_PROXY_REDACT_QUERY_KEYS` | Each listed query parameter with `redacted-by-agent-proxy` as its value, on a [best-effort basis](#limits-of-query-redaction) | The real value |
| `SELF_HOSTED_AGENT_PROXY_STRIP_HEADERS` | The header's name only | The request without the session's header, which the proxy removes from every request it decrypts. The host still gets a header that a saved credential sets. |

The two redact settings don't apply to request paths or to the [GitHub traffic the proxy relays](/docs/en/self-hosted-agent-proxy-data#github-traffic-the-proxy-relays), which goes to Anthropic with its real values. Redaction doesn't change the values in a request the proxy forwards. In a request to one of Anthropic's own hosts, the real values of what you redact still reach Anthropic or [the provider that serves the site](/docs/en/self-hosted-agent-proxy-data#request-details-in-each-check).

### Limits of query redaction

Redaction of query values is best effort. For example, it applies to the parameter names you list, so a secret elsewhere in the URL reaches Anthropic's check. Such a secret can be in the path, inside another parameter's value, or under a [differently spelled name](#names-to-check-before-you-redact-or-strip-a-value). Keep secrets out of URLs where you can.
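
The following toy model shows why matching by name leaves gaps. It isn't the proxy's implementation: the function `redact`, the URL, and the `tok` values are hypothetical, and the model assumes a URL with a query and one listed name in lowercase:

```sh theme={null}
# Hypothetical model: redact <lowercase name> <URL with a query>.
redact() (
  set -f # no file name expansion when the query is split
  out=${2%%\?*}
  sep='?'
  IFS='&'
  for pair in ${2#*\?}; do
    # Compare names in lowercase, and replace the value on a match.
    name=$(printf '%s' "${pair%%=*}" | tr 'A-Z' 'a-z')
    if [ "$name" = "$1" ]; then pair="${pair%%=*}=redacted-by-agent-proxy"; fi
    out=$out$sep$pair
    sep='&'
  done
  printf '%s\n' "$out"
)

redact api_key 'https://api.example.com/v1/tok1/items?API_KEY=tok2&api-key=tok3&next=%2Fa%3Fapi_key%3Dtok4'
```

In this model only `tok2` is replaced. `tok1` in the path, `tok3` under another spelling, and `tok4` inside the value of `next` all stay.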

### Names to check before you redact or strip a value

Each redact or strip setting takes a comma-separated list of names, such as `Cookie,X-Api-Key` or `api_key`. Only the strip setting takes a prefix ending in `*`, so list each name in full in a redact setting. Header and query parameter names match in any letter case. For a query parameter, list each spelling that your tools send, such as `api_key` and `api-key`.

Some names stop the proxy from starting or break your tools, so check each name before you list it:

* **Names the redact settings refuse**: the proxy refuses to start if a redact setting lists one of these names:
  * **Headers**: one that Anthropic's check reads or that frames the request, such as `Content-Type`, `Content-Length`, `User-Agent`, `Origin`, or a method or path override. The proxy also refuses a name that contains `*`, and `Authorization`, whose value it removes from every check.
  * **Query parameters**: `x-id`, `uploadType`, `alt`, and `predefinedAcl`, in any letter case.
* **Unencoded queries**: with query redaction on, the proxy answers 400 to a query with a raw `;` or `#` beside a listed parameter. Have your tools send these characters as `%3B` and `%23`. The proxy also answers 400 to a broken percent escape in any parameter's name or in a listed parameter's value.
* **Headers your tools need**: list in `SELF_HOSTED_AGENT_PROXY_STRIP_HEADERS` only headers that no tool in your sessions needs. Stripping also applies to calls to the Anthropic API, so if you list `Authorization`, [register runners directly](/docs/en/self-hosted-agent-proxy-deploy#register-a-runner-directly-with-anthropic).
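
A quick check before a restart can catch the refused names listed here. This sketch covers only those names, so the proxy can still refuse others. The name `check_redact` is hypothetical, and for method or path overrides it checks the override headers this page names in full:

```sh theme={null}
# Hypothetical helper: check_redact <redact headers> <redact query keys>.
# Prints each refused name it knows, and exits 1 if it finds any.
check_redact() (
  set -f # keep * literal when the lists are split
  IFS=,
  rc=0
  for name in $(printf '%s' "$1" | tr 'A-Z' 'a-z'); do
    # The x- names are the method and path overrides this page names in full.
    case "$name" in
    *\** | authorization | content-type | content-length | user-agent | origin | \
      x-http-method-override | x-method-override | x-original-url | x-rewrite-url)
      echo "refused header: $name"
      rc=1
      ;;
    esac
  done
  for name in $(printf '%s' "$2" | tr 'A-Z' 'a-z'); do
    case "$name" in
    x-id | uploadtype | alt | predefinedacl)
      echo "refused query parameter: $name"
      rc=1
      ;;
    esac
  done
  exit "$rc"
)
```

For example, `check_redact 'Cookie,X-Api-Key' 'api_key,api-key'` prints nothing and succeeds.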

### Effect of redaction on bundle rules

Before you redact a value, check the rules in your [Claude Tag bundles](https://claude.com/docs/claude-tag/concepts/glossary#bundle), and don't redact a value they compare. Anthropic's check sees `redacted-by-agent-proxy` in place of each redacted value, which changes how your rules behave:

* **Rules that compare the value**: a rule that blocks requests by comparing a redacted value stops matching, so it no longer blocks them.
* **Negated comparisons**: a rule written with `!=` or another negated test matches every request that has the redacted header or parameter.
* **Presence checks**: a rule that tests only whether the header or parameter exists behaves as before.
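
The first two effects can be modeled with plain string comparisons. This sketch doesn't use bundle rule syntax: the function `report`, the header values, and both rules are hypothetical, and every request in it has the header:

```sh theme={null}
# Hypothetical rules on one header: "value == prod" and "value != staging".
# report <value that the check sees>
report() {
  eq=no ne=no
  if [ "$1" = prod ]; then eq=yes; fi
  if [ "$1" != staging ]; then ne=yes; fi
  echo "equal=$eq negated=$ne"
}

report prod                    # equal=yes negated=yes
report staging                 # equal=no negated=no
report redacted-by-agent-proxy # equal=no negated=yes
```

With redaction on, requests with either real value give the last result: the equality rule misses `prod`, and the negated rule now matches `staging`.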

## Next steps

* [What the self-hosted Agent Proxy sends to Anthropic](/docs/en/self-hosted-agent-proxy-data): data flow, request checks, API calls, and GitHub traffic
* [Agent Proxy reference](/docs/en/self-hosted-agent-proxy-reference): settings, exit statuses, files, ports, and refused address ranges
* [Updates and troubleshooting](/docs/en/self-hosted-agent-proxy-troubleshooting): new versions, the key, the serving CA, rollbacks, health checks, and error messages