# Self-hosted Agent Proxy reference
Source: https://code.claude.com/docs/en/self-hosted-agent-proxy-reference

This page is the reference for the [self-hosted Agent Proxy](/docs/en/self-hosted-agent-proxy): its settings, files, service setup, ports, and network. To set the proxy up, see [Set up the self-hosted Agent Proxy](/docs/en/self-hosted-agent-proxy-setup).

## Proxy settings

The following table lists the settings that the Agent Proxy reads from environment variables when it starts:

| Variable | Default | What it sets |
| :- | :- | :- |
| `SELF_HOSTED_AGENT_PROXY_KEY_FILE` | `/etc/agent-proxy/agent-proxy-key`, set by `run` | Path of the Agent Proxy key file |
| `SELF_HOSTED_AGENT_PROXY_CA_FILE` | Required | Path of the PEM file for the interception certificate authority (CA) |
| `SELF_HOSTED_AGENT_PROXY_LISTEN_ADDR` | `:8080` | The listener's `host:port` or `:port` |
| `SELF_HOSTED_AGENT_PROXY_HEALTH_ADDR` | `:8081` | The health listener's `host:port` or `:port`, on a different port from the listener |
| `SELF_HOSTED_AGENT_PROXY_TLS_CERT_FILE` | None | Path of the listener certificate |
| `SELF_HOSTED_AGENT_PROXY_TLS_KEY_FILE` | None | Path of the listener certificate's private key |
| `SELF_HOSTED_AGENT_PROXY_TLS_TERMINATED_IN_FRONT` | `false` | `true` when a load balancer or another proxy in front of this one terminates TLS. See [TLS terminators in front of a self-hosted Agent Proxy](#tls-terminators-in-front-of-a-self-hosted-agent-proxy). |
| `SELF_HOSTED_AGENT_PROXY_DISABLE_STRONG_TLS` | `false` | `true` to use the TLS key exchange of earlier proxy releases with hosts and with programs in sessions. See [TLS failures with a new or updated Agent Proxy](/docs/en/self-hosted-agent-proxy-troubleshooting#tls-failures-with-a-new-or-updated-agent-proxy). |
| `SELF_HOSTED_AGENT_PROXY_SECRETS_FILE` | None | Path of the [secrets file](/docs/en/self-hosted-agent-proxy-credentials#secrets-file-entries) |
| `SELF_HOSTED_AGENT_PROXY_ACCEPT_INLINE_SECRETS` | `true` | `false` to refuse the secrets and tokens that Anthropic sends from credentials saved in your organization's settings on claude.ai. See [Refuse secrets from your organization's settings](/docs/en/self-hosted-agent-proxy-credentials#refuse-secrets-from-your-organization%E2%80%99s-settings). |
| `SELF_HOSTED_AGENT_PROXY_BLOCK_DANGEROUS_CLOUD_CALLS` | None | `all`, or a comma-separated list of `secrets`, `credentials`, `compute`, `storage`, and `read-only`: types of call to refuse, on a best-effort basis, when sessions make them as the proxy's cloud identity. `storage` and `all` can also refuse S3 and Cloud Storage copies made with other credentials. See [Block dangerous cloud calls from the proxy's identity](/docs/en/self-hosted-agent-proxy-credentials#block-dangerous-cloud-calls-from-the-proxy%E2%80%99s-identity). |
| `SELF_HOSTED_AGENT_PROXY_STRIP_HEADERS` | None | Comma-separated names of additional request headers to remove before a request is forwarded. A name ending in `*` matches as a prefix. See [Redact or strip header and query values](/docs/en/self-hosted-agent-proxy-hooks#redact-or-strip-header-and-query-values). |
| `SELF_HOSTED_AGENT_PROXY_REDACT_HEADERS` | None | Headers whose values reach Anthropic's checks as `redacted-by-agent-proxy`. A rule that blocks requests by comparing a redacted value stops matching. See [Redact or strip header and query values](/docs/en/self-hosted-agent-proxy-hooks#redact-or-strip-header-and-query-values). |
| `SELF_HOSTED_AGENT_PROXY_REDACT_QUERY_KEYS` | None | Query parameters whose values reach Anthropic's checks as `redacted-by-agent-proxy`, on a [best-effort basis](/docs/en/self-hosted-agent-proxy-hooks#limits-of-query-redaction). A rule that blocks requests by comparing a redacted value stops matching. See [Redact or strip header and query values](/docs/en/self-hosted-agent-proxy-hooks#redact-or-strip-header-and-query-values). |
| `SELF_HOSTED_AGENT_PROXY_EXTRA_ALLOWED_ORG_IDS` | None | Comma-separated IDs of other Anthropic organizations whose API keys programs in sessions can use. See [Allow API keys from other organizations through the Agent Proxy](#allow-api-keys-from-other-organizations-through-the-agent-proxy). |
| `SELF_HOSTED_AGENT_PROXY_HOOKS_DIR` | None | Absolute path of the [hooks folder](/docs/en/self-hosted-agent-proxy-hooks#where-a-request-hook-lives) |
| `SELF_HOSTED_AGENT_PROXY_HOOK_TIMEOUT_SEC` | `30` | How long one run of the [request hook](/docs/en/self-hosted-agent-proxy-hooks#request-hooks) may take, in whole seconds from 1 to 240 |
| `SELF_HOSTED_AGENT_PROXY_HOOK_MAX_PROCESSES` | `64` | How many runs of the request hook may be in progress at the same time, from 1 to 1024 |
| `SELF_HOSTED_AGENT_PROXY_HOOK_MAX_BODY_BYTES` | 64 MiB | The maximum number of bytes of a request's body that the request hook is shown. Set a whole number of bytes. `0` shows every body in full. |
| `SELF_HOSTED_AGENT_PROXY_LOG_LEVEL` | `info` | `info` or `debug`. Use `debug` only while you investigate a problem. |
| `SELF_HOSTED_AGENT_PROXY_LOG_FILE` | None | Absolute path of a file to append log lines to, in place of standard error |
| `GOMEMLIMIT` | None | The memory limit of the proxy's runtime, such as `2GiB` |
| `GOOGLE_APPLICATION_CREDENTIALS` | None | Path of a [credential file](/docs/en/self-hosted-agent-proxy-credentials#google-cloud-identity-for-the-agent-proxy) for the proxy's Google Cloud identity, in place of the metadata server |
| `AWS_EC2_METADATA_SERVICE_ENDPOINT` | None | On AWS, the address of a relocated instance metadata service: an `http://` or `https://` URL whose host is an IP address. A host name is refused. The proxy doesn't send session traffic to this address. |
| `GCE_METADATA_HOST` | `169.254.169.254` | On Google Cloud, the metadata server's IP address, with an optional port. Put an IPv6 address in brackets. A host name is refused, and the proxy doesn't send session traffic to this address. |

The listener needs TLS unless it's on a loopback IP address. The proxy doesn't start with the defaults alone, because `:8080` listens on every interface and no TLS setting has a default that covers it.

Set up TLS in only one of these ways:

* **TLS at the listener**: set both the `SELF_HOSTED_AGENT_PROXY_TLS_CERT_FILE` and `SELF_HOSTED_AGENT_PROXY_TLS_KEY_FILE` environment variables.
* **TLS in front of the proxy**: behind a [TLS terminator](#tls-terminators-in-front-of-a-self-hosted-agent-proxy), set the `SELF_HOSTED_AGENT_PROXY_TLS_TERMINATED_IN_FRONT` environment variable to `true`.
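The TLS rules above can be sketched as a check that you run before starting the proxy. `tls_mode` and the words it prints are hypothetical, not part of the proxy. The sketch assumes that a certificate without a key (or the reverse) is invalid, and it recognizes only `127.x.x.x` and `[::1]` as loopback.

```shell
# Hypothetical pre-start check that prints which TLS setup the variables describe.
tls_mode() {
  addr=${SELF_HOSTED_AGENT_PROXY_LISTEN_ADDR:-:8080}
  cert=${SELF_HOSTED_AGENT_PROXY_TLS_CERT_FILE:-}
  key=${SELF_HOSTED_AGENT_PROXY_TLS_KEY_FILE:-}
  front=${SELF_HOSTED_AGENT_PROXY_TLS_TERMINATED_IN_FRONT:-false}

  if [ "$front" = true ]; then
    # Behind a terminator, the proxy must have no certificate or key.
    if [ -n "$cert$key" ]; then echo invalid; return 1; fi
    echo in-front
  elif [ -n "$cert" ] && [ -n "$key" ]; then
    echo listener
  elif [ -z "$cert$key" ]; then
    # Without TLS, only a loopback IP address is acceptable.
    case $addr in
      127.[0-9]*.[0-9]*.[0-9]*:* | "[::1]:"*) echo loopback ;;
      *) echo invalid; return 1 ;;
    esac
  else
    # Assumption: a certificate without its key, or the reverse, is invalid.
    echo invalid
    return 1
  fi
}
```

With none of these variables set, `tls_mode` prints `invalid`, which matches the default `:8080` case.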

Set up the log file, identity headers, and connection limit with these points in mind:

* **The log file**: the proxy doesn't rotate or cap the file that `SELF_HOSTED_AGENT_PROXY_LOG_FILE` names, so rotate it with a tool such as logrotate, using `copytruncate`.
* **Identity headers**: if a sign-in proxy or load balancer in front of the proxy adds headers that identify a user, such as `X-Forwarded-User`, list them in `SELF_HOSTED_AGENT_PROXY_STRIP_HEADERS`.
* **Connections**: the proxy serves at most 1024 connections at once. With `GOMEMLIMIT` set, it serves at most one connection for each 4 MiB of the limit.
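As a minimal sketch of the log file and connection points, the following functions print a logrotate rule and estimate the connection limit. Both function names, the rotation schedule, and the log path are hypothetical. The estimate assumes the 1024 cap still applies when `GOMEMLIMIT` is set.

```shell
# Hypothetical helper: print a logrotate rule for the log file given as $1.
# The daily schedule and the 7 kept files are example values.
print_logrotate_rule() {
  cat <<EOF
$1 {
    daily
    rotate 7
    compress
    missingok
    copytruncate
}
EOF
}

# Hypothetical helper: estimate the connection limit from GOMEMLIMIT in MiB.
# Assumption: the result is the lower of 1024 and one connection per 4 MiB.
max_connections() {
  by_memory=$(( $1 / 4 ))
  if [ "$by_memory" -lt 1024 ]; then echo "$by_memory"; else echo 1024; fi
}

print_logrotate_rule /var/log/agent-proxy.log  # hypothetical path
max_connections 2048                           # GOMEMLIMIT=2GiB, prints 512
```

`copytruncate` copies the log and then empties the original in place, so the proxy can keep appending to the file it already has open.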

### Allow API keys from other organizations through the Agent Proxy

When a program in a session calls the Claude API with another organization's key, the call can fail with a 403. Your Claude Console API keys count as another organization's, because sessions run in your claude.ai organization. The claude.ai setting that [allows API keys from other organizations](/docs/en/cloud-environments#allow-keys-from-other-organizations) doesn't apply to sessions behind the proxy.

To allow an organization, add its full ID (UUID) to the `SELF_HOSTED_AGENT_PROXY_EXTRA_ALLOWED_ORG_IDS` [environment variable](#run-the-agent-proxy-as-a-service) on every copy of the proxy, then restart the proxy. A Console organization's ID is at [platform.claude.com/settings/organization](https://platform.claude.com/settings/organization).

> [!WARNING]
>
> List only organizations you control, because every session behind the proxy can send data to a listed organization.

[Some calls](/docs/en/self-hosted-agent-proxy-troubleshooting#claude-api-errors-for-programs-in-a-session) with a listed organization's key can still fail. If a program needs them, run it outside the session.
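One way to avoid a truncated ID is to check each value before you build the setting. This sketch assumes a systemd service. `org_ids_line` is a hypothetical helper, and the IDs in the example are placeholders.

```shell
# Hypothetical helper: check that each argument is a full UUID, then print
# one Environment= line with the IDs separated by commas.
org_ids_line() {
  uuid='^[0-9a-fA-F]{8}(-[0-9a-fA-F]{4}){3}-[0-9a-fA-F]{12}$'
  joined=
  for id in "$@"; do
    if ! printf '%s\n' "$id" | grep -Eq "$uuid"; then
      echo "not a full UUID: $id" >&2
      return 1
    fi
    # Add a comma only when the list already has an entry.
    joined=${joined:+$joined,}$id
  done
  echo "Environment=SELF_HOSTED_AGENT_PROXY_EXTRA_ALLOWED_ORG_IDS=$joined"
}

# Placeholder IDs, not real organizations.
org_ids_line 00000000-0000-0000-0000-000000000001 00000000-0000-0000-0000-000000000002
```

Pass every ID you want to allow each time, because the printed line sets the variable's whole value.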

### Exit statuses when the Agent Proxy fails to start

When the Agent Proxy fails to start, `claude self-hosted-agent-proxy run` exits with one of these statuses:

* **2**: a missing or invalid setting, or a log file or hooks folder the proxy can't use. The message, such as `invalid setting: SELF_HOSTED_AGENT_PROXY_CA_FILE: required`, names the variable but not its value.
* **78**: a refusal that no restart fixes, such as a missing Agent Proxy key or a mistyped `run` command. When `run` has to download the proxy, it also exits 78 for an expired or mistyped key, or for a version that's no longer supported. When the proxy is already downloaded, a refused key shows as [`/readyz` answering 503](/docs/en/self-hosted-agent-proxy-troubleshooting#errors-from-the-agent-proxy).
* **1**: any other failure, such as a failed download or a CA file the proxy can't load.
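A wrapper script could turn these statuses into a next step for an operator. This is a sketch: `startup_hint` and its messages are hypothetical, and it covers only the three statuses listed above.

```shell
# Hypothetical helper: print a next step for the exit status given as $1.
startup_hint() {
  case $1 in
    2) echo "fix the setting, log file, or hooks folder named in the message" ;;
    78) echo "do not retry: check the key, the command, and the version" ;;
    1) echo "read the log, for example for a failed download or a bad CA file" ;;
    *) echo "not a documented startup failure status: $1" ;;
  esac
}
```

For example, run `claude self-hosted-agent-proxy run; startup_hint $?`.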

## Files a self-hosted Agent Proxy reads

The Agent Proxy reads the files that its settings name and the `file:` paths in its [secrets file](/docs/en/self-hosted-agent-proxy-credentials#secrets-file-entries), so its account must be able to read all of them:

* **Agent Proxy key**: store it in a file only the proxy's account can read. To change it, see [Replace the Agent Proxy key](/docs/en/self-hosted-agent-proxy-troubleshooting#replace-the-agent-proxy-key).
* **Interception CA**: one PEM file with a CA certificate and its unencrypted RSA private key of at least 2048 bits. The certificate must be a CA (`basicConstraints=critical,CA:TRUE`), allow certificate signing, and carry a subject key identifier. The proxy uses this CA to sign a certificate for each host a session reaches, so sessions must trust this CA's certificate. They don't need its key.
* **Listener certificate and key**: PEM files. The certificate is signed by the serving CA, allows `serverAuth`, and lists each address that runners connect to in its subject alternative names, as a `DNS:` or `IP:` entry. The serving CA's certificate is a CA (`basicConstraints=critical,CA:TRUE`) that allows certificate signing. You don't need these files when the listener is on a loopback IP address or behind a [TLS terminator](#tls-terminators-in-front-of-a-self-hosted-agent-proxy).
* **Secrets file**: optional. See [Secret references](/docs/en/self-hosted-agent-proxy-credentials#secret-references).
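The certificate requirements above can be sketched with OpenSSL. `make_proxy_certs`, the subject names, the lifetimes, and the file names `certs.cnf`, `tls.csr`, `interception-ca.key`, and `serving-ca.key` are hypothetical.

```shell
# Hypothetical helper. Arguments: output folder, listener DNS name, listener IP.
make_proxy_certs() (
  set -e
  umask 077  # new files, including the keys, are readable only by this account
  cd "$1"

  # A private config file keeps the system defaults from adding extensions.
  cat > certs.cnf <<EOF
[req]
distinguished_name = dn
[dn]
[ca_ext]
basicConstraints = critical,CA:TRUE
keyUsage = critical,keyCertSign,cRLSign
subjectKeyIdentifier = hash
[server_ext]
basicConstraints = critical,CA:FALSE
keyUsage = critical,digitalSignature,keyEncipherment
extendedKeyUsage = serverAuth
authorityKeyIdentifier = keyid
subjectAltName = DNS:$2,IP:$3
EOF

  # Two self-signed CAs with unencrypted 2048-bit RSA keys (example lifetime).
  for ca in interception-ca serving-ca; do
    openssl req -x509 -newkey rsa:2048 -nodes -days 365 \
      -config certs.cnf -extensions ca_ext -subj "/CN=$ca" \
      -keyout "$ca.key" -out "$ca.crt"
  done

  # The proxy reads the interception certificate and key from one PEM file.
  cat interception-ca.key interception-ca.crt > interception-ca.pem

  # The listener certificate, signed by the serving CA.
  openssl req -new -newkey rsa:2048 -nodes -config certs.cnf \
    -subj "/CN=$2" -keyout tls.key -out tls.csr
  openssl x509 -req -in tls.csr -days 90 \
    -CA serving-ca.crt -CAkey serving-ca.key -CAcreateserial \
    -extfile certs.cnf -extensions server_ext -out tls.crt
)
```

For example, `make_proxy_certs ./certs proxy.internal.example 10.20.1.5` writes into an existing `./certs` folder, using a placeholder name and address. `openssl verify -CAfile certs/serving-ca.crt certs/tls.crt` then checks the chain.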

When Claude Code downloads the proxy, it prints the license and beta notices. If the proxy runs as a service, the notices go to the log. After the first download, `LICENSE.txt` and `THIRD_PARTY_NOTICES.txt` are beside the downloaded proxy in `claude-agent-proxy/versions/<version>/`. That folder is under the proxy account's `$XDG_DATA_HOME`, which is `~/.local/share` by default.
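To find those files without knowing the version, a sketch like the following lists them for every downloaded version. `list_notices` is a hypothetical helper, and it assumes you run it as the proxy's account with the same environment as the service.

```shell
# Hypothetical helper: print the path of each notice file that exists.
list_notices() {
  base=${XDG_DATA_HOME:-$HOME/.local/share}/claude-agent-proxy/versions
  for file in "$base"/*/LICENSE.txt "$base"/*/THIRD_PARTY_NOTICES.txt; do
    # An unmatched pattern stays literal, so skip paths that aren't files.
    if [ -f "$file" ]; then echo "$file"; fi
  done
}
```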

### Certificates the Agent Proxy trusts

The proxy verifies the Anthropic API and the hosts that your sessions call against the machine's trusted certificates, and also honors `SSL_CERT_FILE` and `SSL_CERT_DIR`. To trust a host with a private CA, add that CA's certificate to the trust store of the proxy's machine, then [restart the proxy](/docs/en/self-hosted-agent-proxy-deploy#outages-for-runners-that-register-through-the-agent-proxy). A minimal container image must include CA certificates. For a pod, add the private CA to the image's trust store.
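On a VM, the steps might look like the following. This sketch assumes Debian or Ubuntu with the `ca-certificates` package, and a systemd service named `agent-proxy`. Other distributions use a different folder and command. `trust_private_ca` is a hypothetical helper.

```shell
# Hypothetical helper. Arguments: PEM certificate path, short name for the CA.
# Assumption: Debian or Ubuntu, where the installed file must end in .crt.
trust_private_ca() {
  sudo install -m 0644 "$1" "/usr/local/share/ca-certificates/$2.crt" &&
    sudo update-ca-certificates &&
    sudo systemctl restart agent-proxy
}
```

Chaining the commands with `&&` skips the restart when the trust store update fails.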

## Run the Agent Proxy as a service

To change an Agent Proxy setting, edit its environment variable, then restart the proxy. If the proxy stays down [longer than a runner's lease](/docs/en/self-hosted-agent-proxy-deploy#outages-for-runners-that-register-through-the-agent-proxy), the runner can exit and interrupt its sessions.

How you edit the variable depends on where the proxy runs:

* **On a VM**: run `sudo systemctl edit agent-proxy`, set the variable's whole value in an `Environment=` line under a `[Service]` line, and restart the proxy. That line overrides the same variable in the service file. If an `EnvironmentFile=` file sets the variable, edit it there, because that file overrides every `Environment=` line.
  * **Edits to the service file itself**: run `sudo systemctl daemon-reload` before the restart.
* **In Kubernetes**: edit the pod spec's `env` field, roll out the changed pod spec, and [wait for the rollout](/docs/en/self-hosted-agent-proxy-deploy#wait-for-an-agent-proxy-rollout-to-finish).

If a [corporate egress proxy](#plan-the-agent-proxy%E2%80%99s-network) URL contains a password, put it in an `EnvironmentFile=` that only root can read, or read it from a Secret with `secretKeyRef`.
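For a VM, the following sketch shows both cases: a plain setting in an `Environment=` line, and an egress proxy URL in a root-only file. The function names and the path `/etc/agent-proxy/egress.env` are hypothetical, and the log level is only an example setting.

```shell
# Hypothetical helper: print lines to paste into `sudo systemctl edit agent-proxy`.
print_override() {
  cat <<'EOF'
[Service]
Environment=SELF_HOSTED_AGENT_PROXY_LOG_LEVEL=debug
EnvironmentFile=/etc/agent-proxy/egress.env
EOF
}

# Hypothetical helper: read a URL from standard input and write it to the
# file given as $1. Run it as root so that only root can read the file.
write_egress_env() (
  umask 077
  IFS= read -r url
  rm -f "$1"  # umask applies only to newly created files
  printf 'HTTPS_PROXY=%s\n' "$url" > "$1"
)
```

Reading the URL from standard input keeps the password out of the command line and the shell history. systemd reads an `EnvironmentFile=` itself for a system service, so the proxy's account doesn't need access to that file.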

Keep the restart, stop, and out-of-memory lines in the [example unit](/docs/en/self-hosted-agent-proxy-setup#write-the-agent-proxy-service). Add lines with `sudo systemctl edit agent-proxy` when you need a request hook or a port below 1024:

* **A request hook**: add `Environment=SELF_HOSTED_AGENT_PROXY_HOOKS_DIR=/etc/agent-proxy/hooks`, and raise `TimeoutStopSec` to the request hook's timeout plus 15 seconds when that total is more than 30 seconds.
* **A port below 1024**: add `AmbientCapabilities=CAP_NET_BIND_SERVICE`. The proxy doesn't need root.
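The request hook lines can be sketched as a function of the hook's timeout. `print_hook_override` is a hypothetical helper, and setting `SELF_HOSTED_AGENT_PROXY_HOOK_TIMEOUT_SEC` in the same place is a choice made for this example.

```shell
# Hypothetical helper: print override lines for a hook timeout of $1 seconds.
print_hook_override() {
  stop=$(( $1 + 15 ))
  echo '[Service]'
  echo 'Environment=SELF_HOSTED_AGENT_PROXY_HOOKS_DIR=/etc/agent-proxy/hooks'
  echo "Environment=SELF_HOSTED_AGENT_PROXY_HOOK_TIMEOUT_SEC=$1"
  # Raise the stop timeout only when the total is more than 30 seconds.
  if [ "$stop" -gt 30 ]; then echo "TimeoutStopSec=$stop"; fi
}

print_hook_override 30  # the last line is TimeoutStopSec=45
```

The default hook timeout of 30 seconds already needs the higher value. A timeout of 15 seconds or less prints no `TimeoutStopSec` line.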

### TLS terminators in front of a self-hosted Agent Proxy

If you set `SELF_HOSTED_AGENT_PROXY_TLS_TERMINATED_IN_FRONT=true`, the credentials of runners and sessions, including the secret a runner starts with, cross the hop from the terminator to the listener in plain HTTP. Keep that hop on loopback, or on a private network that only the terminator can reach.

Behind a terminator, change the proxy's settings and the certificates you use:

* **Proxy settings**: the proxy has no certificate or key of its own. Leave `SELF_HOSTED_AGENT_PROXY_TLS_CERT_FILE` and `SELF_HOSTED_AGENT_PROXY_TLS_KEY_FILE` out of its unit or pod spec, or the proxy refuses to start.
* **Certificates**: wherever a step checks or installs `tls.crt` or `serving-ca.crt`, use the terminator's certificate and the CA that signs it. The certificate still names the host that runners use, and the interception CA is unchanged. If the terminator's CA is public, runners need nothing extra in their system CA bundle for it.
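As a minimal sketch, assuming the terminator runs on the proxy's machine and its certificate is signed directly by the CA you check against, the settings and a certificate check could look like this. Both function names are hypothetical.

```shell
# Hypothetical helper: print settings that keep the plain HTTP hop on loopback.
# The TLS certificate and key variables are left out on purpose.
print_terminator_override() {
  cat <<'EOF'
[Service]
Environment=SELF_HOSTED_AGENT_PROXY_LISTEN_ADDR=127.0.0.1:8080
Environment=SELF_HOSTED_AGENT_PROXY_TLS_TERMINATED_IN_FRONT=true
EOF
}

# Hypothetical helper. Arguments: CA file, terminator certificate, host name.
# Checks the signature and that the certificate names the host runners use.
# Assumption: there is no intermediate CA between the two files.
check_terminator_cert() {
  openssl verify -CAfile "$1" -verify_hostname "$3" "$2"
}
```

These lines only add settings. If the service file still sets the certificate or key variable, remove those lines from it.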

## Ports, health checks, and network

A self-hosted Agent Proxy has two listeners:

* **Listener** (`SELF_HOSTED_AGENT_PROXY_LISTEN_ADDR`): runners and sessions connect here as they would to any HTTPS proxy.
* **Health listener** (`SELF_HOSTED_AGENT_PROXY_HEALTH_ADDR`): serves plain HTTP. Keep it on `127.0.0.1`, or make it reachable only from your monitoring, probes, and load balancer health checks. `GET /healthz` answers 200 while the process runs, and `GET /readyz` answers 200 once Anthropic has accepted a heartbeat.

If you run several copies of the proxy behind a load balancer, have the load balancer remove a copy from rotation when its `/readyz` answers 503. If you run one copy, keep it in rotation, because it keeps accepting connections until shutdown.
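A monitoring script could combine the two endpoints as in this sketch. It assumes `curl` is installed and the health listener is reachable at `127.0.0.1:8081`. `health_status`, the words it prints, and the 5-second timeout are hypothetical.

```shell
# Hypothetical helper: summarize /healthz and /readyz in one word.
# Assumption: the health listener answers at 127.0.0.1:8081 unless $1 is given.
health_status() {
  base=${1:-http://127.0.0.1:8081}
  # curl prints 000 as the status code when it can't connect.
  live=$(curl -s --noproxy '*' -m 5 -o /dev/null -w '%{http_code}' "$base/healthz" || true)
  ready=$(curl -s --noproxy '*' -m 5 -o /dev/null -w '%{http_code}' "$base/readyz" || true)
  case "$live/$ready" in
    200/200) echo ready ;;
    200/503) echo running-not-ready ;;
    *) echo "unhealthy ($live/$ready)" ;;
  esac
}
```

`--noproxy '*'` makes `curl` ignore any proxy variables in the environment, so the check goes straight to the health listener.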

On `SIGTERM`, `SIGINT`, or `SIGHUP`, the proxy gives requests in flight up to 15 seconds to finish, and exits within about 25 seconds. With a request hook installed, it instead waits up to the hook's timeout plus 5 seconds, when that is longer than 15 seconds.
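The wait for in-flight requests works out to the larger of two numbers, as this sketch shows. `drain_seconds` is a hypothetical helper. It covers only that wait, not the total time until the process exits.

```shell
# Hypothetical helper: print the longest wait for in-flight requests.
# Pass the hook timeout in seconds, or nothing when no hook is installed.
drain_seconds() {
  drain=15
  if [ -n "${1:-}" ] && [ $(( $1 + 5 )) -gt "$drain" ]; then
    drain=$(( $1 + 5 ))
  fi
  echo "$drain"
}

drain_seconds     # no hook, prints 15
drain_seconds 30  # default hook timeout, prints 35
```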

### Plan the Agent Proxy's network

Set the rules in [Network access for each machine](/docs/en/self-hosted-agent-proxy-setup#network-access-for-each-machine), with these points in mind:

* **Inbound**: allow the listener, or the TLS terminator in front of it, only from your [runners](/docs/en/self-hosted-environments#key-concepts), and block all other clients.
* **Outbound**: leave it open, and let your [Claude Tag bundles](https://claude.com/docs/claude-tag/concepts/glossary#bundle) decide which hosts sessions reach beyond [Anthropic hosts allowed by default](#anthropic-hosts-allowed-by-default).
* **Ranges sessions don't need**: the proxy [connects to private address ranges](#cloud-services-and-refused-address-ranges), so block new connections to ranges such as a cluster's control plane, admin and production networks, and your runners' network. If your cloud or platform's metadata address isn't link-local, block it too, unless the proxy's cloud identity needs it. Keep the proxy's outbound paths and its cloud credentials endpoint reachable. In your bundles, also [check broad domains](/docs/en/self-hosted-agent-proxy-setup#hosts-that-sessions-reach-through-the-agent-proxy).
* **A corporate egress proxy**: give the proxy's machine a direct route to the hosts that your sessions call and to the Anthropic API. The proxy connects directly and ignores `HTTPS_PROXY` and `NO_PROXY` when it makes OAuth 2.0 token requests or forwards traffic, including Anthropic API calls from runners and sessions. Token requests with a Google Cloud service account key from a [secret reference](/docs/en/self-hosted-agent-proxy-credentials#secret-references) also connect directly.

  The proxy's own HTTPS calls to the Anthropic API, to AWS, and to Google Cloud for its [cloud identity](/docs/en/self-hosted-agent-proxy-credentials#google-cloud-identity-for-the-agent-proxy) and Secret Manager follow `HTTPS_PROXY` and `NO_PROXY`. [GitHub traffic that the proxy relays](/docs/en/self-hosted-agent-proxy-data#github-traffic-the-proxy-relays) follows them too.
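The inbound rule and the blocked ranges could be expressed on a Linux VM with nftables, as in this sketch. It assumes TLS at the listener on port 8080, IPv4 runners, and a health listener on loopback. The function name, table name, and address ranges are hypothetical, and a cloud firewall or network policy can do the same job.

```shell
# Hypothetical helper. Arguments: the runners' range, then a range that
# sessions don't need. Prints an nftables ruleset without loading it.
print_nft_rules() {
  cat <<EOF
table inet agent_proxy {
  chain input {
    type filter hook input priority 0; policy accept;
    # Only runners can reach the listener (assumed to be on port 8080).
    tcp dport 8080 ip saddr $1 accept
    tcp dport 8080 drop
  }
  chain output {
    type filter hook output priority 0; policy accept;
    # Block new connections only, so replies to runners still go out.
    ip daddr { $1, $2 } ct state new drop
  }
}
EOF
}

# Placeholder ranges for the runners and an admin network.
print_nft_rules 10.20.0.0/24 10.30.0.0/24
```

Save the output to a file and check its syntax with `sudo nft -c -f <file>` before you load it.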

## Cloud services and refused address ranges

If the proxy uses its cloud identity, a secret manager, OAuth 2.0 client credentials, or JWT bearer credentials, also allow outbound access to the services it calls for them. These include AWS STS and Secrets Manager, Google Cloud's token hosts and `secretmanager.googleapis.com`, and each OAuth credential's token URL. For a Google Cloud service account key from a [secret reference](/docs/en/self-hosted-agent-proxy-credentials#secret-references), allow `oauth2.googleapis.com`.

The proxy refuses to send session requests to loopback addresses on its machine, to link-local and known cloud metadata addresses, and to other special-purpose ranges. These include `198.18.0.0/15` and the IPv6 ranges that embed an IPv4 address: NAT64, 6to4, and Teredo. It does connect to private address ranges, so sessions can call hosts inside your network.
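To see whether an internal IPv4 address falls in a refused range, a sketch like the following compares network prefixes. The function names are hypothetical. The list is partial: it holds only the standard IPv4 loopback and link-local ranges and `198.18.0.0/15`, so the proxy can still refuse an address that passes this check.

```shell
# Hypothetical helper: convert a dotted IPv4 address to an integer.
ip_to_int() {
  IFS=. read -r a b c d <<EOF
$1
EOF
  echo $(( a * 16777216 + b * 65536 + c * 256 + d ))
}

# Hypothetical helper: succeed when address $1 is inside CIDR range $2.
in_cidr() {
  host_bits=$(( 32 - ${2#*/} ))
  address=$(ip_to_int "$1")
  network=$(ip_to_int "${2%/*}")
  # Drop the host bits and compare the network prefixes that remain.
  [ $(( address >> host_bits )) -eq $(( network >> host_bits )) ]
}

# Hypothetical helper: succeed when $1 is in a range on this partial list.
refused_ipv4() {
  for range in 127.0.0.0/8 169.254.0.0/16 198.18.0.0/15; do
    if in_cidr "$1" "$range"; then return 0; fi
  done
  return 1
}
```

For example, `refused_ipv4 198.19.0.1` succeeds because the `/15` spans `198.18.0.0` through `198.19.255.255`, while `refused_ipv4 10.0.0.5` fails because private ranges aren't refused.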

## Anthropic hosts allowed by default

By default, a session behind a self-hosted Agent Proxy can reach some Anthropic hosts even when no [Claude Tag bundle](https://claude.com/docs/claude-tag/concepts/glossary#bundle) allows them, depending on your organization and the kind of session. The proxy forwards requests to these hosts without adding a credential.

The default includes these hosts:

* **`*.frame.claudeusercontent.com`**: the [Artifact](/docs/en/artifacts) host, which also serves pages that people outside your organization publish
* **`code.claude.com`**: the Claude Code documentation
* **`claude.com/docs`, `claude.com/blog`, and `claude.com/resources/articles`**: `GET` and `HEAD` requests over HTTPS

By default, requests to the Artifact host and `code.claude.com` aren't limited to `GET` and `HEAD` and can carry a body. If you limit a listed host's methods or paths with a [domain entry](https://claude.com/docs/claude-tag/admins/add-connections#add-a-domain) in a bundle, sessions that the bundle applies to get only the access your bundles allow for that host.

You can block requests to hosts allowed by default in the following ways:

* **Block a host in a bundle**: add the host to a bundle as a blocked domain. The block overrides the default in sessions that the bundle applies to. If another bundle allows the same host, check [which entry takes precedence](https://claude.com/docs/claude-tag/admins/attach-to-scope#allowed-and-blocked-domains). If you block `claude.com` with no path pattern, you block every path on it.

  Sessions outside Slack that use a person's own claude.ai account, such as claude.ai/code sessions or [cloud scheduled tasks](/docs/en/routines), get the block when the bundle's [**Everywhere** switch](/docs/en/self-hosted-agent-proxy#which-sessions-get-bundle-credentials) is on.

* **Use a request hook**: to block these hosts in sessions with or without a bundle, write a [request hook](/docs/en/self-hosted-agent-proxy-hooks#request-hooks) and check [how it matches hosts](/docs/en/self-hosted-agent-proxy-hooks#methods-hosts-and-paths-a-hook-matches).

Blocking the Artifact host doesn't turn off the Artifact tool. To turn off the tool, set the [`CLAUDE_CODE_DISABLE_ARTIFACT`](/docs/en/self-hosted-environments-reference#environment-variable-only-settings) environment variable to `1` on the runner.

## Block a host for WebFetch and shell commands

To keep sessions from reaching a host, keep runners under the [runner egress rule](/docs/en/self-hosted-agent-proxy-setup#apply-the-runner-egress-rule) and block the host at the proxy. Use a [request hook](/docs/en/self-hosted-agent-proxy-hooks#request-hooks), or make sure no bundle or [directly added connector or domain](/docs/en/self-hosted-agent-proxy#which-sessions-get-bundle-credentials) allows the host, including through a wildcard. Sessions reach some hosts without a bundle, such as [Anthropic hosts allowed by default](#anthropic-hosts-allowed-by-default). For GitHub, check the [limits of blocking its hosts](/docs/en/self-hosted-agent-proxy-deploy#limits-of-blocking-github-hosts-at-the-agent-proxy).

If you list a host only in `deniedDomains` in Claude Code's [sandbox settings](/docs/en/settings-reference#sandbox-network), Claude's [WebFetch tool](/docs/en/tools-reference#webfetch-tool-behavior) can still reach it when the proxy allows it. The sandbox lists apply to sandboxed shell commands. The proxy adds a host's credential to WebFetch requests too. To turn WebFetch off, add `WebFetch` to `permissions.deny` in the [managed settings that reach your sessions](/docs/en/managed-settings#where-and-when-a-policy-applies).
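A minimal sketch of that setting follows, assuming your managed settings are JSON with no other `permissions` entries yet. `print_webfetch_deny` is a hypothetical helper that only prints the fragment.

```shell
# Hypothetical helper: print a settings fragment that turns WebFetch off.
# Assumption: there are no existing permissions entries to preserve.
print_webfetch_deny() {
  cat <<'EOF'
{
  "permissions": {
    "deny": ["WebFetch"]
  }
}
EOF
}
```

If your managed settings already have a `deny` list, add `WebFetch` to it instead of replacing the list.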

## Next steps

* [Set up the self-hosted Agent Proxy](/docs/en/self-hosted-agent-proxy-setup): prerequisites, the setup steps, and pointing runners at the proxy
* [Self-hosted Agent Proxy](/docs/en/self-hosted-agent-proxy): how requests flow through the proxy, where credentials come from, and its main limits
* [What the self-hosted Agent Proxy sends to Anthropic](/docs/en/self-hosted-agent-proxy-data): data flow, request checks, API calls, and GitHub traffic
* [Deploy self-hosted environments to production](/docs/en/self-hosted-environments-deploy): hardening, egress, and git for the runner fleet