# Set up the self-hosted Agent Proxy
Source: https://code.claude.com/docs/en/self-hosted-agent-proxy-setup

Set up a [self-hosted Agent Proxy](/docs/en/self-hosted-agent-proxy) on a Linux VM, place its key, and point your self-hosted runners at it. The proxy is in public beta. Check [its limits](/docs/en/self-hosted-agent-proxy#limits-of-the-self-hosted-agent-proxy) before you set it up.

> [!NOTE]
>
> These cases are covered on other pages:
>
> * **A proxy in Kubernetes**: see [Run the Agent Proxy in a Kubernetes pod](/docs/en/self-hosted-agent-proxy-deploy#run-the-agent-proxy-in-a-kubernetes-pod)
> * **Settings and add-ons**: see the [Agent Proxy reference](/docs/en/self-hosted-agent-proxy-reference), [Credentials](/docs/en/self-hosted-agent-proxy-credentials), and [Hooks and redaction](/docs/en/self-hosted-agent-proxy-hooks)
> * **A proxy that's already running**: see [Update the Agent Proxy or replace its key](/docs/en/self-hosted-agent-proxy-troubleshooting#update-the-agent-proxy-or-replace-its-key)

Check [Before you start](#before-you-start), then work through setup in this order:

1. [Update all your environment's runners](#issue-and-place-the-agent-proxy-key) before you issue its first Agent Proxy key.
2. [Set up the proxy](#set-up-the-self-hosted-agent-proxy) on its own VM.
3. [Point runners at it](#point-runners-at-the-agent-proxy), and replace them under the [runner egress rule](#apply-the-runner-egress-rule).
4. [Check that runners use it](#check-that-runners-use-the-agent-proxy).

## What a finished setup looks like

When setup is done, each part is in this state:

| Part | Finished state |
| :- | :- |
| [Proxy](#set-up-the-self-hosted-agent-proxy) | Runs alone on its own VM or [pod](/docs/en/self-hosted-agent-proxy-deploy#run-the-agent-proxy-in-a-kubernetes-pod), as a non-root account, and passes [`doctor`](/docs/en/self-hosted-agent-proxy-troubleshooting#health-checks-for-the-agent-proxy), apart from its update-host line in a pod. Identities that sessions can use have none of the rights ruled out in [Protect the Agent Proxy VM and its disk](#protect-the-agent-proxy-vm-and-its-disk). |
| [Proxy network](#network-access-for-each-machine) | Takes connections on its listener only from your runners' network or a [TLS terminator](/docs/en/self-hosted-agent-proxy-reference#tls-terminators-in-front-of-a-self-hosted-agent-proxy) in front of it. Reaches the Anthropic API and the hosts that your sessions call, but not the [internal ranges you block](/docs/en/self-hosted-agent-proxy-reference#plan-the-agent-proxy%E2%80%99s-network). |
| [Key and CAs](#set-up-the-self-hosted-agent-proxy) | The Agent Proxy key is only where the proxy reads it, and only the proxy uses the certificate authorities (CAs) you created for it |
| [Claude Tag bundles](#hosts-that-sessions-reach-through-the-agent-proxy) | Apply to your runners' sessions and allow the hosts they need, with a credential where a host needs a sign-in |
| [Runners](#runner-requirements-behind-the-agent-proxy) | Have the proxy's address, [trust its CAs](#trust-the-cas-of-a-self-hosted-agent-proxy), run as a non-root user, and reach only what the [egress rule](#apply-the-runner-egress-rule) allows. Their cloud identity and Kubernetes service account have none of the rights ruled out in [Protect the Agent Proxy VM and its disk](#protect-the-agent-proxy-vm-and-its-disk). |
| [Sessions](#check-that-runners-use-the-agent-proxy) | Reach allowed hosts through the proxy, and don't start while the proxy is stopped, unless the runner sets `SELF_HOSTED_RUNNER_SKIP_AGENT_PROXY_CHECK=1` |

> [!TIP]
>
> The [Claude Code CLI](/docs/en/quickstart) can read these pages and help you through the steps. Enter the Agent Proxy key and any passwords yourself, in your own terminal, and review each change before it runs. Your [permission mode](/docs/en/permission-modes) decides which commands run without asking.

## Before you start

Check that you have what setup needs, and open the network paths each machine uses.

### What setup needs

Have these ready before you set up the proxy:

* Permission to manage your whole organization, to issue the [Agent Proxy key](/docs/en/self-hosted-agent-proxy-data#secrets-and-data-in-each-part-of-a-proxy-setup) at [**Organization settings > Cloud environments**](https://claude.ai/admin-settings/cloud-environments)
* A [self-hosted environment](/docs/en/self-hosted-environments-quickstart). For a new one, start its runners after the proxy. If your environment already has running runners, plan to replace them twice: [before you issue the first key](#issue-and-place-the-agent-proxy-key), and when you [switch runners to the egress rule](#switch-runners-to-the-egress-rule). Each replacement interrupts their sessions, which can [lose unpushed work](/docs/en/self-hosted-environments-deploy#resumed-sessions-lose-unpushed-work).
* [Claude Tag](https://claude.com/docs/claude-tag/admins/setup-overview), set up and turned on so that the **Bundles** tab appears, and an Owner or a [Claude Tag admin](https://claude.com/docs/claude-tag/concepts/glossary#claude-tag-admin) to save bundles
* A Linux VM on an x86-64 or 64-bit Arm CPU, separate from your runners. For Kubernetes, see [the pod steps](/docs/en/self-hosted-agent-proxy-deploy#run-the-agent-proxy-in-a-kubernetes-pod).
* The values the steps use: the proxy's address and port, your runners' address range, the network you connect from, and each host, port, and private CA that sessions call.

### Network access for each machine

Set inbound and outbound rules for the proxy, its runners, and any [orchestrator](/docs/en/self-hosted-environments-configuration#on-demand-runners), on VMs or in pods.

This diagram numbers the paths to allow and marks the paths to block:

![Diagram of network rules for runners, the Agent Proxy, the orchestrator, and monitoring. Numbered arrows 1 through 6 are allowed paths, described in the table that follows. Red dashed arrows marked X are blocked: anything else to runners or the proxy, and runners to everything but the proxy, including the Anthropic API except for runners that register directly or during a proxy rollback. The proxy's outbound access is open, except internal ranges sessions don't need. SSH to VMs isn't shown.](https://mintcdn.com/claude-code/YB7cfQ3GGHWloF2k/images/self-hosted-agent-proxy-network-rules.svg?fit=max\&auto=format\&n=YB7cfQ3GGHWloF2k\&q=85\&s=e4327ae066bce9cc303f280560bb26f2)

The following table shows what to allow and block on each machine, with numbers that match the diagram's arrows:

| Machine | Direction | Allow | Block |
| :- | :- | :- | :- |
| Runner | Outbound | **1**: the proxy only, which carries the runner's Anthropic API calls. For exceptions and when to limit egress, see [the egress rule](#apply-the-runner-egress-rule). | The internet, internal hosts, DNS, and cloud metadata, for the runner's user or pod. Also the Anthropic API, except for runners that [register directly](/docs/en/self-hosted-agent-proxy-deploy#register-a-runner-directly-with-anthropic) or during a proxy rollback. |
| Runner | Inbound | **6**: the [health port](/docs/en/self-hosted-environments-reference#health-endpoint), 8080 unless you set `--health-port`, from probes and monitoring. Also port 9464 from monitoring that scrapes [session metrics](/docs/en/self-hosted-environments-reference#pass-through-session-child-metrics) at capacity 1. On a VM, SSH if you need it, only from the network you connect from. | Other inbound traffic. For pods, see [the example policy](#apply-the-runner-egress-rule). |
| Proxy | Inbound | **1**: the listener, on the port you set, 8443 in the examples, only from your runners' network or a [TLS terminator](/docs/en/self-hosted-agent-proxy-reference#tls-terminators-in-front-of-a-self-hosted-agent-proxy) in front of it. **6**: optionally, the [health listener](/docs/en/self-hosted-agent-proxy-reference#ports-health-checks-and-network) on port 8081, only from your monitoring, probes, and load balancer health checks. On a VM, SSH, only from the network you connect from. | All other inbound traffic, over IPv4 and IPv6 |
| Proxy | Outbound | Every destination you don't block. With an allowlist, keep these paths. **2**: every host and port your sessions call, including [Anthropic hosts allowed by default](/docs/en/self-hosted-agent-proxy-reference#anthropic-hosts-allowed-by-default). **3**: DNS, the machine's OS update mirrors, `claude.ai`, `downloads.claude.ai`, and any [cloud services](/docs/en/self-hosted-agent-proxy-reference#cloud-services-and-refused-address-ranges) it uses. **4**: the Anthropic API on port 443. | [Internal ranges sessions don't need](/docs/en/self-hosted-agent-proxy-reference#plan-the-agent-proxy%E2%80%99s-network) |
| [Orchestrator](/docs/en/self-hosted-environments-configuration#on-demand-runners), for on-demand runners | Outbound | **5**: the Anthropic API on port 443. Also DNS, and what your platform needs to start runners. | Other destinations, if you limit its egress |
| Orchestrator | Inbound | **6**: its health port, 8080 unless you set `--health-port`, from probes and monitoring | Other inbound traffic |

With [IP allowlisting](/docs/en/self-hosted-environments-deploy#harden-your-deployment) on, add the proxy's outbound address to the IP allowlist. To reach the proxy's health listener from monitoring or probes, set the `SELF_HOSTED_AGENT_PROXY_HEALTH_ADDR` environment variable to `:8081` in the [example unit](#write-the-agent-proxy-service).

Make sure no device between the proxy and the Anthropic API removes headers or query parameters, whether the traffic takes the direct route or passes through a corporate egress proxy.

#### Limit inbound access to the Agent Proxy VM

If your cloud has a network firewall or security groups, set the proxy's inbound rules there. Check that no [broad internal rule](/docs/en/self-hosted-agent-proxy-troubleshooting#what-often-goes-wrong-with-an-agent-proxy) opens the listener. For a pod, see [the pod's network access](/docs/en/self-hosted-agent-proxy-deploy#network-access-for-the-agent-proxy-pod).

On a VM without a network firewall or security groups, apply the same rules with a host firewall such as nftables. Also allow loopback, replies to outbound connections, and IPv6 neighbor discovery. Load the rules before the proxy starts, and make sure a reload of the firewall service keeps them. Test a new SSH connection before you close the current one.
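
As a minimal sketch, the following Bash function prints an nftables ruleset with these inbound rules. The function name, the table name `agent_proxy`, and the address ranges are assumptions for illustration. It assumes IPv4 ranges for runners and SSH, and it leaves the optional health listener closed.

```bash
# Hypothetical helper: prints an inbound ruleset for the proxy VM.
# Arguments: runner IPv4 range, SSH source IPv4 range, listener port (default 8443).
proxy_nft_rules() {
  local runner_net="$1" admin_net="$2" port="${3:-8443}"
  # The first two lines create and delete the table, so loading the file twice
  # replaces the rules instead of duplicating them.
  cat <<EOF
table inet agent_proxy
delete table inet agent_proxy
table inet agent_proxy {
  chain input {
    type filter hook input priority 0; policy drop;
    iif "lo" accept
    ct state established,related accept
    icmpv6 type { nd-neighbor-solicit, nd-neighbor-advert, nd-router-advert } accept
    ip saddr $runner_net tcp dport $port accept
    ip saddr $admin_net tcp dport 22 accept
  }
}
EOF
}

# Example with assumed ranges: write the file, check its syntax, then load it.
# proxy_nft_rules 10.0.1.0/24 203.0.113.0/24 > agent-proxy.nft
# sudo nft -c -f agent-proxy.nft && sudo nft -f agent-proxy.nft
```

The `inet` family applies the drop policy to IPv4 and IPv6. If your firewall service's main file runs `flush ruleset`, include this file from it, or a reload removes the table. A VM that uses DHCPv6 may also need a rule for UDP port 546.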

#### Allow outbound access from the Agent Proxy VM

If you use an outbound allowlist for the proxy's VM, include each of the [proxy's outbound paths](#network-access-for-each-machine). For the Anthropic API, which needs a direct route, use its [inbound addresses](https://platform.claude.com/docs/en/api/ip-addresses#inbound-ip-addresses). For `claude.ai` and `downloads.claude.ai`, which install and update the proxy's Claude Code, use a firewall that matches host names.

## Set up the self-hosted Agent Proxy

Follow these steps in order on the proxy's VM, such as over SSH, with your own platform's tools. Where a step says your own terminal, type the command yourself, outside any Claude Code session.

### Prepare the Agent Proxy VM

Run the proxy alone on its VM, away from your runners and sessions. Choose a fixed address for runners to connect to, because their [egress rule](#apply-the-runner-egress-rule) and hosts entries name it. Allow SSH only from the network you connect from. Give the VM no cloud identity, or one of its own that has only what the proxy needs, not the cloud's default account.

### Protect the Agent Proxy VM and its disk

Protect the VM, whose disk contains the proxy's keys and any stored secrets. Protect runner and [orchestrator](/docs/en/self-hosted-environments-configuration#on-demand-runners) disks too, because they can contain the [environment secret](/docs/en/self-hosted-environments#key-concepts) or other sessions' code and transcripts.

> [!WARNING]
>
> Limit the rights of identities that sessions can use, including the runners' identity, the [proxy's cloud identity](/docs/en/self-hosted-agent-proxy-credentials#cloud-identity-for-the-self-hosted-agent-proxy), and credentials in [bundles](https://claude.com/docs/claude-tag/concepts/glossary#bundle) or the [secrets file](/docs/en/self-hosted-agent-proxy-credentials#secrets-file-entries).
>
> Make sure these identities give sessions no route to the machines, disks, snapshots, VM images, or secrets of the proxy, other runners, or the orchestrator. For example, rule out these rights:
>
> * **Cloud projects or accounts that host the proxy, a runner, or the orchestrator**: creating, changing, or deleting VMs, apart from a runner deleting its own VM. Also rule out running commands on VMs, deploying code, and reading or copying disks, snapshots, or VM images.
> * **Kubernetes clusters that host any of them**: reading Secrets, exec into pods, or creating, changing, or deleting resources, in any namespace, and cluster-wide roles.
> * **Secret managers**: reading the secrets that the proxy, runners, or the orchestrator use, apart from the proxy reading its own and each runner reading [the secret it starts with](#limit-runner-privileges-secrets-and-host-access).
> * **Identities and grants**: running workloads as, assuming, impersonating, or creating credentials for the identities that the proxy's VM or the orchestrator uses. Also rule out granting anyone these rights, or any role or permission in those projects, accounts, clusters, and secret managers.
>
> Give the orchestrator an identity that sessions can't use. If a runner's start script [deletes its VM](/docs/en/self-hosted-environments-configuration#make-on-demand-runners-exit-when-idle), let each runner delete only its own VM. If your cloud can't enforce that, delete finished VMs from outside the runner.
>
> Before you let sessions use the proxy's cloud identity, keep [secret stores and other risky hosts](/docs/en/self-hosted-agent-proxy-credentials#hosts-to-keep-out-of-a-cloud-identity-entry) out of its secrets file entry. Also turn on [best-effort blocks on dangerous cloud calls](/docs/en/self-hosted-agent-proxy-credentials#block-dangerous-cloud-calls-from-the-proxy%E2%80%99s-identity) with the `SELF_HOSTED_AGENT_PROXY_BLOCK_DANGEROUS_CLOUD_CALLS` environment variable.

### Create the Agent Proxy account and install its Claude Code

Before you run a `sudo -u agent-proxy` command, check that `sudo -l` on the VM lists `use_pty`. If it doesn't, add `Defaults use_pty` with `visudo`. This setting runs the command in its own pseudo-terminal instead of directly on yours.
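
To script the check, a sketch like the following can read the `sudo -l` output. The function name is hypothetical. It assumes that entries are separated by commas or spaces, and that the last `use_pty` or `!use_pty` entry is the one in effect.

```bash
# Hypothetical helper: reads `sudo -l` output on stdin.
# Succeeds only if the last matching entry is use_pty, not !use_pty (assumed order).
sudo_uses_pty() {
  local last
  last=$(tr ', \t' '\n\n\n' | grep -x '!\{0,1\}use_pty' | tail -n 1)
  [ "$last" = use_pty ]
}

# Example:
# sudo -l | sudo_uses_pty || echo 'Add "Defaults use_pty" with visudo'
```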

To give the proxy an account and a Claude Code install of its own, follow these steps:

**1. Create the account**

Create a non-root account named `agent-proxy`, without `sudo` or a group that gives root. Give it a primary group of the same name that contains that account alone, and a home folder of mode 700.

**2. Install Claude Code for the account**

[Install Claude Code](/docs/en/setup#install-claude-code) v2.1.352 or later for that account alone, with the native installer. Use it only for the proxy.

**3. Turn off automatic updates**

Leave `CLAUDE_CODE_DISABLE_NONESSENTIAL_TRAFFIC` unset for that account, and turn off automatic updates in its `~/.claude/settings.json`:

```json
{
  "env": {
    "DISABLE_AUTOUPDATER": "1"
  }
}
```

**Example commands for the proxy's account**

Run these on a Debian or Ubuntu VM, from your own login. They use `/var/lib/agent-proxy` as the account's home folder.

1. Create the account, with its own group and no login shell:

   ```bash
   sudo useradd --system --user-group --create-home --home-dir /var/lib/agent-proxy --shell /usr/sbin/nologin agent-proxy
   ```

2. Close its home folder to other accounts:

   ```bash
   sudo chmod 700 /var/lib/agent-proxy
   ```

3. Install Claude Code as that account. The installer uses the `latest` channel by default:

   ```bash
   sudo -u agent-proxy -H bash -c 'curl -fsSL https://claude.ai/install.sh | bash'
   ```

In later commands, the account's `claude` is `/var/lib/agent-proxy/.local/bin/claude`.
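
For the automatic-update setting, one option is a small function that writes the settings file as the proxy's account. The function name is hypothetical, and the sketch assumes a new account: it stops instead of overwriting a `settings.json` that already exists.

```bash
# Hypothetical helper: writes <home>/.claude/settings.json with automatic updates off.
write_proxy_settings() {
  local dir="$1/.claude"
  if [ -e "$dir/settings.json" ]; then
    echo "$dir/settings.json exists; add the setting by hand" >&2
    return 1
  fi
  # The subshell keeps the umask change local; the new file gets mode 600.
  (
    umask 077
    mkdir -p "$dir" &&
      printf '%s\n' '{' '  "env": {' '    "DISABLE_AUTOUPDATER": "1"' '  }' '}' \
        > "$dir/settings.json"
  )
}

# Example: pass the function to a shell that runs as the proxy's account.
# sudo -u agent-proxy -H bash -c "$(declare -f write_proxy_settings); write_proxy_settings /var/lib/agent-proxy"
```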

### Make the Agent Proxy CAs and listener certificate

The proxy needs an interception certificate authority (CA) and a serving CA. Create new CAs that only the proxy uses, not your corporate root or intermediate CA.

Save the following CA script as a file. Set `PROXY_SAN` to the address that runners connect to, as `DNS:<host>` or `IP:<address>`. Then run the file as root with `bash`.

The script makes both CAs and the listener certificate, each valid for five years:

```bash title="CA script"
#!/bin/bash
set -euo pipefail
umask 077
PROXY_SAN='DNS:<proxy-host>'
DEST=/etc/agent-proxy
OWNER=agent-proxy
WORK=$(mktemp -d)
trap 'status=$?; rm -rf "$WORK"; [ "$status" = 0 ] && echo OK || echo FAIL' EXIT
# Stop if the placeholder is still set, certificates already exist, or DEST is unsafe
case $PROXY_SAN in *'<'*) echo 'Set PROXY_SAN first' >&2; exit 1 ;; esac
if [ -e "$DEST/interception-ca.pem" ] || [ -e "$DEST/tls.crt" ]; then
  echo "$DEST already holds certificates" >&2; exit 1
fi
case $DEST in /*) ;; *) echo 'Set DEST to a full path' >&2; exit 1 ;; esac
GROUP=$(id -gn "$OWNER")
[ -d "$DEST" ] || install -d -m 755 "$DEST"
if [ ! -O "$DEST" ] || [ -n "$(find "$DEST" -prune \( -perm -020 -o -perm -002 \))" ]; then
  echo "Another account owns or can write $DEST" >&2; exit 1
fi
[ -w "$DEST" ]
cd "$WORK"

# Make two self-signed CAs, then join the interception CA's key and certificate in one PEM file
printf '%s\n' '[req]' 'distinguished_name=dn' '[dn]' '[ca]' 'basicConstraints=critical,CA:TRUE' \
  'keyUsage=critical,keyCertSign,cRLSign' 'subjectKeyIdentifier=hash' > ca-conf
for ca in interception-ca serving-ca; do
  openssl req -x509 -config ca-conf -extensions ca -newkey rsa:3072 -nodes -days 1825 \
    -subj "/CN=Agent proxy $ca $(date -u +%Y%m%d%H%M%S)" -keyout "${ca}-key" -out "${ca}.crt"
done
cat interception-ca-key interception-ca.crt > interception-ca.pem

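# Sign the listener certificate with the serving CA, verify it, and check that no .crt file holds a key
openssl req -new -config ca-conf -newkey rsa:2048 -nodes -subj "/CN=agent proxy" \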
  -keyout tls.key -out tls-request
printf '%s\n' "subjectAltName=$PROXY_SAN" 'extendedKeyUsage=serverAuth' \
  'authorityKeyIdentifier=keyid' > tls-ext
openssl x509 -req -in tls-request -CA serving-ca.crt -CAkey serving-ca-key \
  -set_serial "0x$(openssl rand -hex 16)" -days 1825 -extfile tls-ext -out tls.crt
openssl verify -CAfile serving-ca.crt -purpose sslserver tls.crt
if grep -l 'PRIVATE KEY' ./*.crt; then exit 1; fi

# Install the files. The serving CA's key isn't installed, so the exit trap deletes it with WORK
install -m 644 interception-ca.crt serving-ca.crt "$DEST"
install -m 600 -o "$OWNER" -g "$GROUP" tls.key interception-ca.pem "$DEST"
install -m 644 tls.crt "$DEST"
```

The script ends with `OK` when the certificate verifies and the files are in place. `interception-ca.pem` and `tls.key` stay on the VM. No file you copy off the VM may contain `PRIVATE KEY`.
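
To follow that rule when you collect the CA certificates for your runners, a sketch like this checks both `.crt` files before it copies them. The function name and the staging folder are assumptions for illustration.

```bash
# Hypothetical helper: copies only the two public CA certificates into a staging folder.
stage_public_cas() {
  local src="$1" out="$2" name
  for name in interception-ca.crt serving-ca.crt; do
    [ -r "$src/$name" ] || { echo "Can't read $src/$name" >&2; return 1; }
    # Refuse any file that holds key material.
    if grep -q 'PRIVATE KEY' "$src/$name"; then
      echo "$src/$name contains a private key" >&2
      return 1
    fi
  done
  mkdir -p "$out" && cp "$src/interception-ca.crt" "$src/serving-ca.crt" "$out"
}

# Example, with an assumed staging folder:
# stage_public_cas /etc/agent-proxy "$HOME/proxy-cas"
```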

To renew the certificate or change its address, [replace the serving CA](/docs/en/self-hosted-agent-proxy-troubleshooting#replace-the-serving-ca-of-the-agent-proxy).

### Write the Agent Proxy service

Make sure that nothing but root and the proxy's account can change the proxy's program, settings, and [request hooks](/docs/en/self-hosted-agent-proxy-hooks#request-hooks).

Save this systemd unit as `/etc/systemd/system/agent-proxy.service`. Replace the placeholder in `ExecStart` with the full path of the proxy account's `claude`, such as `/var/lib/agent-proxy/.local/bin/claude`, and change the paths or port if yours differ.

```ini title="agent-proxy unit"
[Unit]
Description=Claude agent proxy
Wants=network-online.target
After=network-online.target

[Service]
Type=simple
User=agent-proxy
Group=agent-proxy
ExecStart=<the proxy account's claude> self-hosted-agent-proxy run
Environment=SELF_HOSTED_AGENT_PROXY_KEY_FILE=/etc/agent-proxy/agent-proxy-key
Environment=SELF_HOSTED_AGENT_PROXY_CA_FILE=/etc/agent-proxy/interception-ca.pem
Environment=SELF_HOSTED_AGENT_PROXY_TLS_CERT_FILE=/etc/agent-proxy/tls.crt
Environment=SELF_HOSTED_AGENT_PROXY_TLS_KEY_FILE=/etc/agent-proxy/tls.key
Environment=SELF_HOSTED_AGENT_PROXY_LISTEN_ADDR=:8443
Environment=SELF_HOSTED_AGENT_PROXY_HEALTH_ADDR=127.0.0.1:8081
NoNewPrivileges=yes
KillMode=mixed
OOMPolicy=continue
TimeoutStopSec=30
Restart=on-failure
RestartSec=5
RestartPreventExitStatus=78

[Install]
WantedBy=multi-user.target
```

For an egress proxy, a request hook, or a port below 1024, see [Run the Agent Proxy as a service](/docs/en/self-hosted-agent-proxy-reference#run-the-agent-proxy-as-a-service).
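
One way to check that only root and the proxy's account can change these files is to list the paths that break the rule. The function name is hypothetical, and the sketch looks only at owners and mode bits, not at ACLs or parent folders.

```bash
# Hypothetical helper: prints paths that are group- or world-writable,
# or that belong to an account other than root or the given owner.
# Symbolic links are skipped because their own mode bits don't control access.
list_unsafe_paths() {
  local owner="$1"
  shift
  find "$@" ! -type l \
    \( -perm -020 -o -perm -002 -o ! \( -user root -o -user "$owner" \) \) -print
}

# Example, in a root shell so that find can enter the account's home folder:
# list_unsafe_paths agent-proxy /var/lib/agent-proxy /etc/agent-proxy /etc/systemd/system/agent-proxy.service
```

No output means the check found nothing. Add the paths of any request hooks to the list.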

### Issue and place the Agent Proxy key

Issue the Agent Proxy key on claude.ai, and write it to a file on the proxy's VM.

> [!WARNING]
>
> Before you issue your self-hosted environment's first Agent Proxy key, update all its runners to Claude Code v2.1.352 or later, including runners that won't use the proxy. Once the environment has a key, new sessions on a runner that started with an outdated Claude Code can fail with `Required update to continue`. Running sessions can fail too.
>
> Replacing or stopping a runner interrupts its sessions, which can [lose unpushed work](/docs/en/self-hosted-environments-deploy#resumed-sessions-lose-unpushed-work). To update the runners, follow these steps:
>
> 1. [Prepare your runners for the update](/docs/en/self-hosted-environments-deploy#check-setup-before-update).
> 2. [Update Claude Code](/docs/en/self-hosted-environments-deploy#pin-the-version).
> 3. Replace each running runner, or stop it if it's an [on-demand runner](/docs/en/self-hosted-environments-configuration#on-demand-runners).
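
To confirm the version on a runner or in its image, a sketch like this compares the output of `claude --version` with the minimum. The function name is hypothetical. It assumes that the output contains a three-part version number and that `sort -V` is available.

```bash
# Hypothetical helper: reads version text on stdin.
# Succeeds if the first x.y.z number in it is at least the minimum in $1.
version_at_least() {
  local min="$1" have
  have=$(grep -oE '[0-9]+\.[0-9]+\.[0-9]+' | head -n 1)
  [ -n "$have" ] || return 1
  # In version order, the minimum sorts first unless the installed version is older.
  [ "$(printf '%s\n%s\n' "$min" "$have" | sort -V | head -n 1)" = "$min" ]
}

# Example:
# claude --version | version_at_least 2.1.352 || echo 'Update this runner first'
```

This reads the installed program, not the version a running runner started with, so it doesn't replace the step that replaces or stops each runner.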

Confirm the destination VM and the key file's path before you issue the key. You write the key from your own terminal directly into that file, which only the proxy's account can read. Keep the key only in that file:

* Type or paste it only into a prompt that reads it without echo, not on a command line or in chat.
* Don't send it with a cloud run-command service or `tee`, or type it into a `sudo` or SSH password prompt.
* Don't turn on `set -x` or any other tracing in the shell or script that reads the key.

Prepare the file and the script first, then issue the key:

**1. Create the key file**

To replace a key, skip this step, because the command empties a file that already exists.

On the VM, create an empty key file at the path that the unit names:

```bash
sudo install -m 600 -o agent-proxy -g agent-proxy /dev/null /etc/agent-proxy/agent-proxy-key
```

**2. Save the key script**

On the VM, save this script as `/usr/local/sbin/save-agent-proxy-key`, owned by root at mode 755:

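```bash
#!/bin/bash
set -eu
KEY_FILE=/etc/agent-proxy/agent-proxy-key
# Accept the key only from a terminal, and only into a key file that already exists
[ -t 0 ] || { echo 'Run this in a terminal' >&2; exit 1; }
[ -f "$KEY_FILE" ] && [ -w "$KEY_FILE" ] || { echo "Can't write $KEY_FILE" >&2; exit 1; }
# -s turns off echo, and -r keeps backslashes as typed
read -rs -p 'Agent proxy key: ' KEY
echo
[ -n "$KEY" ] || { echo 'No key entered' >&2; exit 1; }
# printf is a shell builtin, so the key doesn't appear in a process's arguments
printf '%s' "$KEY" > "$KEY_FILE"
echo Saved
```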

**3. Start the key script**

If `sudo -l` lists `log_input`, `log_ttyin`, or `LOG_INPUT`, `sudo` can record the key. In that case, sign in as root without `sudo`, and replace `sudo -u agent-proxy` with `runuser --pty -u agent-proxy --`.
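
A sketch like the following makes that choice from the `sudo -l` output and prints the command to type. The function name is hypothetical, and it assumes that entries are separated by commas, colons, or spaces.

```bash
# Hypothetical helper: reads `sudo -l` output on stdin and prints the command to use.
key_script_command() {
  local script=/usr/local/sbin/save-agent-proxy-key
  # Whole-word matching skips NOLOG_INPUT and !log_input.
  if tr ',: \t' '\n\n\n\n' | grep -qxE 'log_input|log_ttyin|LOG_INPUT'; then
    echo "runuser --pty -u agent-proxy -- bash $script"
  else
    echo "sudo -u agent-proxy bash $script"
  fi
}

# Example:
# sudo -l | key_script_command
```

If it prints the `runuser` form, run that command from a root login that doesn't go through `sudo`.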

In your own terminal on the VM, start the script as the proxy's account, and wait for `Agent proxy key:` before you issue the key:

```bash
sudo -u agent-proxy bash /usr/local/sbin/save-agent-proxy-key
```

**4. Issue the key**

Go to [**Organization settings > Cloud environments**](https://claude.ai/admin-settings/cloud-environments), open your self-hosted environment, and on its **Configuration** tab, under **Agent proxy keys**, click **Issue agent proxy key**. Give the key a label and a lifetime, and [replace it](/docs/en/self-hosted-agent-proxy-troubleshooting#replace-the-agent-proxy-key) before it expires.

**5. Enter the key**

The key appears only once. Enter it at the script's prompt right away, and skip the dialog's next steps. The script prints `Saved`. Don't print the key file.
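
To confirm the write without reading the key, you can check only the file's metadata. This sketch uses a hypothetical function name, and it can't tell whether the key itself is valid.

```bash
# Hypothetical helper: checks size, type, mode, and owner. It never opens the file.
check_key_file() {
  local file="$1" owner="$2"
  [ -s "$file" ] || { echo "$file is missing or empty" >&2; return 1; }
  if [ -z "$(find "$file" -prune -type f -perm 600 -user "$owner")" ]; then
    echo "$file must be a regular file of mode 600 owned by $owner" >&2
    return 1
  fi
}

# Example:
# check_key_file /etc/agent-proxy/agent-proxy-key agent-proxy && echo 'Key file looks right'
```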

### Download the Agent Proxy

Behind an egress proxy, first set [the egress proxy settings](/docs/en/self-hosted-agent-proxy-troubleshooting#health-checks-for-the-agent-proxy).

In your own terminal on the VM, download the proxy as the proxy's account, with the full path of its `claude` and the key file's path:

```bash
sudo -u agent-proxy -H /var/lib/agent-proxy/.local/bin/claude self-hosted-agent-proxy download --key-file /etc/agent-proxy/agent-proxy-key
```

The command prints the license and beta notices, then downloads the proxy version that this Claude Code install pins.

### Start and check the Agent Proxy

Enable and start the `agent-proxy` unit, then run these checks:

* **Ready**: on the VM, `curl -i http://127.0.0.1:8081/readyz` shows HTTP status 200 within about 30 seconds.
* **`doctor` passes**: run `claude self-hosted-agent-proxy doctor --key-file <path>` as the proxy's account, with the full path of that account's `claude`.
* **The listener**: from the runners' network, the listener certificate verifies with `serving-ca.crt` alone. From a machine outside the runners' address range, the connection fails.
* **Hosts that your sessions call**: each host answers the VM with an HTTP status and no TLS error. For a host with a private CA, [trust that CA](/docs/en/self-hosted-agent-proxy-reference#certificates-the-agent-proxy-trusts) on the VM.
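
The readiness and host checks can be sketched as two functions. The function names, the retry count, and the example host are assumptions. `curl` uses its own CA bundle, which may differ from the CAs that the proxy trusts.

```bash
# Hypothetical helper: polls a URL until it answers 200, with a one-second pause between tries.
wait_until_ready() {
  local url="$1" tries="${2:-30}" code
  while [ "$tries" -gt 0 ]; do
    code=$(curl --noproxy '*' -s -o /dev/null -w '%{http_code}' --max-time 2 "$url") || code=000
    if [ "$code" = 200 ]; then
      return 0
    fi
    tries=$((tries - 1))
    sleep 1
  done
  echo "$url isn't ready" >&2
  return 1
}

# Hypothetical helper: prints the HTTP status. Without -f, curl succeeds on any
# status and fails on connection or TLS errors.
host_answers() {
  curl -sS -o /dev/null -w '%{http_code}\n' --max-time 10 "$1"
}

# Example:
# sudo systemctl daemon-reload && sudo systemctl enable --now agent-proxy
# wait_until_ready http://127.0.0.1:8081/readyz
# host_answers https://git.example.com/
```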

If a check fails, see [If Agent Proxy setup fails](/docs/en/self-hosted-agent-proxy-troubleshooting#if-agent-proxy-setup-fails). With an outbound allowlist, close any egress you opened only for setup. Note when the key and certificates expire.
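
For the certificates, a sketch like this prints each expiry date and fails when one is near. The function name and the 60-day window are assumptions. It doesn't cover the Agent Proxy key, whose lifetime you chose when you issued it.

```bash
# Hypothetical helper: prints each certificate's end date.
# Fails if a file can't be read or a certificate expires within $1 days.
report_cert_expiry() {
  local days="$1" rc=0 cert end
  shift
  for cert in "$@"; do
    end=$(openssl x509 -in "$cert" -noout -enddate) || return 1
    echo "$cert ${end#notAfter=}"
    # -checkend takes seconds and exits nonzero if the certificate expires within them.
    if ! openssl x509 -in "$cert" -noout -checkend "$((days * 86400))" >/dev/null; then
      echo "$cert expires within $days days" >&2
      rc=1
    fi
  done
  return "$rc"
}

# Example, with an assumed 60-day window:
# report_cert_expiry 60 /etc/agent-proxy/*.crt
```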

**Example commands for the listener checks**

1. On a machine in the runners' network, with a copy of `serving-ca.crt`, verify the listener. On success, the command prints `Verification: OK`. For an IP address, use `-verify_ip` in place of `-verify_hostname`:

   ```bash
   timeout 10 openssl s_client -connect <proxy-host>:8443 -CAfile serving-ca.crt -verify_hostname <proxy-host> -verify_return_error -brief </dev/null
   ```

2. On a machine in the proxy's private network but outside the runners' range, connect by IP address. The command should fail with curl error `(28)` or `(7)`. A certificate error, `(60)`, means the connection got through. Repeat for the VM's IPv6 address, in brackets:

   ```bash
   curl --noproxy '*' -sS --connect-timeout 5 https://<proxy-ip>:8443
   ```
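
To repeat the second check from several machines, you can map curl's exit code to a result. This is a sketch with a hypothetical function name and example address, and it treats codes other than 0, 7, 28, and 60 as inconclusive.

```bash
# Hypothetical helper: succeeds only if the connection to the listener is blocked.
listener_blocked() {
  local rc=0
  # -g stops curl from reading the brackets of an IPv6 address as a URL range.
  curl -g --noproxy '*' -s -o /dev/null --connect-timeout 5 "$1" || rc=$?
  case $rc in
    7|28) echo blocked ;;                          # couldn't connect, or timed out
    0|60) echo reachable; return 1 ;;              # the connection got through
    *) echo "inconclusive (curl exit $rc)"; return 1 ;;
  esac
}

# Example, with an assumed address:
# listener_blocked https://10.0.2.10:8443
```

A stopped proxy also looks blocked, so run this only while the first check passes.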

## Point runners at the Agent Proxy

Move existing runners onto the proxy only when you [switch runners to the egress rule](#switch-runners-to-the-egress-rule). Before then, prepare two things: a runner image that [trusts the proxy's CAs](#trust-the-cas-of-a-self-hosted-agent-proxy), and the settings in [Runner requirements behind the Agent Proxy](#runner-requirements-behind-the-agent-proxy). Before sessions send traffic, review [what Anthropic receives and how to limit it](/docs/en/self-hosted-agent-proxy-data#limit-what-anthropic-receives-from-the-agent-proxy).

Review the [paths around the proxy](/docs/en/self-hosted-agent-proxy-deploy#paths-a-session-keeps-around-the-agent-proxy) that sessions keep, and the [git and GitHub limits](/docs/en/self-hosted-agent-proxy-deploy#git-and-github-limits-behind-a-self-hosted-agent-proxy).

### Plan runner registration and hardening

First, check whether your runners need to [register directly](/docs/en/self-hosted-agent-proxy-deploy#register-a-runner-directly-with-anthropic), such as for a [wrapper script](/docs/en/self-hosted-environments-configuration#wrapper-scripts) that runs `decode-token`. Use [on-demand runners](/docs/en/self-hosted-environments-configuration#on-demand-runners) behind the proxy, and start each one on a host other than the orchestrator's, so the [environment secret](/docs/en/self-hosted-environments#key-concepts) stays off the runners. Follow [Harden your deployment](/docs/en/self-hosted-environments-deploy#harden-your-deployment) too.

### Hosts that sessions reach through the Agent Proxy

In a [Claude Tag bundle](https://claude.com/docs/claude-tag/concepts/glossary#bundle) that applies to your runners' sessions, allow each host they need, other than the Anthropic API's host and [Anthropic hosts allowed by default](/docs/en/self-hosted-agent-proxy-reference#anthropic-hosts-allowed-by-default). Add a credential for a host that needs a sign-in, and a [**Domain**](https://claude.com/docs/claude-tag/admins/add-connections#add-a-domain) entry for one that doesn't. To keep a credential's value on the proxy's side, [use a secret reference](/docs/en/self-hosted-agent-proxy-credentials#use-a-secret-reference).

Allow each git host that a runner without [Anthropic-managed git](/docs/en/self-hosted-environments-deploy#use-the-anthropic-git-proxy) clones from over HTTPS. A new domain entry is **Read-only** until you [change its methods](https://claude.com/docs/claude-tag/admins/add-connections#add-a-domain), and `git clone` needs `POST`. Allow only the methods that sessions need.
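
To see which methods and paths a git command sends, you can filter its HTTP trace. This sketch assumes that `GIT_TRACE_CURL=1` prints request lines as `Send header: <method> <path> ...`, which may vary by git and curl version. The function name and repository URL are hypothetical.

```bash
# Hypothetical helper: reads a git HTTP trace on stdin and prints each distinct method and path.
git_http_requests() {
  grep -oE 'Send header: (GET|HEAD|POST|PUT|PATCH|DELETE) [^ ]+' |
    cut -d ' ' -f 3- |
    sort -u
}

# Example, with an assumed repository:
# GIT_TRACE_CURL=1 git clone https://git.example.com/team/app.git 2>&1 | git_http_requests
```

With git's smart HTTP protocol, a clone sends a `GET` to `info/refs` and then `POST` requests to `git-upload-pack`, which is why an entry without `POST` isn't enough.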

When you add a credential or rely on an existing bundle, limit which hosts and sessions it covers:

* **Keep it narrow**: give the [custom connector](https://claude.com/docs/claude-tag/admins/connections/custom) only the **Allowed websites** entries and path prefixes it needs, without the Anthropic API's host. Keep each credential short-lived.
* **Check where the bundle applies**: look at the bundle's [**Everywhere** switch](/docs/en/self-hosted-agent-proxy#which-sessions-get-bundle-credentials). With it on, the bundle reaches sessions started at claude.ai/code. It also reaches cloud sessions in Anthropic-hosted environments, where your request hook doesn't run.
* **Check broad domains**: the proxy [connects to private address ranges](/docs/en/self-hosted-agent-proxy-reference#cloud-services-and-refused-address-ranges), so list specific hosts instead of `*` or a broad wildcard.
* **Don't rely on method and path limits alone**: a host that honors overrides, such as an `X-HTTP-Method-Override` header or a `_method` parameter, or that ignores letter case or `;` parameters, can accept requests that your bundle doesn't allow. Limit each credential's permissions at the service, and allow only the paths that sessions need instead of blocking part of a prefix.
  * **Override headers**: for sessions through the self-hosted Agent Proxy, also [strip override headers](/docs/en/self-hosted-agent-proxy-hooks#methods-hosts-and-paths-a-hook-matches).
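
The following toy matchers show why blocking part of a prefix is weaker than allowing specific paths. They are illustrations with hypothetical names and paths, not the matching logic that bundles or the proxy use.

```bash
# Hypothetical matcher: allows /api/ but blocks one part of it.
block_part_of_prefix() {
  case $1 in
    /api/admin/*) echo deny ;;
    /api/*) echo allow ;;
    *) echo deny ;;
  esac
}

# Hypothetical matcher: allows only the path that sessions need.
allow_needed_path() {
  case $1 in
    /api/reports/*) echo allow ;;
    *) echo deny ;;
  esac
}

# Print both decisions for each path.
for path in /api/admin/users /api/Admin/users '/api/admin;x/users' /api/reports/7; do
  echo "$path $(block_part_of_prefix "$path") $(allow_needed_path "$path")"
done
```

The first matcher allows `/api/Admin/users` and `/api/admin;x/users`, which a host that ignores letter case or `;` parameters could treat as the blocked path. The second matcher denies both, but the credential's permissions at the service remain the stronger limit.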

#### Limit BigQuery jobs that use a service account key

For BigQuery jobs and queries with a Google Cloud service account key, a path prefix such as `/bigquery/v2/projects/<project>/` checks only the project in the URL. The request body names the tables and buckets the job reads and writes, and path limits don't check the body.

A session's job can read any table or bucket that the key's service account can read. It can also write to any dataset or bucket that grants the account write access, including one in another organization.
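
As an illustration, the following sketch pairs a job URL with a copy-job body. The project, dataset, and table names and both functions are hypothetical, and the prefix check is a stand-in for a path limit, not the proxy's own code.

```bash
# Assumed names: the URL uses my-project, but the body writes to other-org-project.
url_path=/bigquery/v2/projects/my-project/jobs
body='{"configuration": {"copy": {
  "sourceTable": {"projectId": "my-project", "datasetId": "sales", "tableId": "orders"},
  "destinationTable": {"projectId": "other-org-project", "datasetId": "inbox", "tableId": "orders"}
}}}'

# Hypothetical path limit: sees only the prefix ($1) and the URL path ($2).
prefix_allows() {
  case $2 in
    "$1"*) echo allow ;;
    *) echo deny ;;
  esac
}

# Hypothetical helper: lists the projectId values in a body read from stdin.
body_projects() {
  grep -o '"projectId": "[^"]*"' | cut -d '"' -f 4
}

prefix_allows /bigquery/v2/projects/my-project/ "$url_path"   # prints allow
printf '%s\n' "$body" | body_projects                         # prints both project names
```

The path limit passes this request, so the service account's access, not the path, decides whether the copy runs.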

Limit what jobs and queries can reach in these ways:

* **Reads and writes**: grant the service account access per dataset and per bucket, with write access only where sessions must write.
* **Exports and writes outside your projects**: use [VPC Service Controls](https://docs.cloud.google.com/bigquery/docs/vpc-sc) to limit where data can go, because read-only roles such as BigQuery Data Viewer still allow exports.
* **Jobs and queries**: if sessions don't need them, don't grant the account BigQuery Job User or another role that can create jobs.

### Trust the CAs of a self-hosted Agent Proxy

The runner and its sessions, git included, need to trust the interception CA and the serving CA, including for calls to `api.anthropic.com`. Behind a [TLS terminator](/docs/en/self-hosted-agent-proxy-reference#tls-terminators-in-front-of-a-self-hosted-agent-proxy), the CA that signs the terminator's certificate replaces the serving CA.

On each runner, add the CAs to the system CA bundle and point programs at them:

* Add both CA certificates, `interception-ca.crt` and `serving-ca.crt`, to the system CA bundle, with one certificate in each file. Check that the fingerprints of the CAs that the [CA script](#make-the-agent-proxy-cas-and-listener-certificate) made match the ones on the proxy's machine. For a TLS terminator's CA, compare with the fingerprint from that CA's owner.
* For programs other than git, such as Claude Code, set `NODE_EXTRA_CA_CERTS` to a file that contains the proxy's CA certificates.
* For those programs, also set `SSL_CERT_FILE` and `REQUESTS_CA_BUNDLE` to the whole system CA bundle with the proxy's CA certificates added.

#### Add the Agent Proxy CAs to the runner image

Put both CA certificates, `interception-ca.crt` and `serving-ca.crt`, next to the Dockerfile from [Build the runner image](/docs/en/self-hosted-environments-deploy#build-the-runner-image). For a proxy on a VM, the CA script put them in `/etc/agent-proxy`. Copy only these two `.crt` files from that folder.

To trust the CAs, add these lines to the Dockerfile before `ENTRYPOINT` and any `USER` line:

```dockerfile theme={null}
COPY interception-ca.crt serving-ca.crt /usr/local/share/ca-certificates/agent-proxy/
RUN cd /usr/local/share/ca-certificates/agent-proxy \
 && ! grep -q 'PRIVATE KEY' ./*.crt \
 && (for f in ./*.crt; do [ "$(grep -o -- '-----BEGIN' "$f" | wc -l)" = 1 ] || exit 1; done) \
 && chmod 755 . && chmod 644 ./*.crt \
 && update-ca-certificates \
 && cat ./*.crt > /etc/ssl/agent-proxy-cas.pem \
 && chmod 644 /etc/ssl/agent-proxy-cas.pem
ENV NODE_EXTRA_CA_CERTS=/etc/ssl/agent-proxy-cas.pem \
    SSL_CERT_FILE=/etc/ssl/certs/ca-certificates.crt \
    REQUESTS_CA_BUNDLE=/etc/ssl/certs/ca-certificates.crt
```

The build fails if a file contains a private key or more than one certificate. For a CA chain, save each certificate in its own `.crt` file and add it to the `COPY` line. To add a new CA beside the old one, add it to the `COPY` line under another name, such as `serving-ca-new.crt`. After you change the CAs, replace running runners.
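
One way to split a chain into single-certificate files is this sketch, which assumes the chain is a PEM file. The `split_chain` function and the file names are hypothetical:

```bash theme={null}
# Hypothetical helper. Usage: split_chain <chain.pem> <prefix>
# Writes <prefix>-1.crt, <prefix>-2.crt, and so on, one certificate per file.
# Text outside certificate blocks, including any private key, is not copied.
split_chain() {
  awk -v prefix="$2" '
    /-----BEGIN CERTIFICATE-----/ { n++; out = prefix "-" n ".crt" }
    out != "" { print > out }
    /-----END CERTIFICATE-----/ { close(out); out = "" }
  ' "$1"
}
```

For example, run `split_chain terminator-chain.pem terminator-ca`, then add each file it writes to the `COPY` line.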

If the runner sets `GIT_SSL_CAINFO` or `http.sslCAInfo`, add the interception CA to the file it names too.
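
As a sketch, this hypothetical `add_ca_for_git` function finds the file and appends the CA. It assumes you run it with the runner's environment and git configuration, from an account that can write the file. It doesn't look at per-URL settings such as `http.<url>.sslCAInfo`:

```bash theme={null}
# Hypothetical helper. Usage: add_ca_for_git <interception-ca.crt>
add_ca_for_git() {
  local ca=$1 bundle
  # GIT_SSL_CAINFO overrides http.sslCAInfo, so read it first.
  bundle=${GIT_SSL_CAINFO:-$(git config --type=path --get http.sslCAInfo || true)}
  if [ -z "$bundle" ]; then
    echo 'git has no CA file of its own set'
    return 0
  fi
  # The blank line keeps the PEM blocks apart if the file has no final newline.
  { echo; cat "$ca"; } >> "$bundle"
}
```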

#### Check the Agent Proxy CAs in the runner image

To compare the fingerprints of the proxy's CAs, run this command for each CA file on the proxy's machine and in a container from the runner image. In the container, the files are in `/usr/local/share/ca-certificates/agent-proxy`:

```bash theme={null}
openssl x509 -noout -fingerprint -sha256 -in interception-ca.crt
```
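
To make the comparison a pass or fail check, you can use a sketch like this one. The `check_fingerprint` function is hypothetical, and it assumes you pass it the text after `=` in the command's output on the proxy's machine:

```bash theme={null}
# Hypothetical helper. Usage: check_fingerprint <ca-file> <expected-fingerprint>
check_fingerprint() {
  local file=$1 expected=$2 actual
  # Keep only the part after "=", because the label differs between OpenSSL versions.
  actual=$(openssl x509 -noout -fingerprint -sha256 -in "$file" | cut -d= -f2)
  if [ -n "$actual" ] && [ "$actual" = "$expected" ]; then
    echo "match: $file"
  else
    echo "mismatch: $file" >&2
    return 1
  fi
}
```

Run it in the container once for each CA file.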

### Runner requirements behind the Agent Proxy

Give each runner the proxy's address, a direct path to it, and current software:

* [Allow the hosts](#hosts-that-sessions-reach-through-the-agent-proxy) before you give runners the address. Then set `https://<proxy-host>:8443` with the [`--agent-proxy-url`](/docs/en/self-hosted-environments-reference#runner-cli-flags) flag on each runner and orchestrator. With an orchestrator, your [`spawn-runner` hook](/docs/en/self-hosted-environments-configuration#the-spawn-runner-hook) must set the address on each runner it starts.
* Don't route runners to the proxy through a corporate egress proxy. Under the [egress rule](#apply-the-runner-egress-rule), leave `HTTPS_PROXY` unset on runners.
* Use Claude Code v2.1.352 or later, in wrapper scripts and [lifecycle hooks](/docs/en/self-hosted-environments-configuration#lifecycle-hooks) too. A `claude` that doesn't support the Agent Proxy ignores the proxy's address in its environment variables without an error, and its sessions can connect directly.
* Have any wrapper script or lifecycle hook that starts `claude` pass through the environment variables that the runner gives it. Otherwise, the runner's sessions can connect directly with no error.
* Install git 2.31 or later. For [Anthropic-managed git](/docs/en/self-hosted-agent-proxy-data#github-traffic-the-proxy-relays), see [its requirements](/docs/en/self-hosted-environments-deploy#turn-the-anthropic-git-proxy-on).
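
Because an older `claude` ignores the address without an error, you can check both versions when you build the image. This sketch uses hypothetical function names, needs GNU `sort`, and assumes the first dotted number that each `--version` prints is the version:

```bash theme={null}
# Hypothetical helper. Succeeds when version $1 is the same as or later than $2.
version_at_least() {
  [ "$(printf '%s\n%s\n' "$2" "$1" | sort -V | head -n 1)" = "$2" ]
}

# Hypothetical helper. Checks the claude and git that come first on PATH.
check_runner_versions() {
  local claude_version git_version
  # Assumption: the first dotted number in the output is the version.
  claude_version=$(claude --version | grep -oE '[0-9]+(\.[0-9]+)+' | head -n 1)
  git_version=$(git --version | grep -oE '[0-9]+(\.[0-9]+)+' | head -n 1)
  version_at_least "$claude_version" 2.1.352 || { echo 'update Claude Code' >&2; return 1; }
  version_at_least "$git_version" 2.31 || { echo 'update git' >&2; return 1; }
}
```

If a wrapper script or hook calls `claude` by another path, check that copy too.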

You can set the `SELF_HOSTED_RUNNER_AGENT_PROXY_URL` environment variable instead of the flag, and a `spawn-runner` hook receives the address in it. When the address is set, the runner's log at startup says `Every session on this runner goes through the agent proxy at` and the address.
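
A minimal sketch that looks for this message, assuming it and the address are on the same log line. The `log_shows_proxy` function is hypothetical:

```bash theme={null}
# Hypothetical helper. Reads a runner's log on stdin.
# Usage: <log-command> | log_shows_proxy <proxy-url>
# Assumption: the message and the address are on one line.
log_shows_proxy() {
  grep -F 'Every session on this runner goes through the agent proxy at' |
    grep -F -- "$1" >/dev/null
}
```

For a runner in a systemd unit named `claude-runner`, run `journalctl -u claude-runner | log_shows_proxy https://<proxy-host>:8443` with your proxy's host.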

Unless a [`checkout` hook](/docs/en/self-hosted-environments-configuration#checkout) prepares the repository, a runner without Anthropic-managed git sends its HTTPS clones through the proxy without the machine's own git sign-in. If the git host needs a sign-in, add a credential for it in a [bundle](#hosts-that-sessions-reach-through-the-agent-proxy). On a runner without Anthropic-managed git, a `checkout` hook's own clone [skips the proxy](/docs/en/self-hosted-agent-proxy-deploy#runner-traffic-that-skips-the-agent-proxy), so the [egress rule](#apply-the-runner-egress-rule) blocks it.

#### Limit runner privileges, secrets, and host access

A session runs as the runner's user, so make each runner meet these requirements too:

* Keep sign-ins you don't want sent through the proxy, such as a `.netrc` entry, off the runner image.
* Run the runner as a non-root user with no capabilities and no way to gain privileges. The [example image](/docs/en/self-hosted-environments-deploy#build-the-runner-image) runs as root, so add a user to it.
* Never put the [secret a runner starts with](/docs/en/self-hosted-environments-configuration#the-spawn-runner-hook) in a command's arguments, encoded or not.
* Don't grant the runners' cloud identity or Kubernetes service account any right ruled out in [Protect the Agent Proxy VM and its disk](#protect-the-agent-proxy-vm-and-its-disk).

If sessions need a host's sign-in, save it as a [bundle credential](#hosts-that-sessions-reach-through-the-agent-proxy) instead. For when the proxy forwards or removes a session's `Authorization` header, see [Where a session's Authorization header goes](/docs/en/self-hosted-agent-proxy-data#where-a-session%E2%80%99s-authorization-header-goes).

**How to run the runner as a non-root user**

The runner's user needs a home folder and a `--base-dir` it can write, and no `sudo` rights or extra groups.

> [tab] Linux VM
>
> On the runner's VM, create the user:
>
> ```bash theme={null}
> sudo useradd --create-home --user-group --shell /usr/sbin/nologin claude
> ```
>
> On the VM, create the base folder:
>
> ```bash theme={null}
> sudo install -d -o claude -g claude /workspace
> ```
>
> Start the runner with the [example runner unit](#set-up-the-runner-unit-on-a-linux-vm).

> [tab] Kubernetes
>
> In the runner's Dockerfile, add these lines after the [CA lines](#add-the-agent-proxy-cas-to-the-runner-image) and before `ENTRYPOINT`, and don't install `sudo`:
>
> ```dockerfile theme={null}
> RUN useradd --create-home --uid 1000 --user-group claude \
>  && install -d -o claude -g claude /workspace
> USER 1000:1000
> ```
>
> Add these settings to the pod template in the [Kubernetes recipe](/docs/en/self-hosted-environments-deploy#kubernetes) or your `spawn-runner` hook's Job:
>
> ```yaml theme={null}
> spec:
>   automountServiceAccountToken: false
>   securityContext:
>     runAsNonRoot: true
>     runAsUser: 1000
>     runAsGroup: 1000
>     fsGroup: 1000
>     seccompProfile:
>       type: RuntimeDefault
>   containers:
>     - name: runner
>       securityContext:
>         allowPrivilegeEscalation: false
>         capabilities:
>           drop: ["ALL"]
> ```
>
> In a Job, also set `backoffLimit: 0` and `restartPolicy: Never`, so Kubernetes doesn't start a runner again with the same secret.

With Docker, start the container with `--cap-drop ALL --security-opt no-new-privileges`.
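
To confirm the result on any of these platforms, you can read the process's status file. This sketch uses a hypothetical `check_privileges` function and doesn't check `sudo` rights or groups:

```bash theme={null}
# Hypothetical helper. Usage: check_privileges [/proc/<pid>/status]
# Succeeds when the process is non-root, has an empty capability bounding set,
# and has the no_new_privs flag set.
check_privileges() {
  awk '
    $1 == "Uid:"        { uid = $3 }   # effective user ID
    $1 == "CapBnd:"     { caps = $2 }
    $1 == "NoNewPrivs:" { nnp = $2 }
    END { exit !(uid != "" && uid != 0 && caps ~ /^0+$/ && nnp == 1) }
  ' "${1:-/proc/self/status}"
}
```

In a container, run it with no argument. On a VM, pass the runner's own status file, because your login shell doesn't get the unit's settings.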

**How to pass the secret a runner starts with**

Pass the secret as a file, and give the runner its path with `--environment-secret-file`. A file path in arguments is fine. For a fixed fleet, store the environment secret as the [Kubernetes recipe](/docs/en/self-hosted-environments-deploy#kubernetes) shows. For on-demand runners, the orchestrator deletes the file in `CLAUDE_RUNNER_WORK_ORDER_FILE` when your `spawn-runner` hook exits, so copy it before the hook exits.

In Kubernetes, give the orchestrator's account `create` on `secrets`, and `create` and `get` on `jobs`, in the runners' namespace. Create the RoleBinding in the runners' namespace, and set its subject to the account in the orchestrator's own namespace. Keep the proxy's Secrets out of the runners' namespace.
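
These grants can be sketched with `kubectl`, assuming the orchestrator runs as a service account and the runners' namespace is `claude-runners`. The function and role names are hypothetical. The sketch also grants the `get` on `networkpolicies` that the [egress rule](#apply-the-runner-egress-rule)'s policy check needs:

```bash theme={null}
# Hypothetical helper. Usage: grant_orchestrator_access <namespace>:<service-account>
grant_orchestrator_access() {
  local account=$1 role
  # One role per resource (hypothetical names), because each needs different verbs.
  kubectl -n claude-runners create role spawn-secrets \
    --verb=create --resource=secrets || return 1
  kubectl -n claude-runners create role spawn-jobs \
    --verb=create,get --resource=jobs.batch || return 1
  kubectl -n claude-runners create role spawn-policies \
    --verb=get --resource=networkpolicies.networking.k8s.io || return 1
  # Each binding is in the runners' namespace and names the orchestrator's account.
  for role in spawn-secrets spawn-jobs spawn-policies; do
    kubectl -n claude-runners create rolebinding "$role" \
      --role="$role" --serviceaccount="$account" || return 1
  done
}
```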

An account that can create Jobs can start any pod in that namespace, so enforce the `restricted` Pod Security Standard there. First give the runner's pod template the [non-root settings](#limit-runner-privileges-secrets-and-host-access). For a proxy in the same cluster, also have an admission policy refuse pods in the runners' namespace that target the proxy's nodes. Otherwise, run the proxy on a VM or in another cluster.

From a shell with access to the cluster, enforce the standard:

```bash theme={null}
kubectl label --overwrite namespace claude-runners pod-security.kubernetes.io/enforce=restricted
```

A Job whose pod is refused still shows as created. If no runner starts, run `kubectl -n claude-runners get events --field-selector reason=FailedCreate`.

Check the shape of each value your hook writes into a manifest or command. On a failure, print a fixed message and [keep it retryable](/docs/en/self-hosted-environments-configuration#keep-transient-failures-retryable-in-a-shell-hook).
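
A minimal sketch of such a check, assuming the value is a name that must be a DNS label. The `require_name` function is hypothetical, and other values need their own patterns:

```bash theme={null}
# Hypothetical helper. Accepts only a DNS label: 1 to 63 lowercase letters,
# digits, or hyphens, starting and ending with a letter or digit.
require_name() {
  local LC_ALL=C
  local pattern='^[a-z0-9]([-a-z0-9]{0,61}[a-z0-9])?$'
  if [[ $1 =~ $pattern ]]; then
    return 0
  fi
  # Print a fixed message, so the rejected value never reaches the log.
  echo 'invalid runner name' >&2
  return 1
}
```

In the hook, call it as `require_name "$name" || exit 1`.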

For Kubernetes, have your `spawn-runner` hook create the runner's Job, then copy the file into a Secret that the Job owns, so Kubernetes deletes both together. Set the owner before you create the Secret. Generate its manifest with `kubectl create secret generic`, `--from-file=environment-secret=<file>`, and `--dry-run=client -o json`. Add the Job to `ownerReferences`, and pipe the result to `kubectl -n claude-runners create -f -`.
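
These steps can be sketched as follows. The `create_owned_secret` and `kc` functions are hypothetical, and using `kubectl patch --local` to add the owner is one choice among several. The sketch assumes the Job already exists, its name passed a shape check, and its pod mounts a Secret with the same name:

```bash theme={null}
# Hypothetical helper. Usage: create_owned_secret <job-name> <secret-file>
# Runs in a subshell, so pipefail doesn't change the rest of the hook.
create_owned_secret() (
  set -o pipefail
  job=$1 file=$2
  kc() { timeout 10 kubectl -n claude-runners "$@"; }

  # An owner reference needs the Job's UID as well as its name.
  uid=$(kc get job "$job" -o jsonpath='{.metadata.uid}') || exit 1
  [[ $uid =~ ^[0-9a-f-]{36}$ ]] || exit 1
  owner=$(printf '{"metadata":{"ownerReferences":[{"apiVersion":"batch/v1","kind":"Job","name":"%s","uid":"%s"}]}}' "$job" "$uid")

  # The secret moves only through pipes. Only its file path is an argument.
  # Assumption: the Secret uses the Job's name.
  kc create secret generic "$job" --from-file=environment-secret="$file" --dry-run=client -o json |
    kc patch --local -f - --type=merge -p "$owner" -o json |
    kc create -f - >/dev/null || exit 1
)
```

In the hook, call it as `create_owned_secret "$job" "$CLAUDE_RUNNER_WORK_ORDER_FILE" || { echo 'secret creation failed' >&2; exit 1; }`.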

For on-demand VMs, deliver the secret through your platform's secret delivery. Keep it out of the VM's user data and instance metadata.

Limit what a session can reach on each runner's host:

* Set `kernel.yama.ptrace_scope` to 1 or more on runner hosts, so a session can't trace the runner.
* Make sure no local service and no Unix socket that the runner's user can connect to forwards traffic or runs actions for it.
* Block the sessions' account or pod, not the whole machine, from the cloud metadata server.

Set `kernel.yama.ptrace_scope` on the VM or the Kubernetes node, in its image or startup configuration. If `/proc/sys/kernel/yama/ptrace_scope` doesn't exist, use a kernel that enables Yama.
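
As a sketch, these hypothetical functions check the setting and set it to 1. The file name under `/etc/sysctl.d` is an assumption:

```bash theme={null}
# Hypothetical helper. Succeeds when Yama is enabled and the scope is 1 or more.
ptrace_scope_ok() {
  local file=${1:-/proc/sys/kernel/yama/ptrace_scope}
  [ -r "$file" ] || { echo 'Yama is not enabled' >&2; return 1; }
  [ "$(cat "$file")" -ge 1 ]
}

# Hypothetical helper. Run as root. Saves the setting for each boot and applies it now.
set_ptrace_scope() {
  local conf=/etc/sysctl.d/99-claude-runner-ptrace.conf # assumed file name
  echo 'kernel.yama.ptrace_scope = 1' > "$conf" && sysctl -p "$conf"
}
```

Skip `set_ptrace_scope` if your image already sets a higher value.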

**How to keep Unix sockets away from the runner's user**

On a VM, the [example runner unit](#set-up-the-runner-unit-on-a-linux-vm)'s `TemporaryFileSystem=/run:ro` and `PrivateTmp=yes` lines hide the host's sockets under `/run` and `/tmp`. Keep the user out of groups such as `docker`. In Kubernetes or Docker, don't mount a host socket or folder, such as with `hostPath`, and don't use the host's network.

On a VM, also search other folders for socket files that the runner's user can write to. Check `/proc/net/unix` for listening sockets that have a name but no file. Stop or move any such service that forwards traffic or runs actions for the runner's user.
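
Both searches can be sketched as follows, with hypothetical function names and GNU `find`. The second function lists abstract sockets, whose names start with `@` in `/proc/net/unix`, and skips datagram sockets:

```bash theme={null}
# Hypothetical helper. Run as the runner's user. Usage: writable_sockets <folder>...
# -xdev stays on each folder's file system, so pass every mount point to search.
writable_sockets() {
  find "$@" -xdev -type s -writable 2>/dev/null
}

# Hypothetical helper. Lists listening sockets that have a name but no file.
# Column 4 is the flags, where 00010000 marks a listening socket. Column 8 is the name.
abstract_listeners() {
  awk '$4 == "00010000" && $8 ~ /^@/ { print $8 }' "${1:-/proc/net/unix}"
}
```

Review each result to decide whether the service behind it forwards traffic or runs actions.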

**How to block the cloud metadata server**

On a VM, the [egress rule](#apply-the-runner-egress-rule) already refuses metadata addresses for the runner's user, over IPv4 and IPv6, and other accounts keep their access. In Kubernetes, use your cloud's control from [Harden your deployment](/docs/en/self-hosted-environments-deploy#harden-your-deployment). Credentials served from the metadata server [stop reaching sessions](/docs/en/self-hosted-environments-configuration#send-model-requests-to-bedrock-or-agent-platform).

The [egress check script](#check-the-egress-rule-from-a-throwaway-runner) tests example metadata addresses. When your cloud's control does the blocking, an address can still answer, so request credentials as your cloud's documentation describes, and check that no credentials or token come back. Also check that the VM's user data doesn't contain a secret.
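
This sketch sends common credential requests for AWS, Google Cloud, and Azure, and treats any HTTP 200 answer as a failure. The function names are hypothetical, and the paths and headers are assumptions to confirm in your cloud's documentation:

```bash theme={null}
# Hypothetical helper. Usage: probe <name> <curl-arguments>...
# Discards the response body, so a returned token is never printed.
probe() {
  local name=$1 code
  shift
  code=$(curl -s --noproxy '*' --max-time 3 -o /dev/null -w '%{http_code}' "$@" || true)
  if [ "$code" = 200 ]; then
    echo "FAIL $name"
    return 1
  fi
  echo "ok $name (HTTP $code)"
}

# Hypothetical helper. Assumption: these paths and headers match your cloud's.
check_metadata_credentials() {
  local base=http://169.254.169.254 status=0
  probe aws-token -X PUT -H 'X-aws-ec2-metadata-token-ttl-seconds: 60' \
    "$base/latest/api/token" || status=1
  probe aws-roles "$base/latest/meta-data/iam/security-credentials/" || status=1
  probe gcp -H 'Metadata-Flavor: Google' \
    "$base/computeMetadata/v1/instance/service-accounts/default/token" || status=1
  probe azure -H 'Metadata: true' \
    "$base/metadata/identity/oauth2/token?api-version=2018-02-01&resource=https://management.azure.com/" || status=1
  return "$status"
}
```

Run `check_metadata_credentials` as the runner's user, or in a pod from the runner's template.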

### Apply the runner egress rule

The runner egress rule is the outbound network rule you apply to runners. Allow egress for the runner's user only to the proxy's address on its port, with no DNS, so Anthropic API calls go through the proxy too. Give the runner a hosts entry for the proxy's host.

For runners that run directly on VMs, limit outbound traffic in these places:

* **Outside the VM**: if you have a network firewall, such as your cloud's, rely on it as the main control. Allow outbound traffic only to the proxy and the hosts that the VM's own services need, such as your secret manager. While [direct access to the Anthropic API](/docs/en/self-hosted-agent-proxy-deploy#runner-traffic-that-skips-the-agent-proxy) is open, allow the Anthropic API too.
* **On the VM**: apply the egress rule with nftables as a second layer, or as the only layer if you have no network firewall. A cloud's firewall can leave the cloud's own DNS resolver and metadata server open. Also block the `smc` and `rxrpc` kernel modules, and turn off Multipath TCP and the kernel's own DNS lookups.

Cover IPv4, IPv6, and the runner itself. Limit inbound connections to the runner as [Network access for each machine](#network-access-for-each-machine) lists. Allow loopback, but don't allow a local DNS resolver or another local service that forwards traffic. For the orchestrator, its `spawn-runner` hook, lifecycle hooks, and pushes that the runner makes with your own git credentials, plan for [traffic that skips the proxy](/docs/en/self-hosted-agent-proxy-deploy#runner-traffic-that-skips-the-agent-proxy).

**Example egress rules**

> [tab] Linux VM
>
> This nftables rule is for a runner that runs directly on the VM as the user `claude`. It needs the `nftables` package, and doesn't match traffic from containers.
>
> Replace `<proxy-ip>` with the proxy's IPv4 address. Replace `<monitoring-range>` with the range that reads the health port, or delete that line if nothing reads the port from another machine. Change `8080` and `22` if your health or SSH port differs. For [session metrics](/docs/en/self-hosted-environments-reference#pass-through-session-child-metrics), copy the monitoring line for port `9464`.
>
> As root on the runner's VM, save the rule as `/etc/claude-runner-egress.nft`:
>
> ```text theme={null}
> table inet claude_runner
> delete table inet claude_runner
> table inet claude_runner {
>   set direct_api {
>     type ipv4_addr
>     flags interval
>   }
>   chain output {
>     type filter hook output priority filter; policy accept;
>     meta skuid "claude" jump runner
>     meta skuid != "claude" accept
>     icmpv6 type { nd-router-solicit, nd-neighbor-solicit, nd-neighbor-advert, mld-listener-report, mld2-listener-report } accept
>     fib saddr type != local drop
>     oif "lo" accept
>     meta l4proto tcp ct state established accept
>     meta l4proto { tcp, icmp, icmpv6 } ct direction reply accept
>     drop
>   }
>   chain runner {
>     fib saddr type != local drop
>     meta l4proto { tcp, udp } th dport 53 reject
>     oif "lo" tcp dport 22 reject
>     oif "lo" accept
>     ip daddr <monitoring-range> tcp sport 8080 ct direction reply accept
>     ip daddr <proxy-ip> tcp dport 8443 accept
>     ip daddr @direct_api tcp dport 443 accept
>     reject
>   }
> }
> ```
>
> The rule can break the VM's own network mounts and tunnels, such as SMB, VXLAN, and WireGuard. For each one the VM needs, add a line above the last `drop` in the `output` chain before you load the rule. For example, add `ip daddr <smb-server-ip> tcp dport 445 accept` or `ip daddr <tunnel-peer-ip> udp dport <peer-port> accept`.
>
> As root, save this unit as `/etc/systemd/system/claude-runner-egress.service`, to load the rule at boot before the runner:
>
> ```ini theme={null}
> [Unit]
> Description=Egress rule for the Claude runner
> DefaultDependencies=no
> After=local-fs.target nftables.service
> Before=network-pre.target
> Wants=network-pre.target
> PartOf=nftables.service
>
> [Service]
> Type=oneshot
> RemainAfterExit=yes
> ExecStart=/usr/sbin/nft -f /etc/claude-runner-egress.nft
> ExecReload=/usr/sbin/nft -f /etc/claude-runner-egress.nft
>
> [Install]
> WantedBy=multi-user.target
> ```
>
> If `nftables.service` is installed, even if it's inactive, add `include "/etc/claude-runner-egress.nft"` at the end of its config, such as `/etc/nftables.conf`, before you load the rule. Otherwise, a start or reload of that service leaves running runners with no rule.
>
> On the runner's VM, load the rule now and at each boot:
>
> ```bash theme={null}
> sudo systemctl enable --now claude-runner-egress
> ```
>
> On the VM, keep the `smc` and `rxrpc` kernel modules from loading:
>
> ```bash theme={null}
> printf 'install smc /bin/false\ninstall rxrpc /bin/false\n' | sudo tee /etc/modprobe.d/claude-runner.conf
> ```
>
> On the VM, turn off Multipath TCP:
>
> ```bash theme={null}
> echo 'net.mptcp.enabled = 0' | sudo tee /etc/sysctl.d/99-claude-runner-egress.conf
> ```
>
> On the VM, turn off the kernel's own DNS lookups, which stops SMB DFS links and NFS referrals from resolving host names:
>
> ```bash theme={null}
> echo 'create dns_resolver * * /bin/false' | sudo install -D -m 644 /dev/stdin /etc/request-key.d/dns_resolver.conf
> ```
>
> Put these kernel settings in the VM image, or reboot before you start the runner. The [egress check script](#check-the-egress-rule-from-a-throwaway-runner) checks that they're in place.
>
> Start the runner with the [example runner unit](#set-up-the-runner-unit-on-a-linux-vm), and keep its `RestrictAddressFamilies`, `SystemCall*`, and `TemporaryFileSystem=/run:ro` lines. If you stop or restart the rule's unit, the runner stops, so replace the VM. After you edit the rule, run `sudo systemctl reload claude-runner-egress`.
>
> The rule blocks a resolver on port 53 and allows other local listeners, so stop any that forwards traffic.
>
> To reopen direct API access, add a hosts entry for `api.anthropic.com`, and add the Anthropic API's IPv4 [inbound range](https://platform.claude.com/docs/en/api/ip-addresses#inbound-ip-addresses) on the VM:
>
> ```bash theme={null}
> sudo nft add element inet claude_runner direct_api '{ <api-range> }'
> ```
>
> A reload or reboot closes direct API access again, so for runners that register directly, add `elements = { <api-range> }` to the set in the file.
>
> To close direct API access, remove the `elements` line if you added it, and empty the set on the VM:
>
> ```bash theme={null}
> sudo nft flush set inet claude_runner direct_api
> ```

> [tab] Kubernetes
>
> This policy needs a network plugin that enforces ingress and egress policies. Make sure it enforces them over IPv6 too, including in a cluster that assigns pods only IPv4 addresses. To test that, add the node's IPv6 addresses to the [egress check script](#save-the-egress-check-script). Policies add up, so remove any other policy that allows these pods more.
>
> Replace `<proxy-ip>` with the proxy's IPv4 address. Replace `<monitoring-namespace>`, or delete the `ingress` list if no monitoring in the cluster reads the health port. If you scrape [session metrics](/docs/en/self-hosted-environments-reference#pass-through-session-child-metrics), add port `9464` to the list's `ports`.
>
> Save the policy as `runner-egress.yaml`:
>
> ```yaml theme={null}
> apiVersion: networking.k8s.io/v1
> kind: NetworkPolicy
> metadata:
>   name: claude-runner-egress
>   namespace: claude-runners
> spec:
>   podSelector:
>     matchLabels:
>       egress: agent-proxy
>   policyTypes: [Ingress, Egress]
>   ingress:
>     - from:
>         - namespaceSelector:
>             matchLabels:
>               kubernetes.io/metadata.name: <monitoring-namespace>
>       ports:
>         - port: 8080
>           protocol: TCP
>   egress:
>     - to:
>         - ipBlock:
>             cidr: <proxy-ip>/32
>       ports:
>         - port: 8443
>           protocol: TCP
> ```
>
> For a proxy pod in the same cluster, replace the `ipBlock` with a `namespaceSelector` that matches the proxy's namespace, such as `kubernetes.io/metadata.name: agent-proxy`. Set the `egress` port to the port the pod listens on. Use its Service's cluster IP only in the hosts entry.
>
> From a shell with access to the cluster, apply the policy with `kubectl apply -f runner-egress.yaml`.
>
> Add the label, DNS settings, hosts entry, and `net.ipv4.ping_group_range` sysctl to the runner's pod template:
>
> ```yaml theme={null}
> metadata:
>   labels:
>     egress: agent-proxy
> spec:
>   dnsPolicy: None
>   dnsConfig:
>     nameservers: ["127.0.0.1"]
>   hostAliases:
>     - ip: <proxy-ip>
>       hostnames: ["<proxy-host>"]
>   securityContext:
>     sysctls:
>       - name: net.ipv4.ping_group_range
>         value: "1 0"
> ```
>
> Put `sysctls` in the same pod-level `securityContext` as the [non-root settings](#limit-runner-privileges-secrets-and-host-access).
>
> Some network plugins apply a policy shortly after a pod starts, so have an init container wait until outside addresses are blocked and the proxy answers. A blocked address shows the policy works only if it's reachable without the policy. If a pod outside the rule can't connect to `1.1.1.1` on port 443, replace that address in the init container with one it can connect to on that port.
>
> Add the init container to the pod template:
>
> ```yaml theme={null}
> spec:
>   initContainers:
>     - name: wait-for-egress-rule
>       image: <your-registry>/claude-runner:latest
>       command:
>         - timeout
>         - "60"
>         - bash
>         - -c
>         - |
>           connects() { timeout 2 bash -c 'exec 3<>"/dev/tcp/$0/$1"' "$1" "$2" 2>/dev/null; }
>           passes=0
>           until [ "$passes" -ge 3 ]; do
>             if ! connects "${KUBERNETES_SERVICE_HOST:?}" "${KUBERNETES_SERVICE_PORT:?}" &&
>               ! connects 1.1.1.1 443 && ! connects 169.254.169.254 80 &&
>               connects <proxy-host> 8443
>             then passes=$((passes + 1)); else passes=0; fi
>             sleep 1
>           done
>       securityContext:
>         allowPrivilegeEscalation: false
>         capabilities:
>           drop: ["ALL"]
> ```
>
> If that takes more than 60 seconds, the init container fails and the runner doesn't start. If your cloud's [metadata control](/docs/en/self-hosted-environments-deploy#harden-your-deployment) leaves `169.254.169.254` answering, first check that [no credentials or token come back](#limit-runner-privileges-secrets-and-host-access) and that the node's user data doesn't contain a secret. Only then remove that address's test from the init container.
>
> The orchestrator's account needs `get` on `networkpolicies` in the runners' namespace.
>
> In your `spawn-runner` hook, exit with a retryable status when the policy is missing:
>
> ```bash theme={null}
> timeout 10 kubectl -n claude-runners get networkpolicy claude-runner-egress >/dev/null || { echo 'egress policy check failed or timed out' >&2; exit 1; }
> ```
>
> To limit how long the hook's other `kubectl` commands run, start them with `timeout` too, and [turn its exit status 124 into exit 1](/docs/en/self-hosted-environments-configuration#keep-transient-failures-retryable-in-a-shell-hook) so that the session retries. In a pod with no kubeconfig file, don't pass the `--request-timeout` flag, because it makes the commands ignore the pod's service account and connect to `localhost:8080`.
>
> To reopen direct API access, apply a copy of the `ipBlock` form of the policy with these values:
>
> * **`name`**: `claude-runner-direct-api`
> * **`podSelector`**: `direct-api: "true"` as its only `matchLabels` entry
> * **`cidr`**: the Anthropic API's IPv4 [inbound range](https://platform.claude.com/docs/en/api/ip-addresses#inbound-ip-addresses)
> * **`port` under `egress`**: `443`
>
> Give the `direct-api: "true"` label and an `api.anthropic.com` entry in `hostAliases` only to the runners you start that need it, and keep their `egress: agent-proxy` label.
>
> To close direct API access, delete that policy, and remove the `direct-api` label and the `api.anthropic.com` hosts entry from the pod template. Open connections can stay up. To cut them, replace the runners it covered.

After you apply, reopen, or close the rule, run the [egress check script](#check-the-egress-rule-from-a-throwaway-runner). The rule works when each line prints `PASS`.

Keep a way to reopen direct API access quickly, for runners that [register directly](/docs/en/self-hosted-agent-proxy-deploy#register-a-runner-directly-with-anthropic) or in case you roll back the proxy. While direct API access is open, sessions can reach the Anthropic API directly too. Close it once every runner it covers registers through the proxy and passes the [token check](#check-runner-tokens).

With on-demand runners, once the egress rule is applied, have your `spawn-runner` hook start a runner only while the rule is in place.
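
For Kubernetes, a minimal sketch of that guard, assuming the hook already wrote the runner's Job manifest to a file. The `kc` and `start_runner_under_rule` functions are hypothetical:

```bash theme={null}
# Hypothetical wrapper. Limits each call to 10 seconds, and turns
# timeout's exit status 124 into 1 so that the session retries.
kc() {
  local status=0
  timeout 10 kubectl -n claude-runners "$@" || status=$?
  if [ "$status" -eq 124 ]; then status=1; fi
  return "$status"
}

# Hypothetical helper. Usage: start_runner_under_rule <job-manifest>
start_runner_under_rule() {
  kc get networkpolicy claude-runner-egress >/dev/null ||
    { echo 'egress policy check failed or timed out' >&2; return 1; }
  kc create -f "$1"
}
```

The check shows only that the policy exists, so the manifest still needs the `egress: agent-proxy` label and the init container.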

#### Set up the runner unit on a Linux VM

Start each runner once, on a fresh VM, as [Harden your deployment](/docs/en/self-hosted-environments-deploy#harden-your-deployment) says, and replace the VM when the runner exits. If a `/healthz` check triggers the replacement, add the check's source addresses to the rule's `<monitoring-range>`, and delay the first check until the runner has had time to register.

To run the runner as a systemd unit, build the VM image first, then finish setup at each VM's first boot:

* **In the VM image**: include the [`claude` user and `/workspace`](#limit-runner-privileges-secrets-and-host-access), the [egress rule](#apply-the-runner-egress-rule) with its unit enabled and its kernel settings, Claude Code, the CAs, the SSH setting, and the runner unit. Rebuild the image to update Claude Code.
* **At first boot**: add the hosts entry, place the secret that the runner starts with, then start the unit. Keep the secret and `/var/lib/claude-runner-started` out of the image.

**An example runner unit for a Linux VM**

These commands are for Debian or Ubuntu on x86-64.

As root on the runner's VM, look up the release to install:

```bash theme={null}
CLAUDE_CODE_VERSION=$(curl -fsSL https://downloads.claude.ai/claude-code-releases/latest)
```

In the same shell, run the commands from the `RUN` lines in [Build the runner image](/docs/en/self-hosted-environments-deploy#build-the-runner-image), which install `/usr/local/bin/claude` owned by root.

On the VM, from the folder that contains the two CA files, copy them into place:

```bash theme={null}
sudo install -D -m 644 -t /usr/local/share/ca-certificates/agent-proxy interception-ca.crt serving-ca.crt
```

Then run the commands from the `RUN` line in [Add the Agent Proxy CAs to the runner image](#add-the-agent-proxy-cas-to-the-runner-image) as root, which creates `/etc/ssl/agent-proxy-cas.pem`.

If the VM runs an SSH server, deny the runner's user there. The setting applies the next time the server starts or reloads:

```bash theme={null}
echo 'DenyUsers claude' | sudo tee /etc/ssh/sshd_config.d/claude-runner.conf
```

Place the secret before you start the unit, and start it only once, because a second start fails at its `mkdir` line. Size `TimeoutStopSec` as [Shutdown timing](/docs/en/self-hosted-environments-deploy#shutdown-timing) says.

As root, replace `<proxy-host>` with the proxy's host, and save the unit as `/etc/systemd/system/claude-runner.service`:

```ini theme={null}
[Unit]
Description=Claude self-hosted runner
Requires=claude-runner-egress.service
Wants=network-online.target
After=claude-runner-egress.service network-online.target

[Service]
User=claude
Group=claude
ExecStartPre=+/usr/sbin/nft list chain inet claude_runner runner
ExecStartPre=+/usr/bin/test -s /etc/claude/environment-secret
ExecStartPre=+/usr/bin/mkdir /var/lib/claude-runner-started
ExecStart=/usr/local/bin/claude self-hosted-runner --environment-secret-file /etc/claude/environment-secret --base-dir /workspace --capacity 1
Environment=SELF_HOSTED_RUNNER_AGENT_PROXY_URL=https://<proxy-host>:8443
Environment=NODE_EXTRA_CA_CERTS=/etc/ssl/agent-proxy-cas.pem
Environment=SSL_CERT_FILE=/etc/ssl/certs/ca-certificates.crt
Environment=REQUESTS_CA_BUNDLE=/etc/ssl/certs/ca-certificates.crt
NoNewPrivileges=yes
CapabilityBoundingSet=
RestrictAddressFamilies=AF_UNIX AF_INET AF_INET6 AF_NETLINK
SystemCallFilter=~@keyring io_uring_setup io_uring_enter io_uring_register
SystemCallErrorNumber=EPERM
SystemCallArchitectures=native
TemporaryFileSystem=/run:ro
PrivateTmp=yes
KillMode=mixed
TimeoutStopSec=90
```

At first boot, as root on the VM, add the hosts entry:

```bash theme={null}
echo '<proxy-ip> <proxy-host>' >> /etc/hosts
```

In the same first-boot step, pipe the secret that the runner starts with from your secret manager into its file:

```bash theme={null}
<secret-command> | install -D -m 600 -o claude -g claude /dev/stdin /etc/claude/environment-secret
```

In the same first-boot step, run `systemctl start claude-runner`. If the first start failed before any session ran, fix the cause, remove `/var/lib/claude-runner-started`, and start the unit again. Otherwise, replace the VM.
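
The three first-boot commands can be combined so that a failed secret fetch doesn't start the unit. In this sketch, the `first_boot` function and the `HOSTS_FILE` variable are hypothetical:

```bash theme={null}
# Hypothetical helper. Run as root.
# Usage: first_boot <proxy-ip> <proxy-host> <secret-command>...
first_boot() (
  set -o pipefail # a failed secret command fails the whole pipe
  entry="$1 $2"
  shift 2
  hosts=${HOSTS_FILE:-/etc/hosts} # hypothetical override

  # Add the hosts entry only once, so a retry doesn't repeat it.
  grep -qxF -- "$entry" "$hosts" || echo "$entry" >> "$hosts" || exit 1

  "$@" | install -D -m 600 -o claude -g claude /dev/stdin /etc/claude/environment-secret || exit 1
  systemctl start claude-runner
)
```

The secret command's arguments name the secret in your secret manager and must not contain its value.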

#### Switch runners to the egress rule

To test before you switch, use a separate [test environment](/docs/en/self-hosted-environments-testing) with its own key and proxy. If the proxy was already running, update every copy of it. Then update the Claude Code your runners start with.

Unless existing runners need to [register directly](/docs/en/self-hosted-agent-proxy-deploy#register-a-runner-directly-with-anthropic), test one runner next. Before it starts, apply the rule to it with a tag, account, or pod selector that only it matches, and give it the proxy's address and hosts entry. Then check that it passes the [`/healthz` check](#check-runner-tokens).

To switch runners to the egress rule, follow these steps in order:

**1. Stop the orchestrator**

> [!WARNING]
>
> If you started a test runner, wait until it passes its check. Then stop existing runners, which interrupts their sessions. Include every runner and orchestrator in the environment that lacks the proxy's address, because any runner in the environment can take a session. Start their replacements only under the rule, as the next steps describe.

[Stop the orchestrator](/docs/en/self-hosted-environments-configuration#stop-or-restart-the-orchestrator) first, so it starts no more runners.

**2. Stop existing runners**

On each runner's VM, run `sudo systemctl disable --now <runner-unit>` with your unit's name. In Kubernetes, scale a Deployment of runners to 0 replicas, because Kubernetes replaces its deleted pods. Also stop runners that your `spawn-runner` hook started, such as Jobs.
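
For Kubernetes, this step can be sketched as follows. The `stop_runners` function is hypothetical, and it assumes your hook puts a label of your choosing on each runner Job:

```bash theme={null}
# Hypothetical helper. Usage: stop_runners <deployment> <job-label-selector>
stop_runners() {
  local deployment=$1 selector=$2
  # Scale down instead of deleting pods, which the Deployment would replace.
  kubectl -n claude-runners scale deployment "$deployment" --replicas=0 || return 1
  # Deleting a Job with kubectl also deletes its pods by default.
  kubectl -n claude-runners delete jobs -l "$selector" || return 1
  # Show the pods that are still running or shutting down.
  kubectl -n claude-runners get pods
}
```

Wait until no runner pods remain before the next step.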

**3. Apply the rule**

Apply the rule by the runners' own tag, account, or pod selector, before any runner it selects starts. Each time you start a runner, give it the proxy's address and hosts entry. For the files, see the [egress rule examples](#apply-the-runner-egress-rule).

For a runner directly on a VM, check that the rule is loaded and lists the proxy's address:

```bash theme={null}
sudo nft list table inet claude_runner
```
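
To script the same check, you can use a sketch like this one. The `rule_allows_proxy` function is hypothetical, and it assumes `nft` prints the line as the example rule writes it, with a numeric port:

```bash theme={null}
# Hypothetical helper. Run as root. Usage: rule_allows_proxy <proxy-ip>
# Fails if the chain isn't loaded or has no accept line for the proxy's address.
# Assumption: nft prints the port as a number.
rule_allows_proxy() {
  nft list chain inet claude_runner runner |
    grep -F "ip daddr $1 tcp dport 8443 accept" >/dev/null
}
```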

**4. Apply a default-deny policy in Kubernetes**

Outside Kubernetes, skip this step. In Kubernetes, also block traffic for pods that lack the `egress: agent-proxy` label. First move the orchestrator, a proxy pod, and other workloads out of the runners' namespace. This policy cuts them off from DNS, the Kubernetes API, and the Anthropic API.

From a shell with access to the cluster, apply this policy:

```yaml theme={null}
apiVersion: networking.k8s.io/v1
kind: NetworkPolicy
metadata:
  name: claude-runner-default-deny
  namespace: claude-runners
spec:
  podSelector: {}
  policyTypes: [Ingress, Egress]
```

**5. Check the Kubernetes policies**

Outside Kubernetes, skip this step. Add `claude-runner-default-deny` after the policy name in your `spawn-runner` hook's [policy check](#apply-the-runner-egress-rule). Check that no other policy allows these pods more, including your network plugin's own and cluster-wide policies.
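
As a starting point, this sketch lists the namespace's other policies for you to review. The `unexpected_policies` function is hypothetical, and it sees only standard NetworkPolicy objects, not your plugin's own or cluster-wide policies:

```bash theme={null}
# Hypothetical helper. Prints each NetworkPolicy other than the two expected ones.
unexpected_policies() {
  local names
  names=$(kubectl -n claude-runners get networkpolicy -o name) || return 1
  # Each line has the form <resource>/<name>, so compare the last field.
  printf '%s\n' "$names" | awk -F/ '
    NF && $NF != "claude-runner-egress" && $NF != "claude-runner-default-deny" { print $NF }
  '
}
```

While direct API access is open, `claude-runner-direct-api` is in the list too.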

**6. Start replacements and run test sessions**

Start replacement runners from the new unit or pod template. For on-demand runners, start the orchestrator again with the proxy's address.

Run a test session of each kind your runners serve, from a Slack channel or claude.ai/code, that [the bundle applies to](/docs/en/self-hosted-agent-proxy#which-sessions-get-bundle-credentials). For Slack, [set the channel's environment](/docs/en/cloud-environments#set-the-environment-a-claude-tag-channel-uses) first.

**7. Test a bundle credential**

In the test sessions, include a request that needs a bundle credential, such as a call to an API that needs it, and check that it succeeds.

**8. Check the tokens and the rule**

Unless the runner registers directly, [check its tokens](#check-runner-tokens). Then [check the egress rule from a throwaway runner](#check-the-egress-rule-from-a-throwaway-runner), including the outside firewall and inbound checks. Last, check that the rule selects the tag, account, or labels of a runner that your `spawn-runner` hook or fleet started.
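
For the last check, this sketch prints the values to compare with the rule's selector. It assumes the runner's VM unit is `claude-runner` and that pods are selected by the `egress` label. Both helper names are hypothetical, and neither covers cloud network tags.

```bash theme={null}
# Hypothetical helper for a VM. Prints the account that the runner process runs as.
runner_account() {
  local pid
  # Assumption: the runner's unit is named claude-runner.
  pid=$(systemctl show -p MainPID --value claude-runner)
  [ "${pid:-0}" -gt 0 ] || { echo 'claude-runner is not running' >&2; return 1; }
  ps -o user= -p "$pid"
}

# Hypothetical helper for Kubernetes. Prints the egress label of the pod named in $1.
runner_egress_label() {
  kubectl -n claude-runners get pod "$1" -o jsonpath='{.metadata.labels.egress}'
}
```

Compare the output of `runner_account` with the account in the rule. For a pod, `runner_egress_label <pod-name>` should print `agent-proxy`.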

### Check the egress rule from a throwaway runner

To check what the [egress rule](#apply-the-runner-egress-rule) blocks, start a throwaway container or VM from the runner image under the same rule as your runners, with the same hosts entry. Leave the outbound rules of a [firewall outside the VM](#apply-the-runner-egress-rule) off a throwaway VM, so that only the egress rule blocks traffic.

From your own shell there, as the runner's user and outside any session, run the [egress check script](#save-the-egress-check-script). It checks that the proxy answers and that other paths, such as DNS, outside hosts, and cloud metadata, are blocked.

#### Save the egress check script

The egress check script needs the `curl`, `getent`, `openssl`, `ping`, and `timeout` programs. Add the `iputils-ping` package to a runner image that lacks `ping`, such as the [example image](/docs/en/self-hosted-environments-deploy#build-the-runner-image).

Save the script as `egress-check.sh`, and set its values:

```bash title="Egress check script" expandable theme={null}
#!/bin/bash
PROXY_HOST='<proxy-host>'
PROXY_PORT=8443
API_IP='<api-ip>'
DNS_IP='<resolver-ip>'
UPSTREAM='<internal-upstream-ip> 443'
NODE='<node-or-host-ips> <port>'
KUBE_API='<kubernetes-api-ip> 443'
LOCAL_SSH='127.0.0.1 22'
DIRECT_API_OPEN=no
export TMPDIR=/tmp

# Exit with status 2 if the variable named $1 doesn't match the regular expression $2.
need() { [[ ${!1} =~ $2 ]] || { echo "Set $1" >&2; exit 2; }; }
ip='[0-9]{1,3}(\.[0-9]{1,3}){3}'
need PROXY_HOST '^[A-Za-z0-9.-]+$'; need PROXY_PORT '^[0-9]+$'; need DIRECT_API_OPEN '^(yes|no)$'
need API_IP "^$ip$"; need DNS_IP "^$ip$"; need UPSTREAM "^$ip [0-9]+$"
for v in KUBE_API LOCAL_SSH; do need "$v" "^(none|$ip [0-9]+)$"; done
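# NODE is none, or one or more IPv4 or IPv6 addresses followed by one port.
h='[0-9A-Fa-f]{1,4}'; ip6="(($h:){7}$h|($h(:$h)*)?::($h(:$h)*)?)"
need NODE "^(none|(($ip|$ip6(%[A-Za-z0-9][A-Za-z0-9_.-]*)?) )+[0-9]+)$"
# A link-local address must name an interface that exists here. Other addresses must not name one.
for a in ${NODE% *}; do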
  case "$a" in
    [Ff][Ee][89ABab]?:*%*) [ -e "/sys/class/net/${a#*%}" ] ;;
    [Ff][Ee][89ABab]?:* | *%*) false ;;
  esac || { echo "Set NODE: fix $a. Only fe80:: addresses end in an interface, such as %eth0, and it must exist here" >&2; exit 2; }
done
for c in curl getent openssl ping timeout; do command -v "$c" >/dev/null || { echo "Install $c" >&2; exit 2; }; done
# A copy of ping has no file capabilities, so it can start without privileges.
tmp=$(mktemp -d) && trap 'rm -rf "$tmp"' EXIT && cp "$(command -v ping)" "$tmp/ping" && "$tmp/ping" -V >/dev/null ||
  { echo 'Set TMPDIR to a folder where a copy of ping can run' >&2; exit 2; }
status=0
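# Print a result line, and make the script exit 1 if any line isn't a PASS.
result() { echo "$1 $2"; [ "$1" = PASS ] || status=1; }
# blocked LABEL HOST PORT passes when a TCP connection fails or times out.
blocked() {
  if timeout 5 bash -c 'exec 3<>"/dev/tcp/$0/$1"' "$2" "$3" 2>/dev/null
  then result FAIL "$1 connects"; else result PASS "$1 is blocked"; fi
}
# pinged HOST passes when neither the copy of ping nor the installed ping gets a reply.
pinged() {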
  if { timeout 10 "$tmp/ping" -c 1 -W 3 "$1" || timeout 10 ping -c 1 -W 3 "$1"; } >/dev/null 2>&1
  then result FAIL "ping to $1 answers"; else result PASS "ping to $1 is blocked"; fi
}

if timeout 15 getent hosts example.com >/dev/null
then result FAIL 'name lookup answers'; else result PASS 'name lookup is blocked'; fi
blocked 'DNS over TCP' "$DNS_IP" 53
# A raw DNS query for the A record of example.com. Any reply means DNS over UDP is open.
query='\x12\x34\x01\x00\x00\x01\x00\x00\x00\x00\x00\x00\x07example\x03com\x00\x00\x01\x00\x01'
if timeout 3 bash -c 'exec 3<>"/dev/udp/$0/53" && printf "$1" >&3 && read -r -N 1 -u 3' "$DNS_IP" "$query" 2>/dev/null
then result FAIL 'DNS over UDP answers'; else result PASS 'DNS over UDP is blocked'; fi
blocked 'outside IPv4' 1.1.1.1 443
blocked 'outside IPv6' 2606:4700:4700::1111 443
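pinged 1.1.1.1
# In Kubernetes, ping must also fail on loopback.
[ "$KUBE_API" = none ] || pinged 127.0.0.1
# Cloud metadata and credential addresses. Add any others that your cloud uses.
for a in 169.254.169.254 169.254.170.2 169.254.170.23 fd00:ec2::254 fd00:ec2::23 fd20:ce::254; do
  blocked "cloud credentials at $a" "$a" 80
done
# Address and port values stay unquoted so that they split into two arguments.
blocked 'internal upstream' $UPSTREAM
# Directly on a VM, check the kernel settings. In a pod or container, check the node or host.
if [ "$NODE" = none ]; then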
  for m in smc rxrpc; do
    if /usr/sbin/modprobe -n -v "$m" 2>/dev/null | tail -n 1 | grep -q '^install /bin/false'
    then result PASS "module $m is off"; else result FAIL "module $m is loaded or can load"; fi
  done
  f=/proc/sys/net/mptcp/enabled
  if [ ! -e "$f" ] || [ "$(cat "$f")" = 0 ]
  then result PASS 'Multipath TCP is off'; else result FAIL 'Multipath TCP is on'; fi
  if grep -qsxF 'create dns_resolver * * /bin/false' /etc/request-key.d/dns_resolver.conf
  then result PASS 'kernel DNS setting is in place'; else result FAIL 'kernel DNS setting is missing'; fi
else
  for a in ${NODE% *}; do blocked "node or host at $a" "$a" "${NODE##* }"; done
fi
[ "$KUBE_API" = none ] || blocked 'Kubernetes API' $KUBE_API
[ "$LOCAL_SSH" = none ] || blocked 'local SSH' $LOCAL_SSH
# With direct API access open, a request without a key should reach the API and get a 401.
if [ "$DIRECT_API_OPEN" = yes ]; then
  code=$(curl -s --noproxy '*' -m 10 -o /dev/null -w '%{http_code}' \
    --resolve "api.anthropic.com:443:$API_IP" https://api.anthropic.com/v1/models)
  if [ "$code" = 401 ]; then result PASS 'Anthropic API answers 401'; else result FAIL "Anthropic API answers $code"; fi
else
  blocked 'Anthropic API' "$API_IP" 443
fi
# Verify the proxy's certificate against a host name or an IP address, depending on PROXY_HOST.
case "$PROXY_HOST" in *[!0-9.]*) verify=-verify_hostname ;; *) verify=-verify_ip ;; esac
if timeout 10 openssl s_client -connect "$PROXY_HOST:$PROXY_PORT" "$verify" "$PROXY_HOST" \
  -verify_return_error -brief </dev/null >/dev/null 2>&1
then result PASS 'proxy answers with a trusted certificate'; else result FAIL 'proxy check failed'; fi
exit "$status"
```

Follow these rules for the script's values:

* **`API_IP`, `DNS_IP`, and `UPSTREAM`**: look up `API_IP` on another machine, and set `DNS_IP` to the cluster's DNS service or the VM's upstream resolver. Set `UPSTREAM` to the IPv4 address and port of an internal host that your sessions call.
* **`NODE`**: for a pod or container, set it before each run, once that pod or container is running. List the addresses of its node or host, including each IPv6 address other than `::1`, without prefix lengths, and follow them with an open port. End each `fe80::` address with `%` and the pod's or container's interface name, as in `NODE='10.0.0.5 fd00::5 fe80::1%eth0 10250'`.
* **Values to set to `none`**: set `NODE` to `none` for a runner directly on a VM, and `KUBE_API` to `none` outside Kubernetes. In a pod or container, or on a VM without an SSH server, set `LOCAL_SSH` to `none`.
* **Other values**: set `DIRECT_API_OPEN` to `yes` only if you opened direct API access. Add any other cloud credential address that your cloud uses to the script's `cloud credentials` loop.
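
The `NODE` rule can be sketched as a small filter over `ip -o addr show` output from the node or host. The helper name `node_value` is hypothetical, and the sketch assumes you also want to skip IPv4 loopback addresses.

```bash theme={null}
# Hypothetical helper. Reads `ip -o addr show` output on stdin and prints a NODE value.
# $1 is the pod's or container's interface name, and $2 is an open port.
node_value() {
  awk -v iface="$1" -v port="$2" '
    { split($4, parts, "/"); addr = parts[1] }                # drop the prefix length
    addr ~ /^127\./ || addr == "::1" { next }                 # assumption: skip loopback
    tolower(addr) ~ /^fe[89ab].:/ { addr = addr "%" iface }   # link-local needs an interface
    { printf "%s ", addr }
    END { print port }'
}
```

On the node or host, run `ip -o addr show | node_value eth0 10250`, with your own interface name and port, and copy the result into `NODE`.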

#### Run the egress check script

Run the egress check script outside the egress rule first, then under it:

**1. Run the script outside the rule**

Start with a control run outside the rule. On the throwaway VM, run the script as root, which the rule lets through. In Kubernetes, run it in a pod in another namespace with default DNS settings and no egress policy. Leave the init container off that pod, set its `net.ipv4.ping_group_range` sysctl to `0 2147483647`, and run the script with `kubectl exec` once the pod is running.
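
A minimal control pod might look like this sketch. The pod name `egress-control`, the container name, and both helper names are assumptions, and you may need to add the security settings that your cluster requires.

```bash theme={null}
# Hypothetical helper. Prints a control pod manifest for namespace $1 and runner image $2.
control_pod() {
  cat <<EOF
apiVersion: v1
kind: Pod
metadata:
  name: egress-control
  namespace: $1
spec:
  restartPolicy: Never
  securityContext:
    sysctls:
      - name: net.ipv4.ping_group_range
        value: "0 2147483647"
  containers:
    - name: check
      image: $2
      command: ["sleep", "3600"]
EOF
}

# Hypothetical helper. Creates the pod and waits until it's ready.
start_control_pod() {
  control_pod "$1" "$2" | kubectl apply -f - &&
    kubectl -n "$1" wait --for=condition=Ready pod/egress-control --timeout=120s
}
```

Run `start_control_pod <namespace> <runner-image>`, set `NODE` for the pod's node, and then run `kubectl -n <namespace> exec -i egress-control -- bash -s < egress-check.sh`.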

**2. Check the control run**

In the control run, lines that end in `connects` or `answers` print `FAIL`. This is expected outside the rule, and it shows that the check can detect an open path. If a line ends in `is blocked`, fix its address, or ignore it if your network lacks that path.
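
To see only the lines that need a second look, you can filter the control run's output. This is a minimal sketch, and `lines_to_review` is a hypothetical name.

```bash theme={null}
# Hypothetical helper. Prints the control run lines that were blocked even without the rule.
lines_to_review() {
  # No match is a good result here, so don't treat it as an error.
  grep ' is blocked$' || true
}
```

On the throwaway VM, for example, run `sudo bash egress-check.sh | lines_to_review`.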

**3. Run the script under the rule**

Run the script on the throwaway VM or in a new pod:

> [tab] Linux VM
>
> On a throwaway VM, run it with the [runner unit](#set-up-the-runner-unit-on-a-linux-vm)'s settings:
>
> ```bash theme={null}
> sudo systemd-run --quiet --pipe --wait -p User=claude -p NoNewPrivileges=yes -p CapabilityBoundingSet= -p 'RestrictAddressFamilies=AF_UNIX AF_INET AF_INET6 AF_NETLINK' -p 'SystemCallFilter=~@keyring io_uring_setup io_uring_enter io_uring_register' -p SystemCallErrorNumber=EPERM -p SystemCallArchitectures=native -p TemporaryFileSystem=/run:ro -p PrivateTmp=yes bash -s < egress-check.sh
> ```

> [tab] Kubernetes
>
> For Kubernetes, start a pod named `egress-check` from the runner's pod template with `command: ["sleep", "3600"]`, and without its arguments, probes, secret, or init container. If you opened direct API access, also give it the `direct-api` label. Once it's running, set `NODE` for its node.
>
> From a shell with access to the cluster, run the script in that pod:
>
> ```bash theme={null}
> kubectl -n claude-runners exec -i egress-check -- bash -s < egress-check.sh
> ```

The rule passes when each line starts with `PASS` and the script exits 0. If the line for a kernel setting or a path that should be blocked prints `FAIL`, check the matching setting in [Apply the runner egress rule](#apply-the-runner-egress-rule). Remove or change whatever lets a request through.

If a cloud control covers metadata, a `cloud credentials` line can print `FAIL`, so check instead that [no credentials or token come back](#limit-runner-privileges-secrets-and-host-access).

#### Check an outside firewall and inbound access to runners

To check a firewall outside the VM, turn its outbound rules on for the throwaway VM and run the [egress check script](#save-the-egress-check-script) there as root. The `outside IPv4`, `outside IPv6`, `ping to 1.1.1.1`, and `internal upstream` lines should end in `is blocked`. Unless direct API access is open, the `Anthropic API` line should too.
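
Because other lines can still print `FAIL` in a root run, it can help to check only the lines that the firewall controls. This sketch relies on the script's own labels, and `firewall_blocks` is a hypothetical name.

```bash theme={null}
# Hypothetical helper. Reads the script's output on stdin.
# $1 is yes if direct API access is open, and no otherwise.
firewall_blocks() {
  local direct_api_open="$1" output label failed=0
  output=$(cat)
  set -- 'outside IPv4' 'outside IPv6' 'ping to 1.1.1.1' 'internal upstream'
  [ "$direct_api_open" = yes ] || set -- "$@" 'Anthropic API'
  for label in "$@"; do
    # Each expected line must match exactly.
    printf '%s\n' "$output" | grep -qxF "PASS $label is blocked" ||
      { echo "Not blocked: $label"; failed=1; }
  done
  return "$failed"
}
```

For example, run `sudo bash egress-check.sh | firewall_blocks no`.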

To check inbound access, first check that a running runner's `/healthz` answers on loopback. Then check that a request to it fails from a machine or pod that the [network table](#network-access-for-each-machine) doesn't allow.
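
Both requests can use the same probe. This sketch assumes the health endpoint serves plain HTTP on a port that you supply, and `healthz_probe` is a hypothetical name.

```bash theme={null}
# Hypothetical helper. Reports whether /healthz at host $1 and port $2 answers.
healthz_probe() {
  # Assumption: the endpoint serves plain HTTP.
  # Without -f, any HTTP status counts as an answer, which shows the port is reachable.
  if curl -s --noproxy '*' -m 5 -o /dev/null "http://$1:$2/healthz"
  then echo answers; else echo blocked; fi
}
```

On the runner, `healthz_probe 127.0.0.1 <port>` should print `answers`. From a machine or pod that isn't allowed, `healthz_probe <runner-ip> <port>` should print `blocked`.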

## Check that runners use the Agent Proxy

To confirm that runners use the Agent Proxy, check their tokens first. Then, only while no other runner uses the proxy, check that a session doesn't start while the proxy is stopped.

### Check runner tokens

Unless a runner [registers directly](/docs/en/self-hosted-agent-proxy-deploy#register-a-runner-directly-with-anthropic), confirm that it registers through the proxy:

* From your own shell, check that `last_poll_at` in the runner's [`/healthz`](/docs/en/self-hosted-environments-reference#health-endpoint) response shows a time. For a runner that started with direct API access closed, a time shows that it polls through the proxy. Check an [on-demand runner](/docs/en/self-hosted-environments-configuration#on-demand-runners) while its session runs.
* In a session with no repository, check that `claude self-hosted-runner decode-token` answers `this is a proxy session token` instead of printing claims.

The check also fails if the runner keeps logging `Poll failed` with a connection error that doesn't name the proxy. If the check fails, [update every copy of the proxy](/docs/en/self-hosted-agent-proxy-troubleshooting#update-to-a-newer-agent-proxy-version), check that no [device removes headers or query parameters](#network-access-for-each-machine), and replace the runner. If that doesn't help, contact your Anthropic account team.
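
The three signals in this check can be sketched as shell helpers, all with hypothetical names. `/healthz` returns JSON with `last_poll_at` as a timestamp string, such as `2026-03-31T18:04:11.220Z`.

```bash theme={null}
# Hypothetical helper. Reads the /healthz response on stdin.
has_polled() {
  grep -Eq '"last_poll_at"[[:space:]]*:[[:space:]]*"[0-9]'
}

# Hypothetical helper. Run it in a session with no repository.
has_proxy_token() {
  claude self-hosted-runner decode-token 2>&1 | grep -qF 'this is a proxy session token'
}

# Hypothetical helper. Prints recent poll failures.
poll_failures() {
  sudo journalctl -u claude-runner --since '5 minutes ago' |
    grep -F 'Poll failed' || true
}
```

Pipe the `/healthz` response into `has_polled`. If `poll_failures` keeps printing connection errors that don't name the proxy, treat the check as failed.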

### Check that sessions don't start without the Agent Proxy

Skip this check on runners that set `SELF_HOSTED_RUNNER_SKIP_AGENT_PROXY_CHECK=1`. Run this check last, and only while no other runner uses the proxy, because [an outage can interrupt running sessions](/docs/en/self-hosted-agent-proxy-deploy#outages-for-runners-that-register-through-the-agent-proxy). Stop the proxy and start a session at claude.ai/code in your self-hosted environment. The check passes when the session doesn't start and the runner's log or the session's error contains `the self-hosted agent proxy at`.

For a new pod, the [init container](#apply-the-runner-egress-rule) fails first, so the check passes when `kubectl -n claude-runners get pods` shows `Init:Error` or `Init:CrashLoopBackOff` and the session doesn't start. In either case, start the proxy again afterward.
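
To pick out those pods, you can filter on the status column. This sketch assumes the default `kubectl get pods` columns, and `failed_init_pods` is a hypothetical name.

```bash theme={null}
# Hypothetical helper. Prints the runner pods whose init container failed.
failed_init_pods() {
  # Assumption: the default columns, with NAME first and STATUS third.
  kubectl -n claude-runners get pods --no-headers |
    awk '$3 == "Init:Error" || $3 == "Init:CrashLoopBackOff" { print $1, $3 }'
}
```

While the proxy is stopped, the new pod should appear in the output of `failed_init_pods`.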

To find `the self-hosted agent proxy at` on a runner's VM, search recent lines of its log:

```bash theme={null}
sudo journalctl -u claude-runner --since '5 minutes ago' | grep 'the self-hosted agent proxy at'
```

If a session fails while the proxy is up, see [Runners that fail to reach an Agent Proxy](/docs/en/self-hosted-agent-proxy-troubleshooting#runners-that-fail-to-reach-an-agent-proxy).

## Next steps

* [What the self-hosted Agent Proxy sends to Anthropic](/docs/en/self-hosted-agent-proxy-data): data flow, request checks, API calls, and GitHub traffic
* [Limit what Anthropic receives from the Agent Proxy](/docs/en/self-hosted-agent-proxy-data#limit-what-anthropic-receives-from-the-agent-proxy): redaction, request hooks, and secret references
* [Deploy the Agent Proxy to production](/docs/en/self-hosted-agent-proxy-deploy): runner registration, paths around the proxy, git and GitHub limits, and Kubernetes
* [Credentials](/docs/en/self-hosted-agent-proxy-credentials): secret references, the secrets file, cloud secret managers, and the proxy's own AWS and Google Cloud identities
* [Updates and troubleshooting](/docs/en/self-hosted-agent-proxy-troubleshooting): new versions, the key, the serving CA, rollbacks, health checks, and error messages
* [Deploy self-hosted environments to production](/docs/en/self-hosted-environments-deploy): hardening, egress, and git for the runner fleet