# Update and troubleshoot the self-hosted Agent Proxy
Source: https://code.claude.com/docs/en/self-hosted-agent-proxy-troubleshooting

Update or roll back the self-hosted Agent Proxy, respond to a leaked key or exposed machine, and look up the errors the proxy shows.

Update a running [self-hosted Agent Proxy](/docs/en/self-hosted-agent-proxy), replace its Agent Proxy key or its serving certificate authority (CA), or roll back an update. To handle an incident, go to [Respond to a leaked Agent Proxy key](#respond-to-a-leaked-agent-proxy-key) or [Respond to an exposed Agent Proxy machine](#respond-to-an-exposed-agent-proxy-machine). If the proxy, a runner, or a session fails, see [Troubleshoot the self-hosted Agent Proxy](#troubleshoot-the-self-hosted-agent-proxy).

## Update the Agent Proxy or replace its key

To update the Agent Proxy, update its Claude Code. Each Claude Code version pins one proxy version and its SHA-256, downloads that version when it's missing, and refuses one whose hash differs. The proxy changes version only when it restarts.

First [check whether to update the proxy in place](#check-whether-to-update-the-agent-proxy-in-place). Then [update to a newer version](#update-to-a-newer-agent-proxy-version) or [replace the Agent Proxy key](#replace-the-agent-proxy-key). Don't move the proxy to an older Claude Code, except to [roll back](#roll-back-an-agent-proxy-update).

> [!WARNING]
>
> If your [secrets file](/docs/en/self-hosted-agent-proxy-credentials#secrets-file-entries) has an `identity:` entry, a newer proxy can allow cloud calls that your current one refuses, AWS writes and secret reads included. Before you update in place or set up a new proxy, limit the entry's hosts and the grants of the proxy's cloud identity to what the proxy and sessions need. Also set the variable that [blocks dangerous cloud calls](/docs/en/self-hosted-agent-proxy-credentials#block-dangerous-cloud-calls-from-the-proxy%E2%80%99s-identity).

## Check whether to update the Agent Proxy in place

Update an Agent Proxy in place, keeping its account, key path, settings, and CAs, only when it meets these conditions:

* Only root and the proxy's account can change the proxy's program, settings, and [request hooks](/docs/en/self-hosted-agent-proxy-hooks#request-hooks). If another non-root account controls the proxy, don't give the proxy a new Agent Proxy key either.
* Its account is a non-root account that serves the proxy alone. The account has no `sudo` access and no group that gives root, including through `Group=` or `SupplementaryGroups=` in the [unit](/docs/en/self-hosted-agent-proxy-setup#write-the-agent-proxy-service), the proxy's systemd service file.
* Its unit and drop-ins run nothing as root. Look for `PermissionsStartOnly` and an `Exec` prefix that contains `+` or `!`.

Otherwise, [set up a new proxy](/docs/en/self-hosted-agent-proxy-setup#set-up-the-self-hosted-agent-proxy) on a machine of its own. Unless the old proxy [may be exposed](#respond-to-an-exposed-agent-proxy-machine), keep it running, with its account, files, and key, until a runner's session has worked through the new one.
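
To help with the check that the unit runs nothing as root, here is a minimal sketch that flags the settings to look for. The helper name `find_root_settings` is hypothetical, and the pattern reads only the first command on each `Exec` line, so also read the unit yourself:

```bash
# Hypothetical helper: read unit text on stdin and print, with line numbers,
# each PermissionsStartOnly line and each Exec line whose prefix has + or !.
find_root_settings() {
  grep -nE '^[[:space:]]*(PermissionsStartOnly[[:space:]]*=|Exec[A-Za-z]*[[:space:]]*=[[:space:]]*[-@:|]*[+!])'
}
```

Run it as `systemctl cat agent-proxy | find_root_settings`. `systemctl cat` prints the unit together with its drop-ins.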

## Update to a newer Agent Proxy version

Update every copy of the proxy before you update its runners. If your secrets file has an `identity:` entry, [limit its cloud access](#update-the-agent-proxy-or-replace-its-key) before you start.

In Kubernetes, roll out a new proxy image with the new Claude Code, and [wait for the rollout](/docs/en/self-hosted-agent-proxy-deploy#wait-for-an-agent-proxy-rollout-to-finish).

To update a runner, replace it with one that has the new Claude Code, then [check that it uses the proxy](/docs/en/self-hosted-agent-proxy-setup#check-that-runners-use-the-agent-proxy). Replacing a running runner interrupts its sessions.

On the proxy's VM, run these commands in your own terminal, from your own login. They run the `claude` in the unit's `ExecStart` as the proxy's account, so use your unit's account and path:

**1. Record the current version**

Print the version. For a rollback, record it along with the unit, settings, request hook, and file owners and modes:

```bash theme={null}
sudo -u agent-proxy -H /var/lib/agent-proxy/.local/bin/claude --version
```

As root, keep copies of the unit, its drop-ins, and any hooks folder or `EnvironmentFile=` file it names, in a folder that only root can read or write. Omit the key and CA files.
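
One way to make those copies is this sketch, which assumes GNU `cp` and `stat` and a root shell. The helper name `save_rollback_record` and the file name `owners-and-modes.txt` are hypothetical:

```bash
# Hypothetical helper: copy the given paths into a private folder and
# record each path's owner, group, and mode.
save_rollback_record() {
  local dest="$1"
  shift
  # Mode 700: only the folder's owner (root, in a root shell) can use it.
  install -d -m 700 "$dest" || return 1
  # --parents keeps each path's folders, so the copy shows where it came from.
  cp -a --parents -- "$@" "$dest"/ || return 1
  # owners-and-modes.txt is a hypothetical name for the record.
  find "$@" -exec stat -c '%U:%G %a %n' {} + > "$dest/owners-and-modes.txt"
}
```

For example, run `save_rollback_record /root/agent-proxy-rollback /etc/systemd/system/agent-proxy.service`, where both paths are assumptions. Add the drop-in folder, hooks folder, and environment file as further arguments. Don't pass a folder that holds the key or CA files.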

**2. Update Claude Code**

Update the proxy account's Claude Code:

```bash theme={null}
sudo -u agent-proxy -H /var/lib/agent-proxy/.local/bin/claude update
```

It prints `Successfully updated from` with the old and new versions.

**3. Download the new proxy version**

Use the same key file and corporate egress proxy settings as for [`doctor`](#health-checks-for-the-agent-proxy). If the unit sets the `XDG_DATA_HOME` environment variable, add `env XDG_DATA_HOME=<path>` after `-H`, here and for `doctor`.

Download the proxy version that the new Claude Code pins:

```bash theme={null}
sudo -u agent-proxy -H /var/lib/agent-proxy/.local/bin/claude self-hosted-agent-proxy download --key-file /etc/agent-proxy/agent-proxy-key
```

It prints `downloaded` or `already cached:`. The running proxy keeps its version until it restarts.
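
To keep `download` and `doctor` on the same `XDG_DATA_HOME` as the unit, you could wrap the call. This is a minimal sketch that uses the account and path from the commands on this page. The names `as_proxy` and `PROXY_XDG_DATA_HOME` are hypothetical:

```bash
# Hypothetical helper: run the proxy account's claude with the given arguments.
# PROXY_XDG_DATA_HOME (hypothetical) holds the unit's XDG_DATA_HOME, if it sets one.
as_proxy() {
  local claude=/var/lib/agent-proxy/.local/bin/claude
  if [ -n "${PROXY_XDG_DATA_HOME:-}" ]; then
    # env sets the variable for claude after sudo switches accounts.
    sudo -u agent-proxy -H env XDG_DATA_HOME="$PROXY_XDG_DATA_HOME" "$claude" "$@"
  else
    sudo -u agent-proxy -H "$claude" "$@"
  fi
}
```

For example, run `as_proxy self-hosted-agent-proxy download --key-file /etc/agent-proxy/agent-proxy-key`.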

**4. Restart and check the proxy**

A runner that starts during the restart can fail to register and exit. If the proxy stays down [longer than a runner's lease](/docs/en/self-hosted-agent-proxy-deploy#outages-for-runners-that-register-through-the-agent-proxy), the runner can exit and interrupt its sessions.

On the proxy's VM, restart the proxy:

```bash theme={null}
sudo systemctl restart agent-proxy
```

Check that this `/readyz` request prints `200` within about 30 seconds:

```bash theme={null}
curl -s -o /dev/null -w '%{http_code}\n' http://127.0.0.1:8081/readyz
```
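
To avoid repeating the request by hand, you can poll until the proxy is ready. This is a minimal sketch; the helper name `wait_for_readyz`, the one-second interval, and the two-second request limit are assumptions:

```bash
# Hypothetical helper: poll /readyz until it answers 200 or the timeout
# (in seconds, default 30) passes.
wait_for_readyz() {
  local deadline code
  deadline=$(( $(date +%s) + ${1:-30} ))
  while :; do
    # curl prints 000 and fails while nothing is listening, so ignore its status.
    code=$(curl -s -o /dev/null -w '%{http_code}' --max-time 2 http://127.0.0.1:8081/readyz) || true
    if [ "$code" = "200" ]; then
      echo "ready"
      return 0
    fi
    if [ "$(date +%s)" -ge "$deadline" ]; then
      echo "not ready, last status: $code" >&2
      return 1
    fi
    sleep 1
  done
}
```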

Run `doctor`, and check that its `pinned version:`, `API:`, and `proxy on this machine` lines show a check mark:

```bash theme={null}
sudo -u agent-proxy -H /var/lib/agent-proxy/.local/bin/claude self-hosted-agent-proxy doctor --key-file /etc/agent-proxy/agent-proxy-key
```

If a check fails, see [Errors from the Agent Proxy](#errors-from-the-agent-proxy). Keep the old Claude Code and proxy version on disk until a runner's session has worked through the updated proxy.

If you use these features, check them after the update too:

* **A request hook**: repeat steps 4 and 5 of [Install a request hook](/docs/en/self-hosted-agent-proxy-hooks#install-a-request-hook).
* **[Anthropic-managed git](/docs/en/self-hosted-environments-deploy#use-the-anthropic-git-proxy)**: from a session, push to a throwaway branch.
* **Blocks on dangerous cloud calls**: look in the proxy's log for an [`agent_proxy_dangerous_cloud_calls_blocked` line](/docs/en/self-hosted-agent-proxy-credentials#block-dangerous-cloud-calls-from-the-proxy%E2%80%99s-identity) after the restart.
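
For the check on dangerous cloud calls, only a line written since the restart counts. This sketch assumes the proxy logs to standard error and systemd sends that output to the journal. The helper name `show_cloud_block_lines` is hypothetical:

```bash
# Hypothetical helper: print the block lines from the unit's current run only.
# Assumes the proxy's log reaches the systemd journal.
show_cloud_block_lines() {
  local id
  # systemd gives each start of a unit a new invocation ID.
  id=$(systemctl show --property=InvocationID --value agent-proxy) || return 2
  [ -n "$id" ] || return 2
  # grep fails when no line matches.
  sudo journalctl "_SYSTEMD_INVOCATION_ID=$id" --output=cat --no-pager |
    grep -F agent_proxy_dangerous_cloud_calls_blocked
}
```

If the unit sets `SELF_HOSTED_AGENT_PROXY_LOG_FILE`, search that file instead, and read only the lines written after the restart.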

If requests start to fail with a TLS error, a 502, or a 403, see [TLS failures with a new or updated Agent Proxy](#tls-failures-with-a-new-or-updated-agent-proxy).

## Replace the Agent Proxy key

If your Agent Proxy key may have leaked, follow [Respond to a leaked Agent Proxy key](#respond-to-a-leaked-agent-proxy-key). For a planned replacement, revoke the old key only after the new one is in place and the `API:` line of [`doctor`](#health-checks-for-the-agent-proxy) passes. Before you issue the new key, have the command or script that writes it ready, and confirm where it writes the key.

**1. Put the new key in place**

Follow the key rules for your platform:

> **Linux VM**
>
> Use the rules and key script in [Issue and place the Agent Proxy key](/docs/en/self-hosted-agent-proxy-setup#issue-and-place-the-agent-proxy-key), and write to the existing file.
>
> In your own terminal, start the script, then issue the key and paste it when the script asks for it:
>
> ```bash theme={null}
> sudo -u agent-proxy bash /usr/local/sbin/save-agent-proxy-key
> ```
>
> The script prints `Saved`. If the old key was already wrong, expired, or revoked, [restart the proxy](/docs/en/self-hosted-agent-proxy-deploy#outages-for-runners-that-register-through-the-agent-proxy) next.

> **Kubernetes**
>
> Confirm that the cluster still meets [both conditions for a proxy pod](/docs/en/self-hosted-agent-proxy-deploy#run-the-agent-proxy-in-a-kubernetes-pod). Put the key in a [new Secret](/docs/en/self-hosted-agent-proxy-deploy#place-an-agent-proxy-key-in-a-pod), point the pod at it, and roll out the changed pod spec. If the proxy stays down [longer than a runner's lease](/docs/en/self-hosted-agent-proxy-deploy#outages-for-runners-that-register-through-the-agent-proxy), the runner can exit and interrupt its sessions. [Wait for the rollout](/docs/en/self-hosted-agent-proxy-deploy#wait-for-an-agent-proxy-rollout-to-finish) before you check the key.

**2. Check the new key**

Run `doctor` as described in [Health checks for the Agent Proxy](#health-checks-for-the-agent-proxy). For example, on the proxy's VM:

```bash theme={null}
sudo -u agent-proxy -H /var/lib/agent-proxy/.local/bin/claude self-hosted-agent-proxy doctor --key-file /etc/agent-proxy/agent-proxy-key
```

Check that its `API:` line ends in `answered and took the agent proxy key`. If it doesn't, see [Errors from the Agent Proxy](#errors-from-the-agent-proxy).
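
If you script the replacement, you can make the revoke step depend on that line. This is a minimal sketch, assuming `doctor` prints the `API:` result on one line with no color codes after it. The helper name `api_line_passes` is hypothetical:

```bash
# Hypothetical helper: read doctor output on stdin, print the API: line, and
# succeed only when it ends in the success text.
# Assumes the result is on one line with nothing but spaces after it.
api_line_passes() {
  grep -E 'API:.*answered and took the agent proxy key[[:space:]]*$'
}
```

Append `2>&1 | api_line_passes` to the `doctor` command, and revoke the old key only if the pipeline succeeds.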

**3. Revoke the old key**

Revoke the old key in [**Organization settings > Cloud environments**](https://claude.ai/admin-settings/cloud-environments). On a VM, the proxy then normally switches to the new key without a restart. `/readyz` can answer 503 briefly while it does.

**4. Check that the proxy is ready**

On the proxy's machine, check that `/readyz` settles on `200`:

```bash theme={null}
curl -s -o /dev/null -w '%{http_code}\n' http://127.0.0.1:8081/readyz
```

For pods with `/readyz` as the readiness probe, you can [list the pods](/docs/en/self-hosted-agent-proxy-deploy#wait-for-an-agent-proxy-rollout-to-finish) instead. Two minutes after you revoke the old key, check that each pod is ready.
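
Because `/readyz` can keep answering 200 for up to 90 seconds after heartbeats start to fail, one early `200` may not show that the new key works. This sketch samples for about two minutes instead. The helper name `readyz_settled` and the 10-second interval are assumptions:

```bash
# Hypothetical helper: print the /readyz status every 10 seconds and succeed
# only if the last sample is 200. 13 samples leave 12 gaps, or 120 seconds.
readyz_settled() {
  local samples="${1:-13}" code="" n=0
  while [ "$n" -lt "$samples" ]; do
    if [ "$n" -gt 0 ]; then
      sleep 10
    fi
    code=$(curl -s -o /dev/null -w '%{http_code}' --max-time 2 http://127.0.0.1:8081/readyz) || true
    echo "$code"
    n=$((n + 1))
  done
  [ "$code" = "200" ]
}
```

A brief 503 in the middle of the output is consistent with the proxy switching keys.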

## Replace the serving CA of the Agent Proxy

To renew the listener certificate, replace the serving CA too. The [CA script](/docs/en/self-hosted-agent-proxy-setup#make-the-agent-proxy-cas-and-listener-certificate) deletes that CA's key, so the old CA can't sign a new certificate. Run the script with `DEST` set to a new folder, and delete that folder when you finish. To replace the serving CA, use only the new `serving-ca.crt`, `tls.crt`, and `tls.key`. To replace the interception CA, use only the new `interception-ca.pem` and `interception-ca.crt`.

A replacement of either CA must meet these conditions:

* **Trust first**: [add the new CA beside the old one on every runner and check its fingerprint](/docs/en/self-hosted-agent-proxy-setup#trust-the-cas-of-a-self-hosted-agent-proxy). Before you restart the proxy with the new files, replace running runners, which interrupts their sessions, so that each runner starts with both CAs.
* **A way back**: keep the old files until a session works through the proxy. Then delete them, and remove the old CA from the runners.
* **In a pod**: use the [pod's `DEST` and `OWNER` values](/docs/en/self-hosted-agent-proxy-deploy#requirements-for-the-agent-proxy-pod), put the new files in a [new Secret](/docs/en/self-hosted-agent-proxy-deploy#place-an-agent-proxy-key-in-a-pod), point the pod at it, and [wait for the rollout](/docs/en/self-hosted-agent-proxy-deploy#wait-for-an-agent-proxy-rollout-to-finish).
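
Before you distribute new serving files, you can check that they fit together. This is a minimal sketch, assuming OpenSSL 1.1.1 or later and PEM files. The helper name `check_new_serving_files` is hypothetical:

```bash
# Hypothetical helper: check the new serving files in the given folder.
check_new_serving_files() {
  local dir="$1"
  # Print the fingerprint to compare with the copy on each runner.
  openssl x509 -in "$dir/serving-ca.crt" -noout -fingerprint -sha256 || return 1
  # Confirm that the listener certificate chains to the new CA.
  openssl verify -CAfile "$dir/serving-ca.crt" "$dir/tls.crt" || return 1
  # Print the names in the certificate to compare with the proxy's address.
  openssl x509 -in "$dir/tls.crt" -noout -ext subjectAltName || return 1
  # Confirm that the private key matches the certificate's public key.
  if [ "$(openssl x509 -in "$dir/tls.crt" -noout -pubkey)" != "$(openssl pkey -in "$dir/tls.key" -pubout)" ]; then
    echo "tls.key does not match tls.crt" >&2
    return 1
  fi
}
```

Pass the folder that you set as `DEST`, from an account that can read `tls.key`.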

On a VM, set `PROXY_SAN` in the script to the address runners connect to. Once every runner trusts the new CA, follow these steps:

**1. Copy the new files**

As root, copy that CA's new files into `/etc/agent-proxy` with `cp -a --backup=simple --suffix=-old`, which keeps each old file with `-old` added to its name. Run the copy only once, because a second run overwrites the `-old` files and you lose the originals.
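
This sketch shows the copy for the serving CA with a guard against a second run. It assumes GNU `cp` and a root shell, and the helper name `install_serving_files` is hypothetical:

```bash
# Hypothetical helper: copy the new serving files from $1 into $2
# (default /etc/agent-proxy), keeping each old file as <name>-old.
install_serving_files() {
  local src="$1" dest="${2:-/etc/agent-proxy}" f
  for f in serving-ca.crt tls.crt tls.key; do
    if [ ! -f "$src/$f" ]; then
      echo "missing $src/$f" >&2
      return 1
    fi
    # An existing backup would be overwritten, so stop before copying anything.
    if [ -e "$dest/$f-old" ]; then
      echo "$dest/$f-old exists, not copying again" >&2
      return 1
    fi
  done
  cp -a --backup=simple --suffix=-old \
    "$src/serving-ca.crt" "$src/tls.crt" "$src/tls.key" "$dest/"
}
```

For the interception CA, use `interception-ca.pem` and `interception-ca.crt` in place of these three names.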

**2. Restart and check the proxy**

[Restart the proxy](/docs/en/self-hosted-agent-proxy-deploy#outages-for-runners-that-register-through-the-agent-proxy), and repeat the checks in [Start and check the Agent Proxy](/docs/en/self-hosted-agent-proxy-setup#start-and-check-the-agent-proxy). To go back, rename each `-old` file over the new one, and restart the proxy again.

Then delete the new folder, which still contains private keys.
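
Going back to the old files can be sketched as follows, assuming a root shell and that every `-old` file in the folder came from this replacement. The helper name `restore_old_files` is hypothetical:

```bash
# Hypothetical helper: rename each <name>-old file over <name>.
# Assumes all -old files in the folder belong to this replacement.
restore_old_files() {
  local dest="${1:-/etc/agent-proxy}" old
  for old in "$dest"/*-old; do
    # Skip the literal pattern that remains when nothing matches.
    [ -e "$old" ] || continue
    mv -f -- "$old" "${old%-old}" || return 1
  done
}
```

A rename within the same folder keeps each file's owner and mode. Restart the proxy afterward.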

If the proxy's address changes, repeat [Point runners at the Agent Proxy](/docs/en/self-hosted-agent-proxy-setup#point-runners-at-the-agent-proxy) with a certificate that names the new address.

## Respond to a leaked Agent Proxy key

If your Agent Proxy key may have leaked, revoke it first. Then replace it and the saved credentials that apply to sessions in its environment, whether in a [Claude Tag bundle](https://claude.com/docs/claude-tag/concepts/glossary#bundle) or added without one. If more than the key may be exposed, such as the proxy's other files, its Kubernetes Secrets, or its cloud identity, follow [Respond to an exposed Agent Proxy machine](#respond-to-an-exposed-agent-proxy-machine) instead.

**1. Revoke the leaked key**

Revoke the key in [**Organization settings > Cloud environments**](https://claude.ai/admin-settings/cloud-environments). Until the new key is in place, requests through the proxy can fail and [runners can exit](/docs/en/self-hosted-agent-proxy-deploy#outages-for-runners-that-register-through-the-agent-proxy).

**2. Put a new key in place**

Follow steps 1 and 2 of [Replace the Agent Proxy key](#replace-the-agent-proxy-key), then run the `/readyz` check in that section's step 4.

**3. Rotate saved credentials**

Find each [bundle that applies to sessions in the key's environment](/docs/en/self-hosted-agent-proxy#which-sessions-get-bundle-credentials), and each [connector added without a bundle](https://claude.com/docs/claude-tag/admins/attach-to-scope#add-a-single-connector-repository-plugin-or-skill) that reaches those sessions. For each secret and OAuth sign-in saved there, rotate it at the service that issued it. Then save the new value, or sign in again.

### Respond to an exposed Agent Proxy machine

If more than the Agent Proxy key may be exposed, such as the proxy's other files, Kubernetes Secrets, or cloud identity, treat everything the proxy had or saw as exposed. To replace the proxy, follow these steps:

**1. Cut off the old proxy**

Follow the [steps for a suspected compromise](/docs/en/self-hosted-environments-deploy#after-a-suspected-compromise) for each [environment secret](/docs/en/self-hosted-environments#key-concepts), but don't start new runners yet.

Then revoke the Agent Proxy key. Next, shut down the old proxy, and remove its cloud identity's access.

**2. Rotate credentials**

Rotate the credentials that the old proxy could read. Include bundle credentials, the credentials of each [connector added without a bundle](https://claude.com/docs/claude-tag/admins/attach-to-scope#add-a-single-connector-repository-plugin-or-skill), and sign-ins that [sessions sent through the proxy](/docs/en/self-hosted-agent-proxy-data#where-a-session%E2%80%99s-authorization-header-goes).

**3. Set up a new proxy**

Set up a new proxy on a new [VM](/docs/en/self-hosted-agent-proxy-setup#set-up-the-self-hosted-agent-proxy) or [pod](/docs/en/self-hosted-agent-proxy-deploy#run-the-agent-proxy-in-a-kubernetes-pod), with a new key, new CAs, and a new cloud identity if it needs one. Don't reuse the old proxy's files or backups. Apply your settings and [request hook](/docs/en/self-hosted-agent-proxy-hooks#request-hooks) again from copies kept off the old machine. Start new runners last, with the old CAs removed from them.

## Roll back an Agent Proxy update

Before you roll back, reopen the runners' [direct access to the Anthropic API](/docs/en/self-hosted-agent-proxy-deploy#runner-traffic-that-skips-the-agent-proxy). While it's open, sessions can reach the Anthropic API directly too. On runners that [register directly](/docs/en/self-hosted-agent-proxy-deploy#register-a-runner-directly-with-anthropic), sessions still go through the proxy, with tokens that also work without it. For when to close direct API access again, see [Apply the runner egress rule](/docs/en/self-hosted-agent-proxy-setup#apply-the-runner-egress-rule).

Check the record you made before the update against the proxy's machine as it is now. Then restore the recorded version, unit, settings, request hook, and file owners and modes together.

A rollback has these limits:

* **The version**: roll back to a version that Anthropic still offers for download. On a VM, download it before you stop the proxy, or use one that is still on the VM. A pod downloads the proxy when it starts.
* **The key files**: on a VM, keep the key, `interception-ca.pem`, and `tls.key` owned by the proxy's account at mode 600.
* **Redact settings**: with a [redact setting](/docs/en/self-hosted-agent-proxy-hooks#redact-or-strip-header-and-query-values) on, don't roll back to a version from before you set it, because an older proxy can ignore it and send the real values.
* **Blocks on dangerous cloud calls**: if the restore removes or changes the [variable for these blocks](/docs/en/self-hosted-agent-proxy-credentials#block-dangerous-cloud-calls-from-the-proxy%E2%80%99s-identity), set it again before restarting. An older proxy can ignore it, so rely on the permissions of the proxy's cloud identity and of [saved cloud credentials](/docs/en/self-hosted-agent-proxy#where-the-agent-proxy-gets-credentials) as the limit. Check the restarted proxy's log for a new `agent_proxy_dangerous_cloud_calls_blocked` line. Without one, those blocks are off.
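
The limit on key files can be checked with a short sketch that assumes GNU `stat`. The helper name `check_key_files` is hypothetical:

```bash
# Hypothetical helper: report each file that is not owned by $1 at mode 600.
check_key_files() {
  local owner="$1" failed=0 f actual
  shift
  for f in "$@"; do
    # %U is the owner's name and %a is the mode in octal.
    if ! actual=$(stat -c '%U %a' -- "$f"); then
      failed=1
    elif [ "$actual" != "$owner 600" ]; then
      echo "$f: expected $owner 600, found $actual"
      failed=1
    fi
  done
  return "$failed"
}
```

From a root shell, run `check_key_files agent-proxy /etc/agent-proxy/agent-proxy-key /etc/agent-proxy/interception-ca.pem /etc/agent-proxy/tls.key`, with your own account and paths.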

Restore the recorded version on a VM or in Kubernetes:

* **On a VM**: copy the saved files back, delete any drop-in added since the record, and run `sudo systemctl daemon-reload`. As the proxy's account, run `claude install <version>` with the version you recorded, then repeat steps 3 and 4 of the [update](#update-to-a-newer-agent-proxy-version).
* **In Kubernetes**: put the [previous image digest](/docs/en/self-hosted-agent-proxy-deploy#replicas-and-secrets-for-the-agent-proxy-pod) back in the Deployment, roll out the changed pod spec, and [wait for the rollout](/docs/en/self-hosted-agent-proxy-deploy#wait-for-an-agent-proxy-rollout-to-finish).
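
On a VM, the commands that follow the file restore can be sketched as one chain. This assumes the saved files are already back, added drop-ins are deleted, and the unit uses the account and paths shown on this page. The helper name `roll_back_vm` is hypothetical:

```bash
# Hypothetical helper: reinstall the recorded Claude Code version ($1),
# download the proxy version it pins, and restart the proxy.
roll_back_vm() {
  local version="${1:-}"
  local claude=/var/lib/agent-proxy/.local/bin/claude
  if [ -z "$version" ]; then
    echo "usage: roll_back_vm <version>" >&2
    return 2
  fi
  # Each command runs only if the one before it succeeded.
  sudo systemctl daemon-reload &&
    sudo -u agent-proxy -H "$claude" install "$version" &&
    sudo -u agent-proxy -H "$claude" self-hosted-agent-proxy download --key-file /etc/agent-proxy/agent-proxy-key &&
    sudo systemctl restart agent-proxy
}
```

The chain stops before the restart if the download fails, so the running proxy stays up. After the restart, run the `/readyz` and `doctor` checks.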

## Troubleshoot the self-hosted Agent Proxy

When the [self-hosted Agent Proxy](/docs/en/self-hosted-agent-proxy), a runner, or a session fails, start with the [health checks](#health-checks-for-the-agent-proxy), then search this page for the text of the error you saw. For errors on a runner that registers through the proxy, see [Errors on runners that register through the Agent Proxy](/docs/en/self-hosted-agent-proxy-deploy#errors-on-runners-that-register-through-the-agent-proxy).

## Health checks for the Agent Proxy

To see whether the Agent Proxy works, run these checks on the proxy's machine as the proxy's account:

* **Readiness**: `curl http://127.0.0.1:8081/readyz` answers 200 once Anthropic has accepted a [heartbeat](/docs/en/self-hosted-agent-proxy-data#calls-the-agent-proxy-makes-for-itself) from the proxy. It can keep answering 200 for up to 90 seconds after heartbeats start to fail. For a 503 that lasts, see [Errors from the Agent Proxy](#errors-from-the-agent-proxy).
* **`doctor`**: run `claude self-hosted-agent-proxy doctor` as the proxy's account, using the full path of that account's `claude`. If you run it from your own login instead, expect it to report failures. Set up `doctor` for where the proxy runs:
  * **On a VM**: when the unit sets `SELF_HOSTED_AGENT_PROXY_KEY_FILE`, pass the same path with `--key-file <path>`.
  * **On a VM behind a corporate egress proxy**: when the unit sets `HTTPS_PROXY` or `NO_PROXY`, also set the same values under `env` in the proxy account's `~/.claude/settings.json`, which `doctor` reads. Keep that file readable only by the proxy's account. Write the values in your own terminal and keep them off the command line, because an egress proxy URL can contain a password.
  * **In Kubernetes**: run `doctor` inside the proxy's container. Its update-host line fails when the pod can't reach `downloads.claude.ai`, which is expected.
* **Traffic**: the proxy's log is JSON lines on standard error or in the file that `SELF_HOSTED_AGENT_PROXY_LOG_FILE` names. Look for an `agent_proxy_forward_complete` line for each request that the proxy reads and finishes forwarding. The exceptions are [GitHub traffic that the proxy relays](/docs/en/self-hosted-agent-proxy-data#github-traffic-the-proxy-relays) and WebSocket connections to the Anthropic API.
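
For the traffic check, a count of forwarded requests by status can show a pattern such as repeated 401s. This is a minimal sketch, assuming `http_status` appears as a JSON key with a numeric value on the same log line. The helper name `count_forward_statuses` is hypothetical:

```bash
# Hypothetical helper: read log lines on stdin and print "<status> <count>".
# Assumes each matching line has an "http_status" key with a numeric value.
count_forward_statuses() {
  grep -F agent_proxy_forward_complete |
    sed -nE 's/.*"http_status": *"?([0-9]+).*/\1/p' |
    sort | uniq -c | awk '{ print $2, $1 }'
}
```

If the log goes to the systemd journal, run `sudo journalctl -u agent-proxy --output=cat | count_forward_statuses`. Otherwise, redirect the log file into it.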

### What often goes wrong with an Agent Proxy

Check your Agent Proxy setup for each of these problems:

* **Checks from the wrong machine**: check the Anthropic API and the Agent Proxy key from the proxy's machine, not your own computer. An environment's `allowed_source_cidrs` address list can limit the environment to the outbound addresses it names, such as the proxy's and an orchestrator's. To add an address, ask the organization admin who set the list, or contact your Anthropic account team.
* **A broad internal rule**: a rule that allows internal traffic can open the listener to the whole network. Limit it to the runners' real source range.

## Runners that fail to reach an Agent Proxy

Before each session, a runner with the proxy's address tries for 5 seconds to connect to the proxy and complete a TLS handshake, and fails the session if it can't. The message contains `reach the self-hosted agent proxy at`, the proxy's host and port, and the reason.

To fix the failure, run the checks for the reason in the message:

* **A connection failure**: check that the proxy is running, and that this runner resolves its host name and reaches its port. With no DNS, see [Switch runners to the egress rule](/docs/en/self-hosted-agent-proxy-setup#switch-runners-to-the-egress-rule).
* **A certificate or TLS handshake failure**: check that the port is the proxy's TLS port. Check that the listener certificate, `tls.crt`, or a [TLS terminator](/docs/en/self-hosted-agent-proxy-reference#tls-terminators-in-front-of-a-self-hosted-agent-proxy)'s certificate names the host in the proxy's address and is unexpired. Also check that the runner [trusts both CAs](/docs/en/self-hosted-agent-proxy-setup#trust-the-cas-of-a-self-hosted-agent-proxy).
* **This runner couldn't use its CA or client certificate files**: check that each file is valid PEM and that the client key matches the client certificate.

A runner that registers or polls through the proxy can log `on the way through the self-hosted agent proxy at` or `refused the connection (no readable reply)`. If it does, run the same checks.
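
To approximate the runner's check by hand, run a sketch like this one on the runner. It uses `openssl s_client` rather than the runner's own TLS code, so results can differ, and it assumes the proxy's address is a host name. The helper name `check_proxy_tls` is hypothetical:

```bash
# Hypothetical helper: resolve the proxy's host, then try a verified TLS
# handshake within 5 seconds. Arguments: host, port, serving CA file.
check_proxy_tls() {
  local host="$1" port="$2" ca_file="$3"
  if ! getent hosts "$host" > /dev/null; then
    echo "cannot resolve $host"
    return 1
  fi
  # -verify_return_error makes a certificate error end the handshake.
  if timeout 5 openssl s_client -connect "$host:$port" -servername "$host" \
      -CAfile "$ca_file" -verify_hostname "$host" -verify_return_error -brief < /dev/null; then
    echo "TLS handshake OK"
  else
    echo "connection or TLS handshake failed"
    return 1
  fi
}
```

For an IP address, skip the `getent` step, drop `-servername`, and use `-verify_ip` in place of `-verify_hostname`. If the runner has a client certificate, add `-cert` and `-key`.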

### Sessions that stay queued after an Agent Proxy outage

On a small [fixed fleet](/docs/en/self-hosted-environments-deploy#scale-the-fleet), sessions can stay queued once every runner has failed them. Bring the proxy back or fix the certificates first, then replace a runner.

## Errors from the Agent Proxy

For errors during setup, start with [If Agent Proxy setup fails](#if-agent-proxy-setup-fails). The Agent Proxy or a session behind it can fail with these errors:

* **An Agent Proxy key that's wrong, expired, or revoked**: Anthropic refuses it, and `/readyz` answers 503. If the key may have leaked, follow [Respond to a leaked Agent Proxy key](#respond-to-a-leaked-agent-proxy-key). Otherwise, follow [Replace the Agent Proxy key](#replace-the-agent-proxy-key), then restart the proxy.
* **`is not available for organizations with restricted compliance settings`**: your organization's compliance settings don't allow the proxy, for example when your organization has [HIPAA enabled](/docs/en/legal-and-compliance#healthcare-compliance-baa), [customer-managed encryption keys](https://platform.claude.com/docs/en/manage-claude/cmek) (CMEK), or [FERPA settings](/docs/en/self-hosted-agent-proxy#bundle-and-compliance-limits-of-the-agent-proxy). Contact your Anthropic account team.
* **An error that says the proxy's version `is no longer supported`**: Anthropic no longer serves that version of the proxy. Update the proxy, as [Update the Agent Proxy or replace its key](#update-the-agent-proxy-or-replace-its-key) says.

### Agent Proxy heartbeats refused with status 401 or 403

When `/readyz` answers 503 and the proxy's log shows heartbeats refused with status 401 or 403, find the cause with `doctor`. Run `claude self-hosted-agent-proxy doctor` as [Health checks for the Agent Proxy](#health-checks-for-the-agent-proxy) says, and read its `API:` line. If the line passes, contact your Anthropic account team.

If the line fails, apply the fix for its message. For `refused to trade the agent proxy key`, go by the reason after `deleted or different environment:`, because the text before it lists several causes:

* **The key is wrong, expired, revoked, or not recognized**: the line says `refused the agent proxy key` or `this key doesn't match our records`. It can also say `refused to trade the agent proxy key`, with a revoked key or token or an unrecognized key as the reason. Follow [Replace the Agent Proxy key](#replace-the-agent-proxy-key), then restart the proxy.
* **An address that the environment doesn't allow**: ask the organization admin who set the environment's [address list](#what-often-goes-wrong-with-an-agent-proxy) to add the proxy's outbound address.
* **An IP address outside the organization's `allowed range`**: add the proxy's outbound address to your organization's [IP allowlist](/docs/en/self-hosted-environments-deploy#harden-your-deployment).
* **Anything else**: check that the proxy's machine reaches the Anthropic API, wait, then run `doctor` again. If it still fails, contact your Anthropic account team.
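
To isolate the reason in a `refused to trade the agent proxy key` message, you can cut the text before it. This is a minimal sketch, assuming the reason is on the same line as the marker text. The helper name `trade_refusal_reason` is hypothetical:

```bash
# Hypothetical helper: read doctor output on stdin and print only the text
# after the marker. Prints nothing when no line has the marker.
trade_refusal_reason() {
  sed -n 's/.*deleted or different environment:[[:space:]]*//p'
}
```

Append `2>&1 | trade_refusal_reason` to the `doctor` command.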

### Errors on requests through the Agent Proxy

When a session's requests fail or don't reach the Agent Proxy, check for these symptoms:

* **`proxy unavailable: the Anthropic API could not be reached`**: check that the proxy's machine reaches the Anthropic API, and that no [device removes headers or query parameters](/docs/en/self-hosted-agent-proxy-setup#network-access-for-each-machine). Then read `doctor`'s `API:` line as [Agent Proxy heartbeats refused with status 401 or 403](#agent-proxy-heartbeats-refused-with-status-401-or-403) says.
  * **High request load**: Anthropic can refuse the proxy's calls when sessions behind your proxies send an unusually high number of requests, such as when a session is stuck in a loop. Stop that session.
* **The proxy's log shows nothing for a test session**: check the runner's Claude Code version, and any `claude` that a wrapper script or [lifecycle hook](/docs/en/self-hosted-environments-configuration#lifecycle-hooks) starts. With a `claude` that doesn't support the Agent Proxy, or a wrapper that doesn't pass the runner's environment through, sessions can connect directly. Update each `claude`, have each wrapper pass the runner's environment through, and [apply the runner egress rule](/docs/en/self-hosted-agent-proxy-setup#apply-the-runner-egress-rule).

#### Claude API errors for programs in a session

Claude API calls from a program in a session can fail with these errors:

* **A 403 that says `Access restricted by network policy. Contact IT Administrator.`**: one cause is a program in the session that calls the Claude API with another organization's key. See [Allow API keys from other organizations through the Agent Proxy](/docs/en/self-hosted-agent-proxy-reference#allow-api-keys-from-other-organizations-through-the-agent-proxy).
* **A 400 whose message starts with `Requests sent from a sandbox with restricted network access`**: one cause is a program in the session that calls the Claude API with its own API key and uses web fetch, URL sources, or MCP servers. [Allowing the key's organization](/docs/en/self-hosted-agent-proxy-reference#allow-api-keys-from-other-organizations-through-the-agent-proxy) doesn't allow these features, so run the program outside the session.

#### OAuth and cloud call errors behind the Agent Proxy

A session's requests that use an OAuth 2.0 credential or call a cloud API can fail with these errors:

* **Repeated 401s from a host whose credential uses OAuth 2.0 client credentials**: check that the proxy's machine reaches the token URL directly, and that the client secret is current.
* **A 403 whose body starts with `request refused by the agent proxy, not by Google:`**: one cause is a call with a Google Cloud service account key. The proxy sends the key's access token only on some Cloud Storage JSON API and BigQuery calls. Read the rest of the body for the reason and what to do. Resumable uploads are refused, so set clients to upload in one request.
  * **Path prefix**: the key's path prefix must name the bucket or project and end in `/`, such as `/storage/v1/b/<bucket>/`. Uploads need their own prefix, such as `/upload/storage/v1/b/<bucket>/`. A prefix [doesn't limit the data that a BigQuery job reaches](/docs/en/self-hosted-agent-proxy-setup#limit-bigquery-jobs-that-use-a-service-account-key).
* **A 403 whose body includes `a call that its operator blocks` or `operator blocks S3 and Cloud Storage copies`**: the proxy's `SELF_HOSTED_AGENT_PROXY_BLOCK_DANGEROUS_CLOUD_CALLS` setting blocks that call. Use any alternative that the body names, or review [the types you block](/docs/en/self-hosted-agent-proxy-credentials#types-of-cloud-call-the-agent-proxy-can-block).
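
To see why the trailing `/` in a path prefix and the separate upload prefix matter, consider this sketch. It assumes a plain string prefix match, which may differ from the proxy's own matching. The helper name `matches_prefix` and the bucket names are hypothetical:

```bash
# Hypothetical helper: succeed when path $2 starts with prefix $1.
# Assumes a plain string match, not the proxy's own matching code.
matches_prefix() {
  case "$2" in
    "$1"*) return 0 ;;
    *) return 1 ;;
  esac
}

# Print the result for one prefix and path.
show_match() {
  if matches_prefix "$1" "$2"; then echo "match"; else echo "no match"; fi
}

# Without the slash, the prefix also covers a bucket with a longer name.
show_match /storage/v1/b/reports /storage/v1/b/reports-private/o   # match
show_match /storage/v1/b/reports/ /storage/v1/b/reports-private/o  # no match
# An upload path starts with /upload, so it needs its own prefix.
show_match /storage/v1/b/reports/ /upload/storage/v1/b/reports/o   # no match
```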

### Built-in session tool calls refused behind an Agent Proxy

An error with both `nothing was done` and `behind your organization's agent proxy` means Anthropic refused Claude's call to one of the [built-in session tools](/docs/en/self-hosted-environments-configuration#turn-off-built-in-session-tools). For example, Claude tried to start a session in an Anthropic-hosted environment. To start a session in another environment, start it yourself at claude.ai/code.

### TLS failures with a new or updated Agent Proxy

If requests through a new or updated proxy fail, one cause is the proxy's TLS key exchange. A program in a session, a server, a firewall, or a TLS-inspecting device can refuse it.

A refused key exchange can show up in these ways:

* **A 502 with `target TLS handshake failed`**: first rule out the [certificates the proxy trusts](/docs/en/self-hosted-agent-proxy-reference#certificates-the-agent-proxy-trusts).
* **A 403 from a host**: one cause is a firewall in front of the host. First check the request's credentials.
* **An `agent_proxy_mitm_handshake_failed` log line**: first check that the program [trusts the interception CA](/docs/en/self-hosted-agent-proxy-setup#trust-the-cas-of-a-self-hosted-agent-proxy).

To switch the whole proxy to the key exchange of its earlier releases, set the [`SELF_HOSTED_AGENT_PROXY_DISABLE_STRONG_TLS`](/docs/en/self-hosted-agent-proxy-reference#proxy-settings) environment variable to `true` on each copy of the proxy, and restart it. Then repeat the request that failed. Remove the variable and restart the proxy again if the request still fails, or once the program, server, or device accepts the default key exchange.
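
On a VM, one way to set the variable so that it's easy to remove is a systemd drop-in. This is a minimal sketch for a root shell. The helper name `write_tls_dropin` and the file name `tls-fallback.conf` are hypothetical, and the folder assumes the unit is `agent-proxy.service`:

```bash
# Hypothetical helper: write a drop-in that sets the variable for the unit.
write_tls_dropin() {
  local dir="${1:-/etc/systemd/system/agent-proxy.service.d}"
  mkdir -p "$dir" || return 1
  # tls-fallback.conf is a hypothetical name; drop-ins must end in .conf.
  printf '%s\n' '[Service]' \
    'Environment=SELF_HOSTED_AGENT_PROXY_DISABLE_STRONG_TLS=true' \
    > "$dir/tls-fallback.conf"
}
```

After you write or delete the file, run `systemctl daemon-reload` and `systemctl restart agent-proxy`. A value for the same variable in an `EnvironmentFile=` file overrides the drop-in's `Environment=` line.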

## If Agent Proxy setup fails

While you fix an error, keep the proxy and its rules in place, and open only the network paths these pages list. For an error that isn't in this table, check [Errors from the Agent Proxy](#errors-from-the-agent-proxy).

The following table shows what to do for errors during setup:

| What you see | What to do |
| :- | :- |
| A 403 that says something is "not enabled for this organization" | Contact your Anthropic account team about the organization that the key belongs to. |
| `Proxy refused to open a tunnel: 403` in a session | One cause is that Anthropic refuses the proxy for your organization. Run `doctor` and read its `API:` line as [Agent Proxy heartbeats refused with status 401 or 403](#agent-proxy-heartbeats-refused-with-status-401-or-403) says. |
| `source IP is not in this environment's allowed_source_cidrs allowlist` | An organization admin who set the environment's [address list](#what-often-goes-wrong-with-an-agent-proxy) can add the refused machine's outbound address to it. That machine can be the proxy, an orchestrator, or a runner that registers directly. You can also contact your Anthropic account team to add it. |
| A certificate error or a timeout from the runners' network, or `reach the self-hosted agent proxy at` | See [Runners that fail to reach an Agent Proxy](#runners-that-fail-to-reach-an-agent-proxy). |
| A heartbeat refused with status 400 | Update the proxy as described in [Update the Agent Proxy or replace its key](#update-the-agent-proxy-or-replace-its-key). |
| A 403 whose body starts with `request blocked: no rule allows host` | One cause is that the host isn't allowed in any bundle that applies to this session. If sessions should reach the host, [allow it in a bundle and check where the bundle applies](/docs/en/self-hosted-agent-proxy-setup#hosts-that-sessions-reach-through-the-agent-proxy). |
| `this host is served by a built-in integration` | The proxy refuses that host for this session, and editing the bundle doesn't lift the refusal. For `github.com`, check the [Anthropic-managed git requirements](/docs/en/self-hosted-environments-deploy#turn-the-anthropic-git-proxy-on). If sessions still need the host, contact your Anthropic account team. |
| Repeated `agent_proxy_forward_complete` lines whose `http_status` is 401 | One cause is a bundle credential for `api.anthropic.com`, or that host in a bundle's allowed domains when the runner [registers directly](/docs/en/self-hosted-agent-proxy-deploy#register-a-runner-directly-with-anthropic). Remove that host from your bundles' credentials and allowed domains. |
| A request that uses a secret reference is refused | Check in order: `SELF_HOSTED_AGENT_PROXY_SECRETS_FILE` is set, the id is in the [secrets file](/docs/en/self-hosted-agent-proxy-credentials#secrets-file-entries), its value is there and not empty, and the host is in its `allowed_hosts`. Restart the proxy after you change the secrets file or a setting. A new `file:` value takes effect without a restart. |
| A host that your sessions call receives `secret:<id>` | Re-enter the credential with the **Use secret references from your self-hosted agent proxy** checkbox selected. |
| `agent_proxy_hook_failed` lines, and requests answered with status 503 | The request hook failed, and the line's `reason` field says how: `start`, `exit`, `response`, `timeout`, `busy`, `body`, `body_timeout`, `files`, or `canceled`. Run the hook on a sample request as described in [Test a request hook](/docs/en/self-hosted-agent-proxy-hooks#test-a-request-hook). |
| `agent_proxy_hook_missing` at start | The proxy found no hooks folder, or no `request` file in it, and runs without a request hook. Install and read the hook as described in [Install a request hook](/docs/en/self-hosted-agent-proxy-hooks#install-a-request-hook), then restart the proxy. |
| `secret config: entry <n> of <m> (ids sorted)` at start | Fix that entry of the secrets file, counting entries in id order, then restart the proxy. |
| CA errors such as `not a CA`, `lacks a subject key identifier`, `omits CertSign`, `the CA's key must be RSA`, or `combined CA PEM` | Follow [Replace the serving CA of the Agent Proxy](#replace-the-serving-ca-of-the-agent-proxy), but use only the two new `interception-ca` files. |
| A runner exits at start with an error about its Agent Proxy URL | Fix the URL that the `spawn-runner` hook or the runner's image passes: it must start with `https://` and omit any user name or password. Also remove `--proxy-authorization-command` and `--proxy-authorization-file`, which can't be combined with an Agent Proxy URL, and meet the [runner requirements](/docs/en/self-hosted-agent-proxy-setup#runner-requirements-behind-the-agent-proxy). |
| `Required update to continue:` in a message that names the agent proxy | For runners behind a running proxy, [update the proxy, then the runners](#update-the-agent-proxy-or-replace-its-key). For other runners, [follow the update steps](/docs/en/self-hosted-agent-proxy-setup#issue-and-place-the-agent-proxy-key). |
| Sessions stay queued, and the runner's log has a `[runner:error]` line that says to remove `--agent-proxy-url` | Contact your Anthropic account team. |
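
For the `allowed_source_cidrs` error, you can check whether a machine's outbound address falls inside the address list before you ask for a change. This minimal sketch assumes you have the list as CIDR strings. The function name is hypothetical, and the addresses come from ranges reserved for documentation.

```python
import ipaddress


def is_allowed(source_ip: str, allowed_cidrs: list[str]) -> bool:
    """Hypothetical helper: True if source_ip is inside any listed range."""
    address = ipaddress.ip_address(source_ip)
    # strict=False accepts a range written with host bits set.
    return any(
        address in ipaddress.ip_network(cidr, strict=False)
        for cidr in allowed_cidrs
    )


# Assumption: placeholder values, so replace them with your own.
allowed = ["203.0.113.0/24"]
print(is_allowed("203.0.113.10", allowed))  # True
print(is_allowed("198.51.100.7", allowed))  # False
```

If the machine is behind network address translation (NAT), test the translated outbound address, not the machine's private one.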
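
To see how often the `agent_proxy_forward_complete` 401 lines and the `agent_proxy_hook_failed` lines occur, you can count them. This minimal sketch assumes each log line is one JSON object with top-level `http_status` and `reason` fields. That format and the function name are assumptions, so adjust the parsing to match your logs.

```python
import json
from collections import Counter
from collections.abc import Iterable


def tally(lines: Iterable[str]) -> tuple[int, Counter]:
    """Hypothetical helper: count 401 forwards and hook failures by reason."""
    unauthorized = 0
    hook_reasons: Counter = Counter()
    for line in lines:
        try:
            record = json.loads(line)  # Assumption: one JSON object per line.
        except json.JSONDecodeError:
            continue  # Skip lines that aren't JSON.
        if not isinstance(record, dict):
            continue
        # Match the event name anywhere in the line, so the sketch doesn't
        # depend on the name of the field that holds it.
        if "agent_proxy_forward_complete" in line:
            if str(record.get("http_status")) == "401":
                unauthorized += 1
        elif "agent_proxy_hook_failed" in line:
            hook_reasons[record.get("reason", "unknown")] += 1
    return unauthorized, hook_reasons
```

Pass it an open log file. The most common `reason` is a good place to start when you test the hook.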
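
The ordered checks for a refused secret reference can be sketched as follows. The sketch expects that you already parsed the secrets file into a mapping from id to entry. In a `file:` entry, `material` holds `file:` followed by the path of the value. An `allowed_hosts` item is an exact host or `*.` and a domain, and the sketch compares only exact hosts. The function name is hypothetical.

```python
from pathlib import Path
from typing import Optional


def first_failed_check(
    env: dict, entries: dict, secret_id: str, host: str
) -> Optional[str]:
    """Hypothetical helper: name the first failing check, or return None."""
    if not env.get("SELF_HOSTED_AGENT_PROXY_SECRETS_FILE"):
        return "secrets file variable is not set"
    entry = entries.get(secret_id)
    if entry is None:
        return "id is not in the secrets file"
    # The entry's value is in the file that "material" names after "file:".
    # Check only the size, so the secret itself is never read or printed.
    value_path = Path(entry.get("material", "").removeprefix("file:"))
    if not value_path.is_file() or value_path.stat().st_size == 0:
        return "value is missing or empty"
    # Compares exact hosts only. Check any "*." items yourself.
    if host not in entry.get("allowed_hosts", []):
        return "host is not an exact item in allowed_hosts; check any *. items"
    return None
```

The sketch covers only `file:` entries, and it stops at the first failure so you fix problems in the order the table lists them.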
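
For a runner that exits with an error about its Agent Proxy URL, you can check the URL and the runner's arguments against the rules in the table. This is a minimal sketch, not the runner's own validation. The function name and the example host are hypothetical, and it doesn't check the other runner requirements.

```python
from urllib.parse import urlsplit

# Flags that can't be combined with an Agent Proxy URL.
CONFLICTING_FLAGS = ("--proxy-authorization-command", "--proxy-authorization-file")


def url_problems(url: str, runner_args: list[str]) -> list[str]:
    """Hypothetical helper: list what to fix, or return an empty list."""
    problems = []
    if not url.startswith("https://"):
        problems.append("URL must start with https://")
    # A user name or password appears before an @ in the URL's host part.
    if "@" in urlsplit(url).netloc:
        problems.append("URL must omit any user name or password")
    for arg in runner_args:
        # Assumption: a flag can be written as --flag or --flag=value.
        flag = arg.split("=", 1)[0]
        if flag in CONFLICTING_FLAGS:
            problems.append(f"remove {flag}")
    return problems


# Assumption: proxy.example.com is a placeholder host.
print(url_problems("https://proxy.example.com", []))  # []
```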

## Next steps

* [Deploy the Agent Proxy to production](/docs/en/self-hosted-agent-proxy-deploy): runner registration, paths around the proxy, git and GitHub limits, and Kubernetes
* [Set up the self-hosted Agent Proxy](/docs/en/self-hosted-agent-proxy-setup): prerequisites, the setup steps, and pointing runners at the proxy
* [Agent Proxy reference](/docs/en/self-hosted-agent-proxy-reference): settings, exit statuses, files, ports, and refused address ranges