# Verify session identity in self-hosted environments
Source: https://code.claude.com/docs/en/self-hosted-environments-identity

Verify the `CLAUDE_CODE_SESSION_ACCESS_TOKEN` JWT so services on your network can trust requests from sessions in your self-hosted environment.

> [!NOTE]
>
> Self-hosted environments are in public beta on Team and Enterprise plans; an [Owner](/docs/en/cloud-environments#organization-shared-environments) enables them by turning on **Allow self-hosted environments** on the [**Cloud environments** admin page](https://claude.ai/admin-settings/cloud-environments). This page covers session identity verification; see the [quickstart](/docs/en/self-hosted-environments-quickstart) for setup and [Deploy to production](/docs/en/self-hosted-environments-deploy) for the fleet recipes.

A [self-hosted environment](/docs/en/self-hosted-environments) lets Claude Code [cloud sessions](/docs/en/claude-code-on-the-web) run on infrastructure you operate instead of on Anthropic's. Because the session runs inside your network, Claude can call your internal services directly. Those services need a way to confirm that a request came from a Claude Code session in your environment, and to identify the user or service identity that created that session.

Every session in a self-hosted environment receives a signed JSON Web Token (JWT) in the `CLAUDE_CODE_SESSION_ACCESS_TOKEN` environment variable. A session presents the token like any bearer credential; for example, a script Claude runs can call your service with `curl -H "Authorization: Bearer $CLAUDE_CODE_SESSION_ACCESS_TOKEN"`. Anthropic signs the token and publishes the verification keys at a public JWKS endpoint. Your services fetch those keys, verify the signature, and read the claims to decide what access to grant.
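As a minimal sketch of both ends of that exchange, the code below attaches the token to an outgoing request and recovers it from an incoming `Authorization` header. The helper names `build_request` and `read_bearer` are hypothetical, and neither one verifies the token.

```python
import os
import urllib.request


# Hypothetical helper, session side: present the token as a bearer credential.
def build_request(url: str) -> urllib.request.Request:
    # Raises KeyError when the variable isn't set, such as outside a session.
    token = os.environ["CLAUDE_CODE_SESSION_ACCESS_TOKEN"]
    return urllib.request.Request(url, headers={"Authorization": f"Bearer {token}"})


# Hypothetical helper, service side: extract the raw, still unverified token.
def read_bearer(header_value: str) -> str:
    scheme, _, token = header_value.partition(" ")
    # HTTP authentication scheme names are case-insensitive.
    if scheme.lower() != "bearer" or not token.strip():
        raise ValueError("expected an Authorization: Bearer header")
    return token.strip()
```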

> [!NOTE]
>
> By default, a session behind a [self-hosted Agent Proxy](/docs/en/self-hosted-agent-proxy) gets a token that works only through the proxy, so your services can't verify it. To verify session tokens, [register the runner directly](/docs/en/self-hosted-agent-proxy-deploy#register-a-runner-directly-with-anthropic).

## The session token

Before you write verification code, know what the token establishes and the shape your JWT library will see.

### What the token proves

A valid token establishes some facts and deliberately not others:

* **Proves**: that Anthropic issued the token for a specific session in a specific environment, and how the session was created: either by a user in your organization or by your organization's service identity, which is how [Claude Tag channel sessions](https://claude.com/docs/claude-tag/concepts/agent-identity) start.
* **Doesn't prove**: which process on the runner host presents it. The token sits in an environment variable inside the session, so any code Claude runs, and any tool or MCP server the session starts, can read and present it.

This has two consequences for your services:

* Verify the `aud` claim against your environment ID, the `ccpool_...` value shown with your environment on the [**Cloud environments** admin page](https://claude.ai/admin-settings/cloud-environments), to reject tokens issued to any other organization's environment.
* Scope credentials you derive from the token to what a single coding session should be able to do, not to everything the session's creator can do. See [Scope derived credentials](#scope-derived-credentials).

### Token format

The value of `CLAUDE_CODE_SESSION_ACCESS_TOKEN` has an `sk-ant-cc-` prefix followed by a standard three-part JWT:

```text
sk-ant-cc-<base64url header>.<base64url payload>.<base64url signature>
```

Strip the prefix before passing the value to a JWT library. Tokens issued to Anthropic-hosted cloud sessions carry an `sk-ant-si-` prefix instead and are signed by a different key set, so reject any value that doesn't start with `sk-ant-cc-`.

In the token header, the `alg` field names the signature algorithm, such as `ES256` for ECDSA on the P-256 curve with SHA-256. The `kid` field identifies which key in the JSON Web Key Set (JWKS) signed the token.
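To make the format concrete, here is a small sketch that strips the prefix and reads `alg` and `kid` from the header. The helper names `strip_prefix` and `peek_header` are hypothetical. The header is decoded without any signature check, so treat the result only as a hint for choosing a key.

```python
import base64
import json

PREFIX = "sk-ant-cc-"


# Hypothetical helper: reject other prefixes, such as sk-ant-si-, then drop the prefix.
def strip_prefix(raw: str) -> str:
    if not raw.startswith(PREFIX):
        raise ValueError("not a self-hosted runner session token")
    return raw[len(PREFIX):]


# Hypothetical helper: decode the header segment WITHOUT verifying the signature.
def peek_header(compact_jwt: str) -> dict:
    parts = compact_jwt.split(".")
    if len(parts) != 3:
        raise ValueError("expected header.payload.signature")
    # JWT segments omit base64 padding, so restore it before decoding.
    padded = parts[0] + "=" * (-len(parts[0]) % 4)
    return json.loads(base64.urlsafe_b64decode(padded))
```

For example, `peek_header(strip_prefix(raw))["kid"]` returns the key ID to look up in the JWKS.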

## Verify the token

Verification runs in one of two places. Services on your network verify the token with a JWT library against Anthropic's published keys. Wrapper scripts inside the session can use the runner binary's built-in decoder instead.

### Verify the token from your service

Anthropic publishes the verification keys at a public, unauthenticated endpoint:

```text
https://api.anthropic.com/v1/code/.well-known/jwks.json
```

The response is a standard [JSON Web Key Set](https://www.rfc-editor.org/rfc/rfc7517). Anthropic rotates the signing keys periodically, and keys from before a rotation remain in the set long enough that tokens they signed continue to verify, so don't pin a single key. The endpoint sets `Cache-Control: public, max-age=300`, so caching the key set and refetching every five minutes is safe.
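If your JWT library doesn't cache keys for you, the policy can be sketched as a small cache that refetches after five minutes, or once when it sees an unknown `kid`. The `JwksCache` class, the `fetch_jwks` helper, and the five-second timeout are assumptions for illustration.

```python
import json
import time
import urllib.request

JWKS_URL = "https://api.anthropic.com/v1/code/.well-known/jwks.json"
MAX_AGE_SECONDS = 300  # matches Cache-Control: max-age=300


# Hypothetical helper; the timeout value is an assumption.
def fetch_jwks() -> dict:
    with urllib.request.urlopen(JWKS_URL, timeout=5) as response:
        return json.load(response)


# Hypothetical cache; fetch and clock are injectable so it can be tested offline.
class JwksCache:
    def __init__(self, fetch=fetch_jwks, clock=time.monotonic):
        self._fetch = fetch
        self._clock = clock
        self._keys = {}
        self._fetched_at = None

    def _refresh(self) -> None:
        # Index every key by kid instead of pinning a single key.
        self._keys = {k["kid"]: k for k in self._fetch()["keys"] if "kid" in k}
        self._fetched_at = self._clock()

    def get_key(self, kid: str) -> dict:
        stale = (
            self._fetched_at is None
            or self._clock() - self._fetched_at >= MAX_AGE_SECONDS
        )
        # At most one fetch per lookup: on expiry, or on a kid not seen yet.
        if stale or kid not in self._keys:
            self._refresh()
        if kid not in self._keys:
            raise KeyError(f"no JWKS key with kid {kid!r}")
        return self._keys[kid]
```

In this sketch every lookup of an unknown `kid` triggers a fetch, so a production version would likely add a short cooldown to stop junk tokens from forcing repeated requests.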

Run these checks on each incoming token:

**1. Check the prefix**

Reject the value if it doesn't start with `sk-ant-cc-`, then remove that prefix. The remainder is a standard compact JWT.

**2. Verify the signature**

Reject tokens whose `alg` header isn't `ES256`, `ES384`, or `ES512`. Fetch the JWKS and verify the signature with the key whose `kid` matches the token header. If a token arrives with a `kid` that isn't in your cached key set, refetch the JWKS once before rejecting it, because after a rotation new tokens can be signed with a key your cached set doesn't have yet.

**3. Verify the issuer**

Reject the token if `iss` is not exactly `ccr`.

**4. Verify the audience against your environment**

The `aud` claim is an array. Reject the token unless it contains your environment ID, which has the form `ccpool_...`. The environment ID is shown in your environment's detail dialog on the [**Cloud environments** admin page](https://claude.ai/admin-settings/cloud-environments), and appears as the `ccr:pool_id` claim in any of the environment's session tokens. This check is what scopes the token to your environment and rejects tokens issued to other organizations.

**5. Verify the role**

Reject the token if `ccr:role` is not exactly `session_worker`. Other tokens issued for self-hosted environments, such as environment secrets, runner tokens, and work orders, are signed by the same key set but carry different roles.

**6. Verify expiry**

Reject the token if `exp` is in the past. Anthropic issues session tokens with a four-hour lifetime by default and a maximum of eight hours. The runner refreshes the token before expiry and pushes the new value to the session, so subprocesses that Claude starts after a refresh inherit it. One session can therefore present several distinct valid tokens to your service over its lifetime.

**7. Read the identity**

The creating user's identity is in the `act` claim. `act.sub` is their Anthropic user ID in the prefixed form `user:<id>`, and `act.email`, when the creating surface recorded one, is their email address. Sessions your organization's service identity creates carry an `agent:` subject instead. Treat a session as user-created only when `act.sub` carries the `user:` prefix, rather than testing whether identity claims are absent.

See the [claims reference](#claims-reference) for the full structure and the flat duplicate claims.
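Step 7 can be sketched as a function over claims that have already passed steps 1 through 6. The `Creator` type and `read_creator` helper are hypothetical, and rejecting any subject that is neither `user:` nor `agent:` is an assumption made here so unknown subjects fail closed.

```python
from typing import NamedTuple, Optional


# Hypothetical result type for the session's creator.
class Creator(NamedTuple):
    subject: str
    kind: str  # "user" or "agent"
    email: Optional[str]  # may be absent even for user-created sessions


# Hypothetical helper; expects claims from a token that is already verified.
def read_creator(claims: dict) -> Creator:
    act = claims.get("act") or {}
    subject = act.get("sub", "")
    # Classify by the subject prefix, never by whether an email is present.
    if subject.startswith("user:"):
        kind = "user"
    elif subject.startswith("agent:"):
        kind = "agent"
    else:
        # Assumption: fail closed on subjects this service doesn't recognize.
        raise ValueError(f"unrecognized act.sub: {subject!r}")
    return Creator(subject, kind, act.get("email"))
```

A user-created session with no recorded email still classifies as `user`, which a check for missing identity claims would get wrong.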

The checks map directly onto standard JWT libraries. The examples below implement the full sequence in Node.js with [`jose`](https://www.npmjs.com/package/jose), which handles JWKS fetching, caching, and `kid` selection, and in Python with [`PyJWT`](https://pyjwt.readthedocs.io/) and its built-in JWKS client.

> [tab] Node.js (jose)
>
> ```typescript theme={null}
> import { createRemoteJWKSet, jwtVerify } from "jose";
>
> const JWKS = createRemoteJWKSet(
>   new URL("https://api.anthropic.com/v1/code/.well-known/jwks.json")
> );
>
> const PREFIX = "sk-ant-cc-";
> const EXPECTED_POOL_ID = "ccpool_...";
>
> export async function verifySessionToken(raw: string) {
>   if (!raw.startsWith(PREFIX)) {
>     throw new Error("not a self-hosted runner session token");
>   }
>   const jwt = raw.slice(PREFIX.length);
>
>   const { payload } = await jwtVerify(jwt, JWKS, {
>     issuer: "ccr",
>     audience: EXPECTED_POOL_ID,
>     algorithms: ["ES256", "ES384", "ES512"],
>   });
>
>   if (payload["ccr:role"] !== "session_worker") {
>     throw new Error("token is not a session_worker token");
>   }
>
>   const act = payload.act as { email?: string; sub?: string };
>   return {
>     sessionId: payload["ccr:session_id"] as string,
>     poolId: payload["ccr:pool_id"] as string,
>     orgId: payload["ccr:org_id"] as string,
>     creatorEmail: act?.email,
>     creatorSub: act?.sub,
>   };
> }
> ```

> [tab] Python (PyJWT)
>
> ```python theme={null}
> import jwt
> from jwt import PyJWKClient
>
> JWKS_URL = "https://api.anthropic.com/v1/code/.well-known/jwks.json"
> PREFIX = "sk-ant-cc-"
> EXPECTED_POOL_ID = "ccpool_..."
>
> jwks = PyJWKClient(JWKS_URL)
>
>
> def verify_session_token(raw: str) -> dict:
>     if not raw.startswith(PREFIX):
>         raise ValueError("not a self-hosted runner session token")
>     token = raw.removeprefix(PREFIX)
>
>     signing_key = jwks.get_signing_key_from_jwt(token)
>     payload = jwt.decode(
>         token,
>         signing_key.key,
>         algorithms=["ES256", "ES384", "ES512"],
>         issuer="ccr",
>         audience=EXPECTED_POOL_ID,
>     )
>
>     if payload.get("ccr:role") != "session_worker":
>         raise ValueError("token is not a session_worker token")
>
>     act = payload.get("act") or {}
>     return {
>         "session_id": payload["ccr:session_id"],
>         "pool_id": payload["ccr:pool_id"],
>         "org_id": payload["ccr:org_id"],
>         "creator_email": act.get("email"),
>         "creator_sub": act.get("sub"),
>     }
> ```

### Verify the token inside the session

[Wrapper scripts](/docs/en/self-hosted-environments-configuration#wrapper-scripts) run inside the session, before Claude starts. Instead of calling a JWT library, they can use the runner binary's `self-hosted-runner decode-token` subcommand. The subcommand looks for the token in a positional argument, then in `CLAUDE_CODE_SESSION_ACCESS_TOKEN`, then on piped stdin. It strips the prefix, verifies the signature against the JWKS endpoint, checks expiry, and prints the claims as JSON.

The subcommand performs the signature and expiry checks only; it doesn't check `iss`, `aud`, or `ccr:role`. When your wrapper's auth decision depends on those claims, read them from the printed JSON and compare them explicitly.

This command extracts the creator identity. It prints the email address when one is present and otherwise falls back to the creator's `act.sub` subject, which is `user:<id>` or `agent:<id>`:

```bash
"$CLAUDE_RUNNER_CLAUDE_BIN" self-hosted-runner decode-token | jq -re '.act.email // .act.sub'
```

Wrappers receive the absolute path to the runner's own binary in `CLAUDE_RUNNER_CLAUDE_BIN`; use that path rather than a PATH-resolved `claude` so the decode runs on the same binary the runner itself uses.

Use `jq -re` rather than `jq -r` so a missing claim causes a non-zero exit. With `-r` alone, a missing claim prints the literal string `null` and exits zero, which silently passes a bad value downstream.

If `decode-token` can't fetch the keys from the JWKS endpoint or can't verify the token, it prints the reason to stderr, prints no claims, and exits with code 1. Pass `--no-verify` to `decode-token` only for offline inspection where the JWKS endpoint is unreachable.
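A wrapper whose auth decision depends on `iss`, `aud`, or `ccr:role` has to add the checks `decode-token` skips. The sketch below assumes the subcommand prints the claims as a single JSON object; the helper names `decode_token` and `check_claims` are hypothetical.

```python
import json
import os
import subprocess

EXPECTED_POOL_ID = "ccpool_..."  # your environment ID


# Hypothetical helper: signature and expiry are checked by the subcommand.
def decode_token() -> dict:
    result = subprocess.run(
        [os.environ["CLAUDE_RUNNER_CLAUDE_BIN"], "self-hosted-runner", "decode-token"],
        stdin=subprocess.DEVNULL,
        stdout=subprocess.PIPE,  # stderr passes through, so the failure reason stays visible
        text=True,
        check=True,  # a non-zero exit raises CalledProcessError
    )
    # Assumption: stdout holds one JSON object.
    return json.loads(result.stdout)


# Hypothetical helper: the iss, aud, and ccr:role checks the subcommand skips.
def check_claims(claims: dict, pool_id: str) -> None:
    if claims.get("iss") != "ccr":
        raise ValueError("unexpected issuer")
    audience = claims.get("aud")
    # Require a list so that `in` tests membership rather than matching a substring.
    if not isinstance(audience, list) or pool_id not in audience:
        raise ValueError("token was not issued for this environment")
    if claims.get("ccr:role") != "session_worker":
        raise ValueError("token is not a session_worker token")
```

Calling `check_claims(decode_token(), EXPECTED_POOL_ID)` at the top of the wrapper lets any failure raise before the wrapper acts on the claims.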

## Claims reference

Read identity from the `ccr:*` namespace and the `act` chain; the flat `account_email`, `organization_uuid`, and `account_uuid` claims are backward-compatibility duplicates that may be removed. Sessions your organization's service identity creates carry an `agent:` subject in `act.sub` and omit `act.email`, `ccr:account_id`, `account_email`, and `account_uuid`.

The two email claims, `act.email` and `account_email`, are optional for user-created sessions too. Anthropic records them at session creation only when the creating request's credentials carry an email, and a session dispatched from the CLI can lack both. Key identity on `act.sub` or `ccr:account_id` rather than on email.

The table below lists the session token claims relevant to verification. Tokens can carry additional claims; ignore any you don't recognize.

| Claim | Type | Description |
| :- | :- | :- |
| `iss` | string | Always `ccr`. |
| `sub` | string | `ccr:session:<session_id>`. |
| `aud` | array of strings | Always contains `anthropic-api`. For sessions in self-hosted environments the array also contains your environment ID, such as `ccpool_...`. Verify the environment ID, not `anthropic-api`. |
| `exp` | number | Expiry as a Unix timestamp. Four-hour default lifetime, eight-hour maximum. |
| `iat` | number | Issued-at as a Unix timestamp. |
| `jti` | string | Unique token identifier. |
| `ccr:role` | string | Always `session_worker` for session tokens. |
| `ccr:session_id` | string | The session ID in `cse_...` form. Same value as the suffix of `sub`, and the same string as [`CLAUDE_CODE_REMOTE_SESSION_ID`](/docs/en/self-hosted-environments-configuration#wrapper-scripts). To match it to the `CLAUDE_RUNNER_SESSION_ID` that [lifecycle hooks](/docs/en/self-hosted-environments-configuration#lifecycle-hooks) receive, replace the `cse_` prefix with `session_`. |
| `ccr:pool_id` | string | Your environment ID. Same value that appears in `aud`. |
| `ccr:org_id` | string | Your Anthropic organization ID. |
| `ccr:account_id` | string | The creating user's Anthropic account ID: the value of `act.sub` without the `user:` prefix, a tagged `user_...` ID. The same value the [spawn-runner hook](/docs/en/self-hosted-environments-configuration#the-spawn-runner-hook)'s `CLAUDE_RUNNER_ACCOUNT_ID` carries and [`--lock-to-account`](/docs/en/self-hosted-environments-reference#runner-cli-flags) accepts, so the three compare as equal strings. |
| `account_email` | string | Duplicate of `act.email`; absent whenever `act.email` is. |
| `organization_uuid` | string | Your Anthropic organization UUID. |
| `account_uuid` | string | The creating user's Anthropic account UUID. |
| `act` | object | [RFC 8693](https://www.rfc-editor.org/rfc/rfc8693) delegation chain. See [The `act` chain](#the-act-chain). |
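The `ccr:session_id` and `ccr:account_id` rows describe how to line claims up with the values hooks receive. A minimal sketch of both comparisons follows, assuming the claims are already verified; the helper names `hook_session_id` and `is_account` are hypothetical.

```python
# Hypothetical helper: convert cse_... to the CLAUDE_RUNNER_SESSION_ID form.
def hook_session_id(claims: dict) -> str:
    session_id = claims["ccr:session_id"]
    if not session_id.startswith("cse_"):
        raise ValueError(f"unexpected session ID form: {session_id!r}")
    # Replace only the leading prefix, not later occurrences of "cse_".
    return "session_" + session_id.removeprefix("cse_")


# Hypothetical helper: compare against a CLAUDE_RUNNER_ACCOUNT_ID value.
def is_account(claims: dict, account_id: str) -> bool:
    token_account = claims.get("ccr:account_id")
    # Service-identity sessions omit the claim, so they never match an account.
    return token_account is not None and token_account == account_id
```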

### The `act` chain

The `act` claim records the full delegation path as nested actors: the user or service identity that created the session, the runner that spawned it, the [environment](/docs/en/self-hosted-environments#key-concepts) whose secret admitted the runner, and the identity that created that secret. The creator is the outermost actor, so `act.sub` identifies them directly.

| Path | Description |
| :- | :- |
| `act.sub` | The creating user's Anthropic user ID, in the form `user:<id>`, or `agent:<id>` when your organization's service identity created the session. |
| `act.email` | The creating user's email address, when one was recorded at session creation. Don't require it; key on `act.sub`. |
| `act.attested_by` | Reserved for the upstream identity provider's attestation for the creating user. Expect it to be absent, and don't depend on it. Key on `act.sub`. If you need an address, read `act.email` when it's present. |
| `act.act` | The runner that spawned the session. `act.act.sub` is `ccr:runner:<runner_id>`. |
| `act.act.act` | The environment. `act.act.act.sub` is `ccr:pool:<pool_id>`. |
| `act.act.act.act` | The identity that created the environment secret the runner registered with. The chain ends here. |
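Because each actor nests the next one under `act`, the chain can be flattened with a short loop, for example to log it. In this sketch the level labels and the `act_chain` helper are hypothetical, and it reads the three outer levels, whose `sub` values the table above describes.

```python
# Hypothetical labels for the three outer levels, outermost first.
LEVELS = ("creator", "runner", "environment")


# Hypothetical helper: map each level that is present to its sub value.
def act_chain(claims: dict) -> dict:
    chain = {}
    actor = claims.get("act")
    for level in LEVELS:
        # Stop early if a level is missing.
        if not isinstance(actor, dict):
            break
        chain[level] = actor.get("sub")
        actor = actor.get("act")
    return chain
```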

## Scope derived credentials

The session token identifies the user or service identity that created the session, but don't treat it as equivalent to that creator logging in directly. The token sits in an environment variable inside the session, so any code Claude runs, and any tool or MCP server the session starts, can read and present it.

Verification is also offline: a token that verifies against the JWKS stays valid until its `exp`, regardless of what has happened to the session since it was issued, and Anthropic doesn't publish a revocation feed for session tokens. Limit the scope and lifetime of anything you derive from the token accordingly.

When your service exchanges the token for internal credentials, issue credentials scoped to what one coding session should reach:

* **Limit capabilities**: grant read and write access to the resources the session needs for coding tasks, not administrative capabilities the creator holds elsewhere.
* **Limit lifetime**: bound derived credentials to the token's `exp`, or shorter.
* **Audit as the session**: record the `ccr:session_id` and `jti` alongside the creator identity so you can trace actions back to a specific session.
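These three rules can be sketched as a function that plans a derived credential from verified claims. The `plan_credential` helper, the scope names, and the 15-minute cap are assumptions for illustration; minting the credential itself depends on your internal system and is left out.

```python
# Hypothetical scopes: a fixed allowlist, not the creator's own permissions.
SESSION_SCOPES = ("repo:read", "repo:write")
MAX_TTL_SECONDS = 15 * 60  # assumed cap; choose one that fits your service


# Hypothetical helper; now is the current Unix timestamp in seconds.
def plan_credential(claims: dict, now: int) -> dict:
    # Never outlive the token, and stay under the cap when the token lasts longer.
    expires_at = min(claims["exp"], now + MAX_TTL_SECONDS)
    if expires_at <= now:
        raise ValueError("session token has expired")
    return {
        "scopes": list(SESSION_SCOPES),
        "expires_at": expires_at,
        # Record the session and the specific token alongside the creator.
        "audit": {
            "session_id": claims["ccr:session_id"],
            "jti": claims["jti"],
            "creator": claims["act"]["sub"],
        },
    }
```

A short cap makes the session come back with its current token to renew access, which gives your service regular points at which to apply its own deny rules.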

## Related environment variables

The creator identity also appears in plain environment variables on two surfaces that never verify the token:

* **The [`spawn-runner` hook](/docs/en/self-hosted-environments-configuration#the-spawn-runner-hook), on the orchestrator**: the hook runs before any runner exists for a queued session and receives the creator identity in variables such as `CLAUDE_RUNNER_ACCOUNT_EMAIL` and `CLAUDE_RUNNER_ACCOUNT_ID`. The orchestrator reads them from the work order, the signed single-use token that authorizes spawning one runner, without verifying the work order's signature itself. The claims are trusted because the work order arrives over the orchestrator's connection to Anthropic, which the environment secret authenticates.
* **[Wrapper scripts](/docs/en/self-hosted-environments-configuration#wrapper-scripts), inside the session**: wrappers receive `CCR_SESSION_ACCOUNT_EMAIL`, the creator's email pre-extracted from the token without signature verification. Use the variable for labeling, such as commit trailers, not for auth decisions.

Use the plain variables for orchestrator-side decisions such as selecting a machine image. Use `CLAUDE_CODE_SESSION_ACCESS_TOKEN` when a downstream service needs independent cryptographic proof rather than trusting the runner's environment.
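As a rough sketch of the uses the plain variables suit, the code below picks a machine image in a `spawn-runner` hook and builds a commit trailer in a wrapper. The helper names, account ID, image names, and `Requested-by` trailer key are all hypothetical.

```python
import os
from typing import Mapping, Optional

# Hypothetical account ID and image names.
IMAGES_BY_ACCOUNT = {"user_example": "large-image"}
DEFAULT_IMAGE = "base-image"


# Hypothetical helper for the spawn-runner hook, on the orchestrator.
def pick_image(env: Mapping[str, str] = os.environ) -> str:
    # Fall back to the default when the ID is unset or not listed.
    return IMAGES_BY_ACCOUNT.get(env.get("CLAUDE_RUNNER_ACCOUNT_ID", ""), DEFAULT_IMAGE)


# Hypothetical helper for a wrapper script: a label only, never an auth decision.
def commit_trailer(env: Mapping[str, str] = os.environ) -> Optional[str]:
    email = env.get("CCR_SESSION_ACCOUNT_EMAIL")
    # Skip the trailer when the email is unset or empty.
    return f"Requested-by: {email}" if email else None
```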

## What's next

* [Self-hosted environments](/docs/en/self-hosted-environments): the environment, runner, and session model; the [quickstart](/docs/en/self-hosted-environments-quickstart) and [Deploy to production](/docs/en/self-hosted-environments-deploy) hold setup and operations
* [Customize sessions](/docs/en/self-hosted-environments-configuration): wrapper scripts that consume the token, and the `spawn-runner` hook
* [Reference](/docs/en/self-hosted-environments-reference): CLI flags, environment variables, and metrics