# Customize your status line
Source: https://code.claude.com/docs/en/statusline

Configure a custom status bar to monitor context window usage, costs, and git status in Claude Code

The status line is a customizable bar at the bottom of Claude Code that runs any shell script you configure. It receives JSON session data on stdin and displays whatever your script prints, giving you a persistent, at-a-glance view of context usage, costs, git status, or anything else you want to track.

Status lines are useful when you:

* Want to monitor context window usage as you work
* Need to track session costs
* Work across multiple sessions and need to distinguish them
* Want git branch and status always visible

The status line renders in its own row above the built-in footer badges and doesn't replace them. With a custom status line configured, Claude Code stops showing some footer hints, such as `? for shortcuts` and the `hold space to speak` [voice dictation](/docs/en/voice-dictation) hint. To add clickable link badges to the footer when an ID appears in the conversation, without writing a script, configure [`footerLinksRegexes`](/docs/en/settings-reference#footerlinksregexes) instead.

Here's an example of a [multi-line status line](#display-multiple-lines) that displays git info on the first line and a color-coded context bar on the second.

![A multi-line status line showing model name, directory, git branch on the first line, and a context usage progress bar with cost and duration on the second line](https://mintcdn.com/claude-code/DEDiQLmRznKLGtmF/images/statusline-multiline.png?fit=max\&auto=format\&n=DEDiQLmRznKLGtmF\&q=85\&s=2238cb200c8dfb9b9f8c83ef0f82fcf9)

This page walks through [setting up a basic status line](#set-up-a-status-line), explains [how the data flows](#how-status-lines-work) from Claude Code to your script, lists [all the fields you can display](#available-data), and provides [ready-to-use examples](#examples) for common patterns like git status, cost tracking, and progress bars.

## Set up a status line

Use the [`/statusline` command](#use-the-%2Fstatusline-command) to have Claude Code generate a script for you, or [manually create a script](#manually-configure-a-status-line) and add it to your settings.

### Use the /statusline command

The `/statusline` command accepts natural language instructions describing what you want displayed. Claude Code generates a script file in `~/.claude/` and updates your settings automatically:

```text theme={null}
/statusline show model name and context percentage with a progress bar
```

Approve the file edit prompts if Claude Code asks for permission during setup.

### Manually configure a status line

Add a `statusLine` field to your user settings (`~/.claude/settings.json`, where `~` is your home directory) or [project settings](/docs/en/settings#where-settings-live). Set `type` to `"command"` and point `command` to a script path or an inline shell command. For a full walkthrough of creating a script, see [Build a status line step by step](#build-a-status-line-step-by-step).

```json theme={null}
{
  "statusLine": {
    "type": "command",
    "command": "~/.claude/statusline.sh",
    "padding": 2
  }
}
```

The `command` field runs in a shell, so you can also use inline commands instead of a script file. This example uses `jq` to parse the JSON input and display the model name and context percentage:

```json theme={null}
{
  "statusLine": {
    "type": "command",
    "command": "jq -r '\"[\\(.model.display_name)] \\(.context_window.used_percentage // 0)% context\"'"
  }
}
```

The optional `padding` field adds extra horizontal spacing (in characters) to the status line content and defaults to `0`. This padding is in addition to the interface's built-in spacing, so it controls relative indentation rather than absolute distance from the terminal edge.

The optional `refreshInterval` field re-runs your command every N seconds in addition to the [event-driven updates](#how-status-lines-work). The minimum is `1`. Set this when your status line shows time-based data such as a clock, or when background subagents change git state while the main session is idle. Leave it unset to run only on events.

The optional `hideVimModeIndicator` field suppresses the built-in `-- INSERT --` text below the prompt. Set this to `true` when your script renders [`vim.mode`](#available-data) itself, so the mode is not shown twice.
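
As a sketch of how the optional fields might combine, this configuration places all three inside the `statusLine` object next to `command`. The values are illustrative choices, not recommendations, and `hideVimModeIndicator` assumes the script prints `vim.mode` itself:

```json
{
  "statusLine": {
    "type": "command",
    "command": "~/.claude/statusline.sh",
    "padding": 2,
    "refreshInterval": 5,
    "hideVimModeIndicator": true
  }
}
```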

### Disable the status line

Run `/statusline` and ask it to remove or clear your status line (for example, `/statusline delete`, `/statusline clear`, or `/statusline remove it`). You can also manually delete the `statusLine` field from your `settings.json`.

## Build a status line step by step

In this walkthrough, you manually create what `/statusline` would otherwise set up for you: a status line that displays the current model, working directory, and context window usage percentage.

> [!NOTE]
>
> Running [`/statusline`](#use-the-%2Fstatusline-command) with a description of what you want configures all of this for you automatically.

These examples use Bash scripts, which work on macOS and Linux. On Windows, see [Windows configuration](#windows-configuration) for PowerShell and Git Bash examples.

![A status line showing model name, directory, and context percentage](https://mintcdn.com/claude-code/DEDiQLmRznKLGtmF/images/statusline-quickstart.png?fit=max\&auto=format\&n=DEDiQLmRznKLGtmF\&q=85\&s=4af036518bac34ca5af6e79cce14077d)

**1. Create a script that reads JSON and prints output**

Claude Code sends JSON data to your script via stdin. This script uses [`jq`](https://jqlang.org/), a command-line JSON parser you may need to install, to extract the model name, directory, and context percentage, then prints a formatted line.

Save this to `~/.claude/statusline.sh` (where `~` is your home directory, such as `/Users/username` on macOS or `/home/username` on Linux):

```bash theme={null}
#!/bin/bash
# Read JSON data that Claude Code sends to stdin
input=$(cat)

# Extract fields using jq
MODEL=$(echo "$input" | jq -r '.model.display_name')
DIR=$(echo "$input" | jq -r '.workspace.current_dir')
# The "// 0" provides a fallback if the field is null
PCT=$(echo "$input" | jq -r '.context_window.used_percentage // 0' | cut -d. -f1)

# Output the status line - ${DIR##*/} extracts just the folder name
echo "[$MODEL] 📁 ${DIR##*/} | ${PCT}% context"
```

**2. Make it executable**

Mark the script as executable so your shell can run it:

```bash theme={null}
chmod +x ~/.claude/statusline.sh
```

**3. Add to settings**

Tell Claude Code to run your script as the status line by adding this configuration to `~/.claude/settings.json`. It sets `type` to `"command"` (meaning "run this shell command") and points `command` to your script:

```json theme={null}
{
  "statusLine": {
    "type": "command",
    "command": "~/.claude/statusline.sh"
  }
}
```

Your status line appears at the bottom of the interface. Claude Code reloads settings automatically and runs your script as soon as you save the file.

## How status lines work

Claude Code runs your script with [JSON session data](#available-data) on stdin and displays whatever the script prints to stdout.
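
Because the contract is JSON in and text out, you can try your formatting logic without starting a session. This minimal sketch feeds a trimmed mock payload through a hypothetical `render` function; the function name and output format are assumptions for illustration:

```python
import io
import json


def render(stream):
    """Hypothetical helper: parse session JSON and return the text to display."""
    data = json.load(stream)
    return f"[{data['model']['display_name']}] {data['workspace']['current_dir']}"


# Mock payload standing in for stdin; a real script would call render(sys.stdin)
mock_stdin = io.StringIO(json.dumps({
    "model": {"display_name": "Opus"},
    "workspace": {"current_dir": "/current/working/directory"},
}))
print(render(mock_stdin))  # [Opus] /current/working/directory
```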

> [!NOTE]
>
> The status line runs locally and does not consume API tokens. It temporarily hides during certain UI interactions, including the help menu and permission prompts.

### When the status line updates

Your status line script runs once when a session starts, including when you resume one. After that, Claude Code runs it again on update triggers such as these:

* A new assistant message arrives
* `/compact` finishes
* The permission mode changes
* Vim mode toggles
* You change the `command` in your `statusLine` settings
* A [`refreshInterval`](#manually-configure-a-status-line) timer elapses, if you set one
* A [rate-limit window](#rate-limit-usage) in the data your script last received reaches its `resets_at` time
* A warm [prompt cache](#prompt-cache-fields) in the data your script last received reaches its `expires_at` time

Claude Code debounces updates at 300ms, so rapid changes batch together and your script runs once after the changes stop. A change to the `command` itself skips the debounce: Claude Code runs the new command right away. If a new update triggers while your script is still running, Claude Code cancels the in-flight script. If you edit your script, the changes appear the next time an update trigger re-runs it.
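
To see how batching plays out, this sketch models the behavior as a simple trailing debounce. It is an approximation, not Claude Code's implementation: the `run_times` helper is hypothetical, and it ignores both `command` changes and cancellation of in-flight scripts.

```python
DEBOUNCE_MS = 300


def run_times(triggers_ms):
    """Hypothetical model: given sorted trigger times, return when the script runs."""
    runs = []
    for i, t in enumerate(triggers_ms):
        is_last = i + 1 == len(triggers_ms)
        # Assumed rule: run only if no other trigger arrives within the window
        if is_last or triggers_ms[i + 1] - t >= DEBOUNCE_MS:
            runs.append(t + DEBOUNCE_MS)
    return runs


# Three rapid triggers collapse into one run; the fourth gets its own
print(run_times([0, 100, 250, 1000]))  # [550, 1300]
```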

The event-driven triggers can go quiet when the main session is idle, for example while a coordinator waits on background subagents. To keep time-based or externally sourced segments current during idle periods, set [`refreshInterval`](#manually-configure-a-status-line) so the command also re-runs on a fixed timer.
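
A countdown is one such time-based segment: its value depends on the clock, so it goes stale unless the script re-runs. A minimal sketch, assuming a hypothetical `minutes_until` helper and fixed sample timestamps:

```python
import time


def minutes_until(resets_at, now=None):
    """Hypothetical helper: whole minutes until an epoch-seconds timestamp."""
    if now is None:
        now = time.time()
    # Clamp at zero so a passed deadline never shows a negative count
    return max(0, int(resets_at - now) // 60)


# Sample values; a real script would omit now= to use the current time
resets_at = 1738425600
print(f"5h resets in {minutes_until(resets_at, now=1738423800)}m")  # 5h resets in 30m
```

Since this segment only changes once a minute, a `refreshInterval` of around `60` would likely be enough.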

### What your script can output

Your script can print more than a single line of plain text:

* **Multiple lines**: each line your script prints, such as the output of each `echo` or `print` statement, displays as a separate row. See the [multi-line example](#display-multiple-lines).
* **Colors**: use [ANSI escape codes](https://en.wikipedia.org/wiki/ANSI_escape_code#Colors) such as `\033[32m` for green. Your terminal must support them. See the [git status example](#git-status-with-colors).
* **Links**: use [OSC 8 escape sequences](https://en.wikipedia.org/wiki/ANSI_escape_code#OSC) to make text clickable (Cmd+click on macOS, Ctrl+click on Windows/Linux). Links require a terminal that supports hyperlinks, such as iTerm2, Kitty, or WezTerm. See the [clickable links example](#clickable-links).
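
All three kinds of output can appear together. This sketch prints a colored first row and a clickable second row; the `link` helper, the branch name, and the choice of the BEL character as the OSC terminator are assumptions for illustration:

```python
GREEN, RESET = "\033[32m", "\033[0m"


def link(url, text):
    """Hypothetical helper: wrap text in an OSC 8 hyperlink."""
    # The first sequence opens the link; the second, with an empty URL, closes it.
    # Assumes the terminal accepts BEL (\a) as the terminator.
    return f"\033]8;;{url}\a{text}\033]8;;\a"


# Sample data; a real script would read the pr object from stdin
pr = {"number": 1234, "url": "https://github.com/anthropics/claude-code/pull/1234"}

print(f"{GREEN}main{RESET}")                   # row 1: green text
print(link(pr["url"], f"PR #{pr['number']}"))  # row 2: clickable text
```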

### Size output to the terminal

To fit your status line to the terminal, read the size that Claude Code passes to your script. Claude Code puts the width in the `COLUMNS` environment variable and the height in `LINES`, and updates both each time it [runs your script](#when-the-status-line-updates). Calls that ask the terminal directly, such as `stty size`, can fail because your script isn't connected to the terminal.

To keep a line from being cut off with `…`, make it at least four columns narrower than the terminal. Those four columns leave room for the spacing Claude Code adds on each side.

This Bash example subtracts those four columns from the terminal width:

```bash theme={null}
max_width=$((COLUMNS - 4))
```

In an 80-column terminal, `max_width` is 76. If you set [`padding`](#manually-configure-a-status-line), also subtract twice its value from `max_width`.

When you measure a line, count an emoji such as 📁 as two columns.
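
These sizing rules can be sketched as a trimming function. The helper names and the 80-column fallback are assumptions, and the width check is an approximation based on Unicode East Asian Width: it expects plain text without ANSI escape codes and can miscount combining characters or multi-codepoint emoji.

```python
import os
import unicodedata


def display_width(text):
    """Hypothetical helper: count wide characters, such as 📁, as two columns."""
    return sum(2 if unicodedata.east_asian_width(ch) in ("W", "F") else 1 for ch in text)


def fit(text, columns, padding=0):
    """Hypothetical helper: trim text to the width available to the status line."""
    # Four columns of built-in spacing, plus twice the configured padding
    max_width = columns - 4 - 2 * padding
    kept, used = [], 0
    for ch in text:
        used += display_width(ch)
        if used > max_width:
            break
        kept.append(ch)
    return "".join(kept)


# Assumed fallback of 80 for runs outside Claude Code
columns = int(os.environ.get("COLUMNS") or 80)
print(fit("[Opus] 📁 my-project | 8% context", columns, padding=2))
```

If you use colors, trim the plain text first and add the escape codes afterward, so they don't count toward the width.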

## Available data

Claude Code sends the following JSON fields to your script via stdin:

| Field | Description |
| - | - |
| `model.id`, `model.display_name` | Current model identifier and display name |
| `cwd`, `workspace.current_dir` | Current working directory. Both fields contain the same value; `workspace.current_dir` is preferred for consistency with `workspace.project_dir`. |
| `workspace.project_dir` | Directory where Claude Code was launched, which may differ from `cwd` if the working directory changes during a session |
| `workspace.added_dirs` | Additional directories added via `/add-dir` or `--add-dir`. Empty array if none have been added |
| `workspace.git_worktree` | Git worktree name when the current directory is inside a linked worktree created with `git worktree add`. Absent in the main working tree. Populated for any git worktree, unlike `worktree.*`, which is present only while the session is in a [worktree session](/docs/en/worktrees) |
| `workspace.repo.host`, `workspace.repo.owner`, `workspace.repo.name` | Repository identity parsed from the `origin` remote, for example, `"github.com"`, `"anthropics"`, `"claude-code"`. Absent outside a git repository or when no `origin` remote is configured. For a gitlab.com project nested in subgroups, `owner` is the full namespace path with slashes, such as `"group/subgroup"` |
| `cost.total_cost_usd` | Estimated session cost in USD, computed client-side at list price unless a [`modelPricing`](/docs/en/settings-reference#modelpricing) table is in effect. May differ from your actual bill. Resets to \$0 when `/clear` starts a new session |
| `cost.total_duration_ms` | Total wall-clock time the session has been running, in milliseconds. Accumulates across resumes and doesn't include time while the session isn't running |
| `cost.total_api_duration_ms` | Total time spent waiting for API responses in milliseconds |
| `cost.total_lines_added`, `cost.total_lines_removed` | Number of lines of code added and removed |
| `context_window.total_input_tokens`, `context_window.total_output_tokens` | Token counts currently in the context window, from the most recent API response. Input includes cache reads and writes |
| `context_window.context_window_size` | Maximum context window size in tokens |
| `context_window.used_percentage` | Pre-calculated percentage of context used, described in [context window fields](#context-window-fields) |
| `context_window.remaining_percentage` | `100` minus `used_percentage` |
| `context_window.current_usage` | Token counts from the last API call, described in [context window fields](#context-window-fields) |
| `exceeds_200k_tokens` | Whether the total token count (input, cache, and output tokens combined) from the most recent API response exceeds 200k. This is a fixed threshold regardless of actual context window size. |
| `fast_mode` | Whether [fast mode](/docs/en/fast-mode) is enabled for the session |
| `effort.level` | Reasoning effort level set for the session (`low`, `medium`, `high`, `xhigh`, or `max`), not a level set by a skill, a subagent, or `ultrathink`. If you set a level the model doesn't support, this shows the level Claude Code ran instead. When you change the level, the new level shows here even before it [starts](/docs/en/model-config#when-a-new-effort-level-starts). If `CLAUDE_CODE_EFFORT_LEVEL` sets a level, this shows that level. Absent when the current model does not support the effort parameter |
| `thinking.enabled` | Whether extended thinking is enabled for the session |
| `rate_limits.five_hour.used_percentage`, `rate_limits.seven_day.used_percentage` | Percentage of the 5-hour or 7-day rate limit consumed, from 0 to 100 |
| `rate_limits.five_hour.resets_at`, `rate_limits.seven_day.resets_at` | Unix epoch seconds when the 5-hour or 7-day rate limit window resets |
| `rate_limits.spend_limit.used_percentage`, `rate_limits.spend_limit.resets_at` | Behind a Claude apps gateway, how much of your spend limit you have used and when its period resets. See [spend limit fields](#spend-limit-fields). Requires Claude Code v2.1.251 or later |
| `rate_limits.spend_limit.used_usd`, `rate_limits.spend_limit.limit_usd`, `rate_limits.spend_limit.period` | Your estimated spend and your limit in US dollars, and the limit's period. These fields can be absent. See [spend limit fields](#spend-limit-fields). Requires v2.1.284 or later on both Claude Code and the gateway |
| `prompt_cache` | The session's [prompt cache](/docs/en/prompt-caching) statistics for the main conversation: hit ratio, misses, and whether the cache is warm. See [prompt cache fields](#prompt-cache-fields) for every field. Absent until the main conversation's first API response. Requires Claude Code v2.1.251 or later |
| `session_id` | Unique session identifier |
| `session_name` | Session name. Uses the custom name set with the `--name` flag or `/rename` when one exists, otherwise the AI-generated session title. The [default display name](/docs/en/sessions#name-your-sessions), such as `my-app-3f`, doesn't populate this field. Absent when the session has neither a custom name nor an AI-generated title |
| `prompt_id` | UUID identifying the user prompt currently being processed. Matches the [`prompt.id` attribute on OpenTelemetry events](/docs/en/monitoring-usage#event-correlation-attributes). Absent until the first user input |
| `transcript_path` | Path to the conversation transcript file |
| `version` | Claude Code version |
| `output_style.name` | Name of the current output style |
| `vim.mode` | Current vim mode (`NORMAL`, `INSERT`, `VISUAL`, or `VISUAL LINE`) when [vim mode](/docs/en/interactive-mode#vim-editor-mode) is enabled |
| `agent.name` | Agent name when running with the `--agent` flag or agent settings configured |
| `pr.number`, `pr.url` | Open pull request for the current branch. Mirrors the PR badge in the footer. In a repository with a GitLab remote, Claude Code fills these fields from the branch's open [merge request](/docs/en/interactive-mode#gitlab-merge-requests) instead, so `pr.number` is the merge request number. Merge request data requires Claude Code v2.1.234 or later. Absent when not in a git repository, until a pull request or merge request is found, or once it merges or closes |
| `pr.review_state` | Review status of the open PR: `approved`, `pending`, `changes_requested`, or `draft`. May be independently absent even when `pr` is present |
| `pr.kind` | `mr` when `pr` describes a [GitLab merge request](/docs/en/interactive-mode#gitlab-merge-requests). Absent for GitHub pull requests. For a merge request, Claude Code sets `review_state` to `approved` when GitLab reports it mergeable, `pending` for any other open state, and `draft` for a draft. Requires Claude Code v2.1.234 or later |
| `worktree.name` | Name of the active worktree. Present only while the session is in a [worktree session](/docs/en/worktrees) |
| `worktree.path` | Absolute path to the worktree directory |
| `worktree.branch` | Git branch name for the worktree (for example, `"worktree-my-feature"`). Absent for hook-based worktrees |
| `worktree.original_cwd` | The directory Claude was in before entering the worktree |
| `worktree.original_branch` | Git branch checked out before entering the worktree. Absent for hook-based worktrees |
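
As one way to combine these fields, this sketch builds a location label from `workspace.repo` and the two worktree fields. The `location` helper, the label format, and the preference for `worktree.name` over `workspace.git_worktree` are assumptions:

```python
import os


def location(data):
    """Hypothetical helper: describe where the session is working."""
    workspace = data["workspace"]
    repo = workspace.get("repo")  # absent outside git or without an origin remote
    if repo:
        label = f"{repo['owner']}/{repo['name']}"
    else:
        label = os.path.basename(workspace["current_dir"])

    # Assumed preference: worktree session name first, then any linked git worktree
    tree = data.get("worktree", {}).get("name") or workspace.get("git_worktree")
    return f"{label} ({tree})" if tree else label


# Sample data; a real script would use json.load(sys.stdin)
sample = {
    "workspace": {
        "current_dir": "/current/working/directory",
        "git_worktree": "feature-xyz",
        "repo": {"host": "github.com", "owner": "anthropics", "name": "claude-code"},
    }
}
print(location(sample))  # anthropics/claude-code (feature-xyz)
```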

> **Full JSON schema**
>
> Your status line command receives this JSON structure via stdin:
>
> ```json theme={null}
> {
>   "cwd": "/current/working/directory",
>   "session_id": "abc123...",
>   "session_name": "my-session",
>   "prompt_id": "550e8400-e29b-41d4-a716-446655440000",
>   "transcript_path": "/path/to/transcript.jsonl",
>   "model": {
>     "id": "claude-opus-5-5",
>     "display_name": "Opus"
>   },
>   "workspace": {
>     "current_dir": "/current/working/directory",
>     "project_dir": "/original/project/directory",
>     "added_dirs": [],
>     "git_worktree": "feature-xyz",
>     "repo": {
>       "host": "github.com",
>       "owner": "anthropics",
>       "name": "claude-code"
>     }
>   },
>   "version": "2.1.90",
>   "output_style": {
>     "name": "default"
>   },
>   "cost": {
>     "total_cost_usd": 0.01234,
>     "total_duration_ms": 45000,
>     "total_api_duration_ms": 2300,
>     "total_lines_added": 156,
>     "total_lines_removed": 23
>   },
>   "context_window": {
>     "total_input_tokens": 15500,
>     "total_output_tokens": 1200,
>     "context_window_size": 200000,
>     "used_percentage": 8,
>     "remaining_percentage": 92,
>     "current_usage": {
>       "input_tokens": 8500,
>       "output_tokens": 1200,
>       "cache_creation_input_tokens": 5000,
>       "cache_read_input_tokens": 2000
>     }
>   },
>   "exceeds_200k_tokens": false,
>   "prompt_cache": {
>     "warm": true,
>     "caching_observed": true,
>     "ttl": "1h",
>     "expires_at": 1738429200,
>     "requests": 14,
>     "misses": 2,
>     "expected_rebuilds": 1,
>     "hit_ratio": 0.91,
>     "cache_write_tokens": 352000,
>     "miss_recache_tokens": 310200,
>     "last_miss_at": 1738425230,
>     "last_miss_cause": {
>       "causes": ["tools_changed"],
>       "tools_added": 2,
>       "tools_removed": 0
>     },
>     "miss_causes": {
>       "tools_changed": 2
>     },
>     "recache_tokens_if_cold": 45000
>   },
>   "fast_mode": false,
>   "effort": {
>     "level": "high"
>   },
>   "thinking": {
>     "enabled": true
>   },
>   "rate_limits": {
>     "five_hour": {
>       "used_percentage": 23.5,
>       "resets_at": 1738425600
>     },
>     "seven_day": {
>       "used_percentage": 41.2,
>       "resets_at": 1738857600
>     },
>     "spend_limit": {
>       "used_percentage": 62.8,
>       "resets_at": 1740787200,
>       "used_usd": 314.12,
>       "limit_usd": 500,
>       "period": "monthly"
>     }
>   },
>   "vim": {
>     "mode": "NORMAL"
>   },
>   "agent": {
>     "name": "security-reviewer"
>   },
>   "pr": {
>     "number": 1234,
>     "url": "https://github.com/anthropics/claude-code/pull/1234",
>     "review_state": "pending"
>   },
>   "worktree": {
>     "name": "my-feature",
>     "path": "/path/to/.claude/worktrees/my-feature",
>     "branch": "worktree-my-feature",
>     "original_cwd": "/path/to/project",
>     "original_branch": "main"
>   }
> }
> ```
>
> **Fields that may be absent** (not present in JSON):
>
> * `session_name`: appears when a custom name has been set with `--name` or `/rename`, or once an AI-generated session title exists. The default display name, such as `my-app-3f`, doesn't populate it
> * `prompt_id`: appears only after the first user input
> * `workspace.git_worktree`: appears only when the current directory is inside a linked git worktree
> * `workspace.repo`: appears only inside a git repository with an `origin` remote configured
> * `effort`: appears only when the current model supports the reasoning effort parameter
> * `vim`: appears only when vim mode is enabled
> * `agent`: appears only when running with the `--agent` flag or agent settings configured
> * `pr`: appears only while an open PR or GitLab merge request is found for the current branch, and is removed once it merges or closes. `pr.review_state` and `pr.kind` may be independently absent
> * `worktree`: appears only while the session is in a [worktree session](/docs/en/worktrees). When present, `branch` and `original_branch` may also be absent for hook-based worktrees
> * `rate_limits`: appears only for claude.ai Pro, Max, and Ultra subscribers, or behind a Claude apps gateway that sets a spend limit for you. Even then, it appears only after the first API response in the session. Each window (`five_hour`, `seven_day`, `spend_limit`) may be independently absent, and Claude Code drops a window once its `resets_at` time passes. Use `jq -r '.rate_limits.five_hour.used_percentage // empty'` to handle absence gracefully.
> * `prompt_cache`: appears after the main conversation's first API response. See [prompt cache fields](#prompt-cache-fields)
>
> **Fields that may be `null`**:
>
> * `context_window.current_usage`: see [context window fields](#context-window-fields)
> * `context_window.used_percentage`, `context_window.remaining_percentage`: may be `null` early in the session
>
> In your scripts, use conditional access for fields that may be absent and fallback defaults for fields that may be `null`.
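
Absent and `null` fields need slightly different handling. A minimal sketch, where the `summary` helper and its output format are hypothetical:

```python
import json


def summary(data):
    """Hypothetical helper: tolerate both null and absent fields."""
    # null becomes None in Python, so fall back to a default with "or"
    pct = data["context_window"].get("used_percentage") or 0
    parts = [f"{int(pct)}% context"]

    # rate_limits and each window may be absent, so skip the segment if missing
    five_hour = data.get("rate_limits", {}).get("five_hour")
    if five_hour is not None:
        parts.append(f"5h {five_hour['used_percentage']}%")
    return " | ".join(parts)


# Sample payloads; a real script would use json.load(sys.stdin)
early = json.loads('{"context_window": {"used_percentage": null}}')
later = {
    "context_window": {"used_percentage": 8},
    "rate_limits": {"five_hour": {"used_percentage": 23.5, "resets_at": 1738425600}},
}
print(summary(early))  # 0% context
print(summary(later))  # 8% context | 5h 23.5%
```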

### Context window fields

The `context_window` object describes the live context window from the most recent API response.

* **Combined totals** (`total_input_tokens`, `total_output_tokens`): tokens currently in the context window. `total_input_tokens` is the sum of `input_tokens`, `cache_creation_input_tokens`, and `cache_read_input_tokens`; `total_output_tokens` is the output tokens from the most recent response. Both are `0` before the first API response.
* **Per-component usage** (`current_usage`): the same token counts broken out by category. Use this when you need cache hits separate from fresh input. `current_usage` is `null` until the conversation has an API response, and `null` or all zeros after `/compact` until the next API call. Treat both as empty.

The `current_usage` object contains:

* `input_tokens`: fresh (uncached) input tokens in the current context
* `output_tokens`: output tokens generated
* `cache_creation_input_tokens`: tokens written to cache
* `cache_read_input_tokens`: tokens read from cache

For what the cache fields mean and how they're billed, see [check cache performance](/docs/en/prompt-caching#check-cache-performance).

In a local session, `used_percentage` is `total_input_tokens` as a percentage of your [auto-compact window](/docs/en/model-config#context-window-and-auto-compaction), or of `context_window_size` when auto-compact is off. To track usage against the model's full context window, calculate `total_input_tokens * 100 / context_window_size`. Before v2.1.336, `used_percentage` was a percentage of `context_window_size`.
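
This sketch applies that formula to the sample values from the JSON schema and treats a `null` or all-zero `current_usage` as empty. Both helper names are hypothetical:

```python
def full_window_pct(ctx):
    """Hypothetical helper: usage as a percentage of the model's full window."""
    return ctx["total_input_tokens"] * 100 / ctx["context_window_size"]


def cache_reads(ctx):
    """Hypothetical helper: cache read tokens, or None when usage is empty."""
    usage = ctx.get("current_usage")
    # null and all zeros both mean there is nothing to show yet
    if not usage or not any(usage.values()):
        return None
    return usage["cache_read_input_tokens"]


# Sample data; a real script would read context_window from stdin
ctx = {
    "total_input_tokens": 15500,  # 8500 + 5000 + 2000
    "context_window_size": 200000,
    "current_usage": {
        "input_tokens": 8500,
        "output_tokens": 1200,
        "cache_creation_input_tokens": 5000,
        "cache_read_input_tokens": 2000,
    },
}
print(full_window_pct(ctx))  # 7.75
print(cache_reads(ctx))      # 2000
```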

### Spend limit fields

Behind a [Claude apps gateway with spend limits](/docs/en/claude-apps-gateway-spend-limits#usage-warnings-in-claude-code), the `rate_limits.spend_limit` object describes the spend limit that applies to you. It appears after the session's first API response and requires Claude Code v2.1.251 or later. Your script receives its fields on separate schedules:

* `used_percentage` and `resets_at`: come with every response, so they are present whenever `spend_limit` is. `used_percentage` runs from 0 to 100, or above 100 once you exceed the limit, and `resets_at` is the Unix epoch seconds when the limit's period resets.
* `used_usd`, `limit_usd`, and `period`: your estimated spend so far and your limit in US dollars, and the period the limit covers, one of `daily`, `weekly`, or `monthly`. The gateway [computes `used_usd` from token counts](/docs/en/claude-apps-gateway-spend-limits#how-requests-are-priced), so it's an estimate and not a billed amount. Claude Code reads these three fields from the gateway in a separate request, about every five minutes while you send requests. The dollar amounts can therefore be about five minutes older than `used_percentage`, and the two may briefly disagree. Requires v2.1.284 or later on both Claude Code and the gateway.

Treat `used_usd`, `limit_usd`, and `period` as optional even when `spend_limit` is present, because your script receives the percentage before them. Read each with a fallback in your script, such as `jq -r '.rate_limits.spend_limit.used_usd // empty'`. Before Claude Code v2.1.295, they stayed absent if you set `CLAUDE_CODE_DISABLE_NONESSENTIAL_TRAFFIC`, which turned that request off.
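
One way to handle the two schedules is to always show the percentage and append the other fields once they arrive. A minimal sketch, where the `spend_segment` helper and its wording are assumptions:

```python
def spend_segment(data):
    """Hypothetical helper: format the spend limit, skipping missing parts."""
    spend = data.get("rate_limits", {}).get("spend_limit")
    if spend is None:
        return ""

    # used_percentage is present whenever spend_limit is
    text = f"spend {spend['used_percentage']}%"

    # The dollar amounts and period are optional and may arrive later
    used, limit = spend.get("used_usd"), spend.get("limit_usd")
    if used is not None and limit is not None:
        text += f" (${used:.2f} of ${limit:.2f})"
    if spend.get("period"):
        text += f" {spend['period']}"
    return text


# Sample data; a real script would use json.load(sys.stdin)
sample = {"rate_limits": {"spend_limit": {
    "used_percentage": 62.8,
    "resets_at": 1740787200,
    "used_usd": 314.12,
    "limit_usd": 500,
    "period": "monthly",
}}}
print(spend_segment(sample))  # spend 62.8% ($314.12 of $500.00) monthly
```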

### Prompt cache fields

The `prompt_cache` object summarizes how the session's main conversation is using the [prompt cache](/docs/en/prompt-caching). Claude Code computes it from the cache token counts in the API's responses, so it works on every provider.

The object appears after the main conversation's first API response. Claude Code doesn't count subagent requests in these statistics. Requires Claude Code v2.1.251 or later.

The table lists each field with its meaning. Timestamps are Unix epoch seconds, the same unit as `rate_limits.*.resets_at`. A short status line usually shows one or two of these; `warm` and `hit_ratio` summarize the cache state most directly.

| Field | Description |
| - | - |
| `warm` | Whether the cached prefix is still within its TTL. `false` when the last response reported no cache tokens, even while `caching_observed` is `true` |
| `caching_observed` | Whether any response this session reported cache tokens. `false` means prompt caching is off, or your provider or gateway doesn't report it |
| `ttl` | [Cache lifetime](/docs/en/prompt-caching#cache-lifetime) of the current cached prefix: `"5m"` or `"1h"` |
| `expires_at` | When the cached prefix leaves its TTL and goes cold, in epoch seconds. `null` when the last response reported no cache tokens |
| `requests` | API requests recorded for the main conversation this session |
| `misses` | Requests that re-processed content the cache already held. A request counts as a miss when its cache reads fall short by more than 5% and at least 2,000 tokens of what it could have read from cache, and no compaction or tool-result clearing explains the shortfall |
| `expected_rebuilds` | Cache rebuilds that followed a compaction or a clearing of old tool results |
| `hit_ratio` | Cache read tokens as a fraction of all input tokens this session, from 0 to 1. The denominator counts cache reads, cache writes, and uncached input. `null` while those counts are all zero |
| `cache_write_tokens` | All tokens written to the cache this session |
| `miss_recache_tokens` | Tokens written to the cache by the requests counted as misses |
| `last_miss_at` | When the last miss happened, in epoch seconds. `null` while the session has no misses |
| `last_miss_cause` | What Claude Code identified as the likely cause of the last miss, described under [Last miss cause](#last-miss-cause). Requires Claude Code v2.1.260 or later |
| `miss_causes` | How many of this session's diagnosed misses had each cause, keyed by the same cause names as `last_miss_cause`. Requires Claude Code v2.1.260 or later |
| `recache_tokens_if_cold` | Tokens the next request re-caches if the cache has gone cold by then. `null` right after a compaction or a clearing of old tool results, until the next request records the rewritten conversation's size |

Claude Code shows the same statistics in the terminal, on the [`/usage` command's `Prompt cache (main)` line](/docs/en/costs#prompt-cache-statistics).
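
A short cache segment might use only `caching_observed`, `warm`, and `hit_ratio`. In this sketch, the `cache_segment` helper and the choice to hide the segment when no caching is observed are assumptions:

```python
def cache_segment(data):
    """Hypothetical helper: summarize the prompt cache state."""
    cache = data.get("prompt_cache")  # absent until the first API response
    # Assumed choice: show nothing when caching is off or not reported
    if not cache or not cache["caching_observed"]:
        return ""

    state = "warm" if cache["warm"] else "cold"
    ratio = cache["hit_ratio"]  # a fraction from 0 to 1, or null
    if ratio is None:
        return f"cache {state}"
    return f"cache {state} {ratio:.0%}"


# Sample data; a real script would use json.load(sys.stdin)
sample = {"prompt_cache": {"warm": True, "caching_observed": True, "hit_ratio": 0.91}}
print(cache_segment(sample))  # cache warm 91%
```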

#### Last miss cause

The `last_miss_cause` object reports what Claude Code identified as the likely cause of the most recent miss. Its `causes` array holds one or more cause names, such as `tools_changed`, `system_prompt_changed`, `ttl_expired_5m`, or `likely_server_side`. The object is `null` until the session's first miss, and again whenever Claude Code couldn't identify a cause for the most recent miss. Requires Claude Code v2.1.260 or later.

Two causes add counts to the object:

* `tools_added` and `tools_removed`: with `tools_changed`, how many tools were added to or removed from the request
* `system_char_delta`: with `system_prompt_changed`, the change in the system prompt's length, in characters
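
This sketch turns `last_miss_cause` into a short label, using the extra counts where a cause provides them. The `miss_segment` helper, its wording, and the zero fallbacks are assumptions:

```python
def miss_segment(cache):
    """Hypothetical helper: describe the likely cause of the last cache miss."""
    miss = cache.get("last_miss_cause")
    if not miss:  # null before the first miss, or when no cause was identified
        return ""

    labels = []
    for cause in miss["causes"]:
        if cause == "tools_changed":
            added, removed = miss.get("tools_added", 0), miss.get("tools_removed", 0)
            labels.append(f"tools +{added}/-{removed}")
        elif cause == "system_prompt_changed":
            delta = miss.get("system_char_delta", 0)
            labels.append(f"prompt {delta:+d} chars")
        else:
            # Other causes carry no counts, so show the name as-is
            labels.append(cause)
    return "miss: " + ", ".join(labels)


# Sample data; a real script would pass the prompt_cache object from stdin
sample = {"last_miss_cause": {"causes": ["tools_changed"], "tools_added": 2, "tools_removed": 0}}
print(miss_segment(sample))  # miss: tools +2/-0
```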

## Examples

These examples show common status line patterns. To use any example:

1. Save the script to a file like `~/.claude/statusline.sh` (or `.py`/`.js`)
2. Make it executable: `chmod +x ~/.claude/statusline.sh`
3. Add the path to your [settings](#manually-configure-a-status-line)

The Bash examples use [`jq`](https://jqlang.org/) to parse JSON.

### Context window usage

Display the current model and context usage with a visual progress bar.

Each script reads JSON from stdin, extracts the `used_percentage` field, and builds a 10-character bar where filled blocks (▓) represent usage:

![A status line showing model name and a progress bar with percentage](https://mintcdn.com/claude-code/DEDiQLmRznKLGtmF/images/statusline-context-window-usage.png?fit=max\&auto=format\&n=DEDiQLmRznKLGtmF\&q=85\&s=bb178ae4f89a1fcb328c91593c68ded4)

```bash Bash theme={null}
#!/bin/bash
# Read all of stdin into a variable
input=$(cat)

# Extract fields with jq, "// 0" provides fallback for null
MODEL=$(echo "$input" | jq -r '.model.display_name')
PCT=$(echo "$input" | jq -r '.context_window.used_percentage // 0' | cut -d. -f1)

# Build progress bar: printf -v creates a run of spaces, then
# ${var// /▓} replaces each space with a block character
BAR_WIDTH=10
FILLED=$((PCT * BAR_WIDTH / 100))
EMPTY=$((BAR_WIDTH - FILLED))
BAR=""
[ "$FILLED" -gt 0 ] && printf -v FILL "%${FILLED}s" && BAR="${FILL// /▓}"
[ "$EMPTY" -gt 0 ] && printf -v PAD "%${EMPTY}s" && BAR="${BAR}${PAD// /░}"

echo "[$MODEL] $BAR $PCT%"
```

```python Python theme={null}
#!/usr/bin/env python3
import json, sys

# json.load reads and parses stdin in one step
data = json.load(sys.stdin)
model = data['model']['display_name']
# "or 0" handles null values
pct = int(data.get('context_window', {}).get('used_percentage', 0) or 0)

# String multiplication builds the bar
filled = pct * 10 // 100
bar = '▓' * filled + '░' * (10 - filled)

print(f"[{model}] {bar} {pct}%")
```

```javascript Node.js theme={null}
#!/usr/bin/env node
// Node.js reads stdin asynchronously with events
let input = '';
process.stdin.on('data', chunk => input += chunk);
process.stdin.on('end', () => {
    const data = JSON.parse(input);
    const model = data.model.display_name;
    // Optional chaining (?.) handles a missing object, "|| 0" handles a null value
    const pct = Math.floor(data.context_window?.used_percentage || 0);

    // String.repeat() builds the bar
    const filled = Math.floor(pct * 10 / 100);
    const bar = '▓'.repeat(filled) + '░'.repeat(10 - filled);

    console.log(`[${model}] ${bar} ${pct}%`);
});
```
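
The scripts above assume the percentage stays between 0 and 100. If you reuse the bar for a value that might fall outside that range, one option is to clamp it first; otherwise the bar changes width, and `String.repeat()` in Node.js throws on a negative count. This minimal sketch uses a hypothetical `render_bar` helper and made-up sample values:

```python
# render_bar is a hypothetical helper, not part of Claude Code
def render_bar(used_percentage, width=10):
    """Return a fixed-width bar and the whole-number percentage it shows."""
    # "or 0" covers null; min/max keep the value in the 0-100 range
    pct = max(0, min(100, int(used_percentage or 0)))
    filled = pct * width // 100
    return '▓' * filled + '░' * (width - filled), pct

# Sample values: null, a typical reading, and an out-of-range reading
for value in (None, 25.7, 120):
    bar, pct = render_bar(value)
    print(f"{bar} {pct}%")
```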

### Git status with colors

Show the git branch with color-coded indicators for staged and modified files. These scripts use [ANSI escape codes](https://en.wikipedia.org/wiki/ANSI_escape_code#Colors) for terminal colors: `\033[32m` is green, `\033[33m` is yellow, and `\033[0m` resets to the default.

![A status line showing model, directory, git branch, and colored indicators for staged and modified files](https://mintcdn.com/claude-code/DEDiQLmRznKLGtmF/images/statusline-git-context.png?fit=max\&auto=format\&n=DEDiQLmRznKLGtmF\&q=85\&s=13792de4192ad33a22ae8035462f636f)

Each script checks if the current directory is a git repository, counts staged and modified files, and displays color-coded indicators:

```bash Bash theme={null}
#!/bin/bash
input=$(cat)

MODEL=$(echo "$input" | jq -r '.model.display_name')
DIR=$(echo "$input" | jq -r '.workspace.current_dir')

GREEN='\033[32m'
YELLOW='\033[33m'
RESET='\033[0m'

if git rev-parse --git-dir > /dev/null 2>&1; then
    BRANCH=$(git branch --show-current 2>/dev/null)
    STAGED=$(git diff --cached --numstat 2>/dev/null | wc -l | tr -d ' ')
    MODIFIED=$(git diff --numstat 2>/dev/null | wc -l | tr -d ' ')

    GIT_STATUS=""
    [ "$STAGED" -gt 0 ] && GIT_STATUS="${GREEN}+${STAGED}${RESET}"
    [ "$MODIFIED" -gt 0 ] && GIT_STATUS="${GIT_STATUS}${YELLOW}~${MODIFIED}${RESET}"

    echo -e "[$MODEL] 📁 ${DIR##*/} | 🌿 $BRANCH $GIT_STATUS"
else
    echo "[$MODEL] 📁 ${DIR##*/}"
fi
```

```python Python theme={null}
#!/usr/bin/env python3
import json, sys, subprocess, os

data = json.load(sys.stdin)
model = data['model']['display_name']
directory = os.path.basename(data['workspace']['current_dir'])

GREEN, YELLOW, RESET = '\033[32m', '\033[33m', '\033[0m'

try:
    subprocess.check_output(['git', 'rev-parse', '--git-dir'], stderr=subprocess.DEVNULL)
    branch = subprocess.check_output(['git', 'branch', '--show-current'], text=True).strip()
    staged_output = subprocess.check_output(['git', 'diff', '--cached', '--numstat'], text=True).strip()
    modified_output = subprocess.check_output(['git', 'diff', '--numstat'], text=True).strip()
    staged = len(staged_output.split('\n')) if staged_output else 0
    modified = len(modified_output.split('\n')) if modified_output else 0

    git_status = f"{GREEN}+{staged}{RESET}" if staged else ""
    git_status += f"{YELLOW}~{modified}{RESET}" if modified else ""

    print(f"[{model}] 📁 {directory} | 🌿 {branch} {git_status}")
except:
    print(f"[{model}] 📁 {directory}")
```

```javascript Node.js theme={null}
#!/usr/bin/env node
const { execSync } = require('child_process');
const path = require('path');

let input = '';
process.stdin.on('data', chunk => input += chunk);
process.stdin.on('end', () => {
    const data = JSON.parse(input);
    const model = data.model.display_name;
    const dir = path.basename(data.workspace.current_dir);

    const GREEN = '\x1b[32m', YELLOW = '\x1b[33m', RESET = '\x1b[0m';

    try {
        execSync('git rev-parse --git-dir', { stdio: 'ignore' });
        const branch = execSync('git branch --show-current', { encoding: 'utf8' }).trim();
        const staged = execSync('git diff --cached --numstat', { encoding: 'utf8' }).trim().split('\n').filter(Boolean).length;
        const modified = execSync('git diff --numstat', { encoding: 'utf8' }).trim().split('\n').filter(Boolean).length;

        let gitStatus = staged ? `${GREEN}+${staged}${RESET}` : '';
        gitStatus += modified ? `${YELLOW}~${modified}${RESET}` : '';

        console.log(`[${model}] 📁 ${dir} | 🌿 ${branch} ${gitStatus}`);
    } catch {
        console.log(`[${model}] 📁 ${dir}`);
    }
});
```
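
As an alternative to running `git diff` twice, you could get both counts from a single `git status --porcelain` call, where the first column of each line describes the index and the second describes the working tree. This sketch also passes the directory to `git -C`, assuming you want the repository at `workspace.current_dir`. The helper names and sample output are hypothetical:

```python
import subprocess

# count_changes and git_changes are hypothetical helpers
def count_changes(porcelain):
    """Count staged and modified files in `git status --porcelain` output."""
    staged = modified = 0
    for line in porcelain.splitlines():
        if len(line) < 2 or line[:2] in ('??', '!!'):
            continue  # skip untracked and ignored entries
        if line[0] != ' ':
            staged += 1  # first column: change recorded in the index
        if line[1] != ' ':
            modified += 1  # second column: change in the working tree
    return staged, modified

def git_changes(directory):
    """Return (staged, modified), or None if git fails for this directory."""
    try:
        # Don't strip() the output: a leading space is a meaningful column
        out = subprocess.check_output(
            ['git', '-C', directory, 'status', '--porcelain'],
            text=True, stderr=subprocess.DEVNULL)
    except (subprocess.CalledProcessError, OSError):
        return None
    return count_changes(out)

sample = "M  staged.py\n M edited.py\nMM both.py\n?? new.py\n"
print(count_changes(sample))  # (2, 2)
```

Files with merge conflicts count in both columns here, so the numbers may differ from the `git diff --numstat` approach during a merge.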

### Cost and duration tracking

Track your session's estimated cost and elapsed time with the `cost.total_cost_usd` and `cost.total_duration_ms` [fields](#available-data).

Each script formats cost as currency and converts milliseconds to minutes and seconds:

![A status line showing model name, session cost, and duration](https://mintcdn.com/claude-code/DEDiQLmRznKLGtmF/images/statusline-cost-tracking.png?fit=max\&auto=format\&n=DEDiQLmRznKLGtmF\&q=85\&s=7352e6b2a0593d8329efd784145667bf)

```bash Bash theme={null}
#!/bin/bash
input=$(cat)

MODEL=$(echo "$input" | jq -r '.model.display_name')
COST=$(echo "$input" | jq -r '.cost.total_cost_usd // 0')
DURATION_MS=$(echo "$input" | jq -r '.cost.total_duration_ms // 0')

COST_FMT=$(printf '$%.2f' "$COST")
DURATION_SEC=$((DURATION_MS / 1000))
MINS=$((DURATION_SEC / 60))
SECS=$((DURATION_SEC % 60))

echo "[$MODEL] 💰 $COST_FMT | ⏱️ ${MINS}m ${SECS}s"
```

```python Python theme={null}
#!/usr/bin/env python3
import json, sys

data = json.load(sys.stdin)
model = data['model']['display_name']
cost = data.get('cost', {}).get('total_cost_usd', 0) or 0
duration_ms = data.get('cost', {}).get('total_duration_ms', 0) or 0

duration_sec = duration_ms // 1000
mins, secs = duration_sec // 60, duration_sec % 60

print(f"[{model}] 💰 ${cost:.2f} | ⏱️ {mins}m {secs}s")
```

```javascript Node.js theme={null}
#!/usr/bin/env node
let input = '';
process.stdin.on('data', chunk => input += chunk);
process.stdin.on('end', () => {
    const data = JSON.parse(input);
    const model = data.model.display_name;
    const cost = data.cost?.total_cost_usd || 0;
    const durationMs = data.cost?.total_duration_ms || 0;

    const durationSec = Math.floor(durationMs / 1000);
    const mins = Math.floor(durationSec / 60);
    const secs = durationSec % 60;

    console.log(`[${model}] 💰 $${cost.toFixed(2)} | ⏱️ ${mins}m ${secs}s`);
});
```
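
For long sessions, a value like `125m 0s` is hard to read at a glance. One way to shorten it is to roll minutes into hours, as in this sketch with a hypothetical `format_duration` helper that takes the `cost.total_duration_ms` value:

```python
# format_duration is a hypothetical helper, not part of Claude Code
def format_duration(duration_ms):
    """Format milliseconds as "Xm Ys", or "Xh Ym" from one hour onward."""
    total_sec = int(duration_ms or 0) // 1000  # "or 0" handles null
    mins, secs = divmod(total_sec, 60)
    hours, mins = divmod(mins, 60)
    if hours:
        return f"{hours}h {mins}m"  # drop seconds to keep the line short
    return f"{mins}m {secs}s"

print(format_duration(125_000))    # 2m 5s
print(format_duration(7_500_000))  # 2h 5m
```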

### Display multiple lines

Your script can output multiple lines to create a richer display.

![A multi-line status line showing model name, directory, git branch on the first line, and a context usage progress bar with cost and duration on the second line](https://mintcdn.com/claude-code/DEDiQLmRznKLGtmF/images/statusline-multiline.png?fit=max\&auto=format\&n=DEDiQLmRznKLGtmF\&q=85\&s=2238cb200c8dfb9b9f8c83ef0f82fcf9)

This example combines several techniques: threshold-based colors (green under 70%, yellow 70-89%, red 90%+), a progress bar, and git branch info. Each `echo`, `print`, or `console.log` statement creates a separate row:

```bash Bash theme={null}
#!/bin/bash
input=$(cat)

MODEL=$(echo "$input" | jq -r '.model.display_name')
DIR=$(echo "$input" | jq -r '.workspace.current_dir')
COST=$(echo "$input" | jq -r '.cost.total_cost_usd // 0')
PCT=$(echo "$input" | jq -r '.context_window.used_percentage // 0' | cut -d. -f1)
DURATION_MS=$(echo "$input" | jq -r '.cost.total_duration_ms // 0')

CYAN='\033[36m'; GREEN='\033[32m'; YELLOW='\033[33m'; RED='\033[31m'; RESET='\033[0m'

# Pick bar color based on context usage
if [ "$PCT" -ge 90 ]; then BAR_COLOR="$RED"
elif [ "$PCT" -ge 70 ]; then BAR_COLOR="$YELLOW"
else BAR_COLOR="$GREEN"; fi

FILLED=$((PCT / 10)); EMPTY=$((10 - FILLED))
printf -v FILL "%${FILLED}s"; printf -v PAD "%${EMPTY}s"
BAR="${FILL// /█}${PAD// /░}"

MINS=$((DURATION_MS / 60000)); SECS=$(((DURATION_MS % 60000) / 1000))

BRANCH=""
git rev-parse --git-dir > /dev/null 2>&1 && BRANCH=" | 🌿 $(git branch --show-current 2>/dev/null)"

echo -e "${CYAN}[$MODEL]${RESET} 📁 ${DIR##*/}$BRANCH"
COST_FMT=$(printf '$%.2f' "$COST")
echo -e "${BAR_COLOR}${BAR}${RESET} ${PCT}% | ${YELLOW}${COST_FMT}${RESET} | ⏱️ ${MINS}m ${SECS}s"
```

```python Python theme={null}
#!/usr/bin/env python3
import json, sys, subprocess, os

data = json.load(sys.stdin)
model = data['model']['display_name']
directory = os.path.basename(data['workspace']['current_dir'])
cost = data.get('cost', {}).get('total_cost_usd', 0) or 0
pct = int(data.get('context_window', {}).get('used_percentage', 0) or 0)
duration_ms = data.get('cost', {}).get('total_duration_ms', 0) or 0

CYAN, GREEN, YELLOW, RED, RESET = '\033[36m', '\033[32m', '\033[33m', '\033[31m', '\033[0m'

bar_color = RED if pct >= 90 else YELLOW if pct >= 70 else GREEN
filled = pct // 10
bar = '█' * filled + '░' * (10 - filled)

mins, secs = duration_ms // 60000, (duration_ms % 60000) // 1000

try:
    branch = subprocess.check_output(['git', 'branch', '--show-current'], text=True, stderr=subprocess.DEVNULL).strip()
    branch = f" | 🌿 {branch}" if branch else ""
except:
    branch = ""

print(f"{CYAN}[{model}]{RESET} 📁 {directory}{branch}")
print(f"{bar_color}{bar}{RESET} {pct}% | {YELLOW}${cost:.2f}{RESET} | ⏱️ {mins}m {secs}s")
```

```javascript Node.js theme={null}
#!/usr/bin/env node
const { execSync } = require('child_process');
const path = require('path');

let input = '';
process.stdin.on('data', chunk => input += chunk);
process.stdin.on('end', () => {
    const data = JSON.parse(input);
    const model = data.model.display_name;
    const dir = path.basename(data.workspace.current_dir);
    const cost = data.cost?.total_cost_usd || 0;
    const pct = Math.floor(data.context_window?.used_percentage || 0);
    const durationMs = data.cost?.total_duration_ms || 0;

    const CYAN = '\x1b[36m', GREEN = '\x1b[32m', YELLOW = '\x1b[33m', RED = '\x1b[31m', RESET = '\x1b[0m';

    const barColor = pct >= 90 ? RED : pct >= 70 ? YELLOW : GREEN;
    const filled = Math.floor(pct / 10);
    const bar = '█'.repeat(filled) + '░'.repeat(10 - filled);

    const mins = Math.floor(durationMs / 60000);
    const secs = Math.floor((durationMs % 60000) / 1000);

    let branch = '';
    try {
        branch = execSync('git branch --show-current', { encoding: 'utf8', stdio: ['pipe', 'pipe', 'ignore'] }).trim();
        branch = branch ? ` | 🌿 ${branch}` : '';
    } catch {}

    console.log(`${CYAN}[${model}]${RESET} 📁 ${dir}${branch}`);
    console.log(`${barColor}${bar}${RESET} ${pct}% | ${YELLOW}$${cost.toFixed(2)}${RESET} | ⏱️ ${mins}m ${secs}s`);
});
```
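
If you expect to tune the cutoffs or add more levels, a lookup table may be easier to edit than chained conditionals. This sketch uses the same 70% and 90% cutoffs; the `THRESHOLDS` table and `pick_color` helper are hypothetical names:

```python
GREEN, YELLOW, RED = '\033[32m', '\033[33m', '\033[31m'

# Hypothetical table of (minimum percentage, color), highest cutoff first
THRESHOLDS = [(90, RED), (70, YELLOW), (0, GREEN)]

def pick_color(pct, thresholds=THRESHOLDS):
    """Return the color of the first cutoff that pct reaches."""
    for minimum, color in thresholds:
        if pct >= minimum:
            return color
    return thresholds[-1][1]  # below every cutoff: use the last color

print(f"{pick_color(75)}75%\033[0m")  # printed in yellow
```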

### Clickable links

This example creates a clickable link to your GitHub repository. Hold Cmd (macOS) or Ctrl (Windows/Linux) and click to open the link in your browser.

![A status line showing a clickable link to a GitHub repository](https://mintcdn.com/claude-code/DEDiQLmRznKLGtmF/images/statusline-links.png?fit=max\&auto=format\&n=DEDiQLmRznKLGtmF\&q=85\&s=5e0c842e143c7edcc32fc92c39f5d4fb)

Each script gets the git remote URL, converts it from SSH to HTTPS format, and wraps the repo name in OSC 8 escape codes. The Bash version uses `printf '%b'`, which interprets backslash escapes more reliably than `echo -e` across different shells:

```bash Bash theme={null}
#!/bin/bash
input=$(cat)

MODEL=$(echo "$input" | jq -r '.model.display_name')

# Convert git SSH URL to HTTPS
REMOTE=$(git remote get-url origin 2>/dev/null | sed 's/git@github.com:/https:\/\/github.com\//' | sed 's/\.git$//')

if [ -n "$REMOTE" ]; then
    REPO_NAME=$(basename "$REMOTE")
    # OSC 8 format: \e]8;;URL\a then TEXT then \e]8;;\a
    # printf %b interprets escape sequences reliably across shells
    printf '%b' "[$MODEL] 🔗 \e]8;;${REMOTE}\a${REPO_NAME}\e]8;;\a\n"
else
    echo "[$MODEL]"
fi
```

```python Python theme={null}
#!/usr/bin/env python3
import json, sys, subprocess, re, os

data = json.load(sys.stdin)
model = data['model']['display_name']

# Get git remote URL
try:
    remote = subprocess.check_output(
        ['git', 'remote', 'get-url', 'origin'],
        stderr=subprocess.DEVNULL, text=True
    ).strip()
    # Convert SSH to HTTPS format
    remote = re.sub(r'^git@github\.com:', 'https://github.com/', remote)
    remote = re.sub(r'\.git$', '', remote)
    repo_name = os.path.basename(remote)
    # OSC 8 escape sequences
    link = f"\033]8;;{remote}\a{repo_name}\033]8;;\a"
    print(f"[{model}] 🔗 {link}")
except:
    print(f"[{model}]")
```

```javascript Node.js theme={null}
#!/usr/bin/env node
const { execSync } = require('child_process');
const path = require('path');

let input = '';
process.stdin.on('data', chunk => input += chunk);
process.stdin.on('end', () => {
    const data = JSON.parse(input);
    const model = data.model.display_name;

    try {
        let remote = execSync('git remote get-url origin', { encoding: 'utf8', stdio: ['pipe', 'pipe', 'ignore'] }).trim();
        // Convert SSH to HTTPS format
        remote = remote.replace(/^git@github\.com:/, 'https://github.com/').replace(/\.git$/, '');
        const repoName = path.basename(remote);
        // OSC 8 escape sequences
        const link = `\x1b]8;;${remote}\x07${repoName}\x1b]8;;\x07`;
        console.log(`[${model}] 🔗 ${link}`);
    } catch {
        console.log(`[${model}]`);
    }
});
```
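
The scripts above only rewrite `git@github.com:` remotes. This sketch extends the conversion to other hosts and to `ssh://` URLs, assuming the host serves its web UI at the same hostname and path as the remote, which doesn't hold for every provider. The helper names and the example host are hypothetical:

```python
import re

# to_https and osc8 are hypothetical helpers
def to_https(remote):
    """Convert an SSH remote to HTTPS (assumes same host and path on the web)."""
    # ssh://user@host[:port]/path
    remote = re.sub(r'^ssh://[^@/]+@([^/:]+)(:\d+)?/', r'https://\1/', remote)
    # user@host:path
    remote = re.sub(r'^[^@/]+@([^:/]+):', r'https://\1/', remote)
    return re.sub(r'\.git$', '', remote)

def osc8(url, text):
    """Wrap text in OSC 8 escape sequences so it links to url."""
    return f"\033]8;;{url}\a{text}\033]8;;\a"

url = to_https('git@git.example.com:team/app.git')
print(url)  # https://git.example.com/team/app
print(osc8(url, 'app'))
```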

### Rate limit usage

Display claude.ai subscription rate limit usage, or your spend against a Claude apps gateway spend limit, in the status line. For subscribers, the `rate_limits` object can contain a rolling `five_hour` window and a weekly `seven_day` window. Each window provides `used_percentage`, from 0 to 100, and `resets_at`, the Unix epoch seconds when the window resets. Behind a gateway, read the `spend_limit` object, described under [spend limit fields](#spend-limit-fields).

The `rate_limits` object is present only for claude.ai Pro, Max, and Ultra subscribers, or behind a Claude apps gateway with spend limits, and only after the first API response. Each script skips any field that is absent. Behind a gateway, it prints `spend: $314.12 / $500`, or `spend: 63%` while the dollar fields are absent:

```bash Bash theme={null}
#!/bin/bash
input=$(cat)

MODEL=$(echo "$input" | jq -r '.model.display_name')
# "// empty" produces no output when rate_limits is absent
FIVE_H=$(echo "$input" | jq -r '.rate_limits.five_hour.used_percentage // empty')
WEEK=$(echo "$input" | jq -r '.rate_limits.seven_day.used_percentage // empty')

LIMITS=""
[ -n "$FIVE_H" ] && LIMITS="5h: $(printf '%.0f' "$FIVE_H")%"
[ -n "$WEEK" ] && LIMITS="${LIMITS:+$LIMITS }7d: $(printf '%.0f' "$WEEK")%"

# Behind a Claude apps gateway: dollars when the gateway reports them, else the percentage
SPEND_PCT=$(echo "$input" | jq -r '.rate_limits.spend_limit.used_percentage // empty')
SPEND_USD=$(echo "$input" | jq -r '.rate_limits.spend_limit | select(.used_usd != null) | "$\(.used_usd) / $\(.limit_usd)"')
[ -n "$SPEND_PCT" ] && LIMITS="${LIMITS:+$LIMITS }spend: ${SPEND_USD:-$(printf '%.0f' "$SPEND_PCT")%}"

[ -n "$LIMITS" ] && echo "[$MODEL] | $LIMITS" || echo "[$MODEL]"
```

```python Python theme={null}
#!/usr/bin/env python3
import json, sys

data = json.load(sys.stdin)
model = data['model']['display_name']

parts = []
rate = data.get('rate_limits', {})
five_h = rate.get('five_hour', {}).get('used_percentage')
week = rate.get('seven_day', {}).get('used_percentage')

if five_h is not None:
    parts.append(f"5h: {five_h:.0f}%")
if week is not None:
    parts.append(f"7d: {week:.0f}%")

# Behind a Claude apps gateway: dollars when the gateway reports them, else the percentage
spend = rate.get('spend_limit', {})
if spend.get('used_percentage') is not None:
    if spend.get('used_usd') is not None:
        parts.append(f"spend: ${spend['used_usd']} / ${spend['limit_usd']}")
    else:
        parts.append(f"spend: {spend['used_percentage']:.0f}%")

if parts:
    print(f"[{model}] | {' '.join(parts)}")
else:
    print(f"[{model}]")
```

```javascript Node.js theme={null}
#!/usr/bin/env node
let input = '';
process.stdin.on('data', chunk => input += chunk);
process.stdin.on('end', () => {
    const data = JSON.parse(input);
    const model = data.model.display_name;

    const parts = [];
    const fiveH = data.rate_limits?.five_hour?.used_percentage;
    const week = data.rate_limits?.seven_day?.used_percentage;

    if (fiveH != null) parts.push(`5h: ${Math.round(fiveH)}%`);
    if (week != null) parts.push(`7d: ${Math.round(week)}%`);

    // Behind a Claude apps gateway: dollars when the gateway reports them, else the percentage
    const spend = data.rate_limits?.spend_limit;
    if (spend?.used_percentage != null) {
        parts.push(spend.used_usd != null
            ? `spend: $${spend.used_usd} / $${spend.limit_usd}`
            : `spend: ${Math.round(spend.used_percentage)}%`);
    }

    console.log(parts.length ? `[${model}] | ${parts.join(' ')}` : `[${model}]`);
});
```
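
Because `resets_at` is in Unix epoch seconds, subtracting the current time gives a countdown to the next reset. This minimal sketch uses a hypothetical `time_until_reset` helper and made-up input values:

```python
import time

# time_until_reset is a hypothetical helper, not part of Claude Code
def time_until_reset(window, now=None):
    """Return "Xh Ym" until the window resets, or "" if resets_at is absent."""
    resets_at = (window or {}).get('resets_at')
    if resets_at is None:
        return ''
    now = time.time() if now is None else now
    remaining = max(0, int(resets_at - now))  # never show a negative countdown
    hours, rest = divmod(remaining, 3600)
    return f"{hours}h {rest // 60}m"

# Made-up input; a real script would use json.load(sys.stdin)
data = {'rate_limits': {'five_hour': {'used_percentage': 42, 'resets_at': 1_700_005_400}}}
window = (data.get('rate_limits') or {}).get('five_hour')
print(time_until_reset(window, now=1_700_000_000))  # 1h 30m
```

The `now` parameter exists so you can test with a fixed clock; omit it in a real script.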

### Cache expensive operations

Your status line script runs frequently during active sessions. Commands like `git status` or `git diff` can be slow, especially in large repositories. This example caches git information in a temp file and refreshes it at most once every 5 seconds.

The cache filename needs to be stable across status line invocations within a session, but unique across sessions so concurrent sessions in different repositories don't read each other's cached git state. Process-based identifiers like `$$`, `os.getpid()`, or `process.pid` change on every invocation and defeat the cache. Use the `session_id` from the JSON input instead: it's stable for the lifetime of a session and unique per session.

Each script checks if the cache file is missing or older than 5 seconds before running git commands:

```bash Bash theme={null}
#!/bin/bash
input=$(cat)

MODEL=$(echo "$input" | jq -r '.model.display_name')
DIR=$(echo "$input" | jq -r '.workspace.current_dir')
SESSION_ID=$(echo "$input" | jq -r '.session_id')

CACHE_FILE="/tmp/statusline-git-cache-$SESSION_ID"
CACHE_MAX_AGE=5  # seconds

cache_is_stale() {
    # stat -c %Y (Linux) or stat -f %m (macOS) prints the file's last-modified
    # time. The Linux form must run first: on Linux, the macOS form prints a
    # filesystem report to stdout before failing, and that output would be
    # captured by the command substitution and break the arithmetic.
    [ ! -f "$CACHE_FILE" ] || \
    [ $(($(date +%s) - $(stat -c %Y "$CACHE_FILE" 2>/dev/null || stat -f %m "$CACHE_FILE" 2>/dev/null || echo 0))) -gt $CACHE_MAX_AGE ]
}

if cache_is_stale; then
    if git rev-parse --git-dir > /dev/null 2>&1; then
        BRANCH=$(git branch --show-current 2>/dev/null)
        STAGED=$(git diff --cached --numstat 2>/dev/null | wc -l | tr -d ' ')
        MODIFIED=$(git diff --numstat 2>/dev/null | wc -l | tr -d ' ')
        echo "$BRANCH|$STAGED|$MODIFIED" > "$CACHE_FILE"
    else
        echo "||" > "$CACHE_FILE"
    fi
fi

IFS='|' read -r BRANCH STAGED MODIFIED < "$CACHE_FILE"

if [ -n "$BRANCH" ]; then
    echo "[$MODEL] 📁 ${DIR##*/} | 🌿 $BRANCH +$STAGED ~$MODIFIED"
else
    echo "[$MODEL] 📁 ${DIR##*/}"
fi
```

```python Python theme={null}
#!/usr/bin/env python3
import json, sys, subprocess, os, tempfile, time

data = json.load(sys.stdin)
model = data['model']['display_name']
directory = os.path.basename(data['workspace']['current_dir'])
session_id = data['session_id']

CACHE_FILE = os.path.join(tempfile.gettempdir(), f"statusline-git-cache-{session_id}")
CACHE_MAX_AGE = 5  # seconds

def cache_is_stale():
    if not os.path.exists(CACHE_FILE):
        return True
    return time.time() - os.path.getmtime(CACHE_FILE) > CACHE_MAX_AGE

if cache_is_stale():
    try:
        subprocess.check_output(['git', 'rev-parse', '--git-dir'], stderr=subprocess.DEVNULL)
        branch = subprocess.check_output(['git', 'branch', '--show-current'], text=True).strip()
        staged = subprocess.check_output(['git', 'diff', '--cached', '--numstat'], text=True).strip()
        modified = subprocess.check_output(['git', 'diff', '--numstat'], text=True).strip()
        staged_count = len(staged.split('\n')) if staged else 0
        modified_count = len(modified.split('\n')) if modified else 0
        with open(CACHE_FILE, 'w') as f:
            f.write(f"{branch}|{staged_count}|{modified_count}")
    except:
        with open(CACHE_FILE, 'w') as f:
            f.write("||")

with open(CACHE_FILE) as f:
    branch, staged, modified = f.read().strip().split('|')

if branch:
    print(f"[{model}] 📁 {directory} | 🌿 {branch} +{staged} ~{modified}")
else:
    print(f"[{model}] 📁 {directory}")
```

```javascript Node.js theme={null}
#!/usr/bin/env node
const { execSync } = require('child_process');
const fs = require('fs');
const os = require('os');
const path = require('path');

let input = '';
process.stdin.on('data', chunk => input += chunk);
process.stdin.on('end', () => {
    const data = JSON.parse(input);
    const model = data.model.display_name;
    const dir = path.basename(data.workspace.current_dir);
    const sessionId = data.session_id;

    const CACHE_FILE = path.join(os.tmpdir(), `statusline-git-cache-${sessionId}`);
    const CACHE_MAX_AGE = 5; // seconds

    const cacheIsStale = () => {
        if (!fs.existsSync(CACHE_FILE)) return true;
        return (Date.now() / 1000) - fs.statSync(CACHE_FILE).mtimeMs / 1000 > CACHE_MAX_AGE;
    };

    if (cacheIsStale()) {
        try {
            execSync('git rev-parse --git-dir', { stdio: 'ignore' });
            const branch = execSync('git branch --show-current', { encoding: 'utf8' }).trim();
            const staged = execSync('git diff --cached --numstat', { encoding: 'utf8' }).trim().split('\n').filter(Boolean).length;
            const modified = execSync('git diff --numstat', { encoding: 'utf8' }).trim().split('\n').filter(Boolean).length;
            fs.writeFileSync(CACHE_FILE, `${branch}|${staged}|${modified}`);
        } catch {
            fs.writeFileSync(CACHE_FILE, '||');
        }
    }

    const [branch, staged, modified] = fs.readFileSync(CACHE_FILE, 'utf8').trim().split('|');

    if (branch) {
        console.log(`[${model}] 📁 ${dir} | 🌿 ${branch} +${staged} ~${modified}`);
    } else {
        console.log(`[${model}] 📁 ${dir}`);
    }
});
```
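
An in-flight script can be cancelled when a new update triggers, so a run could stop after truncating the cache file but before writing to it. One way to avoid reading an empty or partial cache is to write a temporary file and rename it into place. This sketch uses a hypothetical `write_cache` helper and a made-up session ID:

```python
import os, tempfile

# write_cache is a hypothetical helper, not part of Claude Code
def write_cache(path, contents):
    """Write contents to a temp file, then rename it over path."""
    # Create the temp file in the same directory so the rename stays on one filesystem
    fd, tmp_path = tempfile.mkstemp(dir=os.path.dirname(path))
    with os.fdopen(fd, 'w') as f:
        f.write(contents)
    os.replace(tmp_path, path)  # swaps in the fully written file

# Made-up session ID; a real script would use data['session_id']
cache_file = os.path.join(tempfile.gettempdir(), "statusline-git-cache-test-session-abc")
write_cache(cache_file, "main|1|2")
with open(cache_file) as f:
    print(f.read())  # main|1|2
```

On POSIX systems the rename is atomic, so a reader sees either the old contents or the new ones. A cancelled run may leave a stray temp file behind.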

### Windows configuration

On Windows, Claude Code runs status line commands through Git Bash when Git Bash is installed, or through PowerShell when Git Bash is absent.

Git Bash treats unquoted backslashes as escape characters, so a Windows-style path such as `C:\Users\username\script.mjs` reaches the script runner with its separators removed and the command fails without a visible error. Write file paths in the `command` string with forward slashes, as shown in the examples below. The `~` shorthand also works and expands to your Windows home directory.
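
To see the effect, this sketch uses Python's `shlex` as a stand-in for POSIX shell parsing (an approximation of Git Bash, not Git Bash itself), then converts the path to forward slashes. Running the script with `node` is an assumption based on the `.mjs` extension:

```python
import json, shlex
from pathlib import PureWindowsPath

script = r'C:\Users\username\script.mjs'

# POSIX-style parsing drops each unquoted backslash
broken = shlex.split(f'node {script}')
print(broken)  # ['node', 'C:Usersusernamescript.mjs']

# Forward slashes survive parsing ("node" is an assumed interpreter)
command = f'node {PureWindowsPath(script).as_posix()}'
print(json.dumps({'statusLine': {'type': 'command', 'command': command}}, indent=2))
```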

To run a PowerShell script as your status line, invoke it via `powershell`. This works whether Claude Code routes the command through Git Bash or PowerShell:

```json settings.json theme={null}
{
  "statusLine": {
    "type": "command",
    "command": "powershell -NoProfile -File C:/Users/username/.claude/statusline.ps1"
  }
}
```

```powershell statusline.ps1 theme={null}
$input_json = $input | Out-String | ConvertFrom-Json
$cwd = $input_json.cwd
$model = $input_json.model.display_name
$used = $input_json.context_window.used_percentage
$dirname = Split-Path $cwd -Leaf

if ($used) {
    Write-Host "$dirname [$model] ctx: $used%"
} else {
    Write-Host "$dirname [$model]"
}
```

Or, when Git Bash is installed, run a Bash script directly:

```json settings.json theme={null}
{
  "statusLine": {
    "type": "command",
    "command": "~/.claude/statusline.sh"
  }
}
```

```bash statusline.sh theme={null}
#!/usr/bin/env bash
input=$(cat)
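# grep and cut avoid a jq dependency; the patterns expect no space after the colon
cwd=$(echo "$input" | grep -o '"cwd":"[^"]*"' | cut -d'"' -f4)
model=$(echo "$input" | grep -o '"display_name":"[^"]*"' | cut -d'"' -f4)
# Strip everything up to the last forward slash or backslash
dirname="${cwd##*[/\\]}"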
echo "$dirname [$model]"
```

## Tips

* **Test with mock input**: `echo '{"model":{"display_name":"Opus"},"workspace":{"current_dir":"/home/user/project"},"context_window":{"used_percentage":25},"session_id":"test-session-abc"}' | ./statusline.sh`
* **Keep output short**: the status bar has limited width, so long output may get truncated or wrap awkwardly
* **Cache slow operations**: your script runs frequently during active sessions, so commands like `git status` can cause lag. See the [caching example](#cache-expensive-operations) for how to handle this.
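
If you cap the length of colored output yourself, slicing the raw string counts invisible color codes and can cut one in half. This sketch counts only visible characters. The `truncate` helper and its `max_width` limit are hypothetical, and it treats every character as one column, so emoji and other wide characters may still overflow:

```python
import re

COLOR_CODE = re.compile(r'\033\[[0-9;]*m')

# truncate and max_width are hypothetical names
def truncate(line, max_width):
    """Keep at most max_width visible characters, preserving color codes."""
    out, visible, pos = [], 0, 0
    while pos < len(line):
        match = COLOR_CODE.match(line, pos)
        if match:
            out.append(match.group())  # color codes take no visible space
            pos = match.end()
            continue
        if visible == max_width:
            break
        out.append(line[pos])
        visible += 1
        pos += 1
    return ''.join(out) + '\033[0m'  # always reset so color doesn't leak

print(truncate('\033[32mfeature/long-branch-name\033[0m', 12))
```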

Community projects like [ccstatusline](https://github.com/sirmalloc/ccstatusline) and [starship-claude](https://github.com/martinemde/starship-claude) provide pre-built configurations with themes and additional features.

## Troubleshooting

If the status line is blank, start with [Status line not appearing](#status-line-not-appearing). An untrusted folder or a failing script also leaves it blank; see [Workspace trust required](#workspace-trust-required) and [Script errors or hangs](#script-errors-or-hangs).

### Status line not appearing

If you configured a status line and nothing shows at the bottom of the interface, work through these checks:

* Verify your script is executable: `chmod +x ~/.claude/statusline.sh`
* Check that your script outputs to stdout, not stderr
* Run your script manually to verify it produces output
* On Windows with Git Bash installed, backslashes in the `command` path are likely being consumed as escape characters before the script runs. Use forward slashes in the path. See [Windows configuration](#windows-configuration).
* If `disableAllHooks` is `true` outside managed settings after [settings precedence](/docs/en/hooks#disable-or-remove-hooks) applies, Claude Code runs only a `statusLine` from managed settings. If there is no managed `statusLine`, the status line is disabled. To re-enable it, remove the setting or set it to `false` in the file that sets it. See [`disableAllHooks`](/docs/en/settings-reference#disableallhooks).
* If your organization sets `allowManagedHooksOnly` in managed settings, your custom status line disappears without warning: you can only get a status line from a `statusLine` value in those managed settings. See [what runs under `allowManagedHooksOnly`](/docs/en/settings-reference#what-runs-under-allowmanagedhooksonly) for the full behavior, and ask your administrator whether this setting applies to you.
* Run `claude --debug` to log your script's stderr on every status line invocation, and its exit code on the first invocation in a session
* Ask Claude to read your settings file and execute the `statusLine` command directly to surface errors
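
A few of these checks can be automated. This sketch inspects one parsed settings file with a hypothetical `check_settings` helper; it doesn't apply settings precedence or read managed settings, so treat the result as a first pass:

```python
import os

# check_settings is a hypothetical helper that looks at a single file's contents
def check_settings(settings):
    """Return a list of likely reasons the status line is blank."""
    status_line = settings.get('statusLine')
    if not status_line:
        return ['no statusLine entry in this file']

    problems = []
    command = status_line.get('command', '')
    if '\\' in command:
        problems.append('command contains backslashes')

    # Assumes the first word is the script when it starts with ~ or /
    words = command.split()
    if words and words[0].startswith(('~', '/')):
        if not os.access(os.path.expanduser(words[0]), os.X_OK):
            problems.append('script is missing or not executable')

    if settings.get('disableAllHooks') is True:
        problems.append('disableAllHooks is true')
    return problems

# Made-up settings; load your own file with json.load to check it
sample = {'statusLine': {'type': 'command', 'command': r'node C:\Users\username\script.mjs'}}
print(check_settings(sample))  # ['command contains backslashes']
```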

### Status line shows `--` or empty values

Fields may be `null` before the first API response completes, so handle null values in your script with fallbacks such as `// 0` in jq. Restart Claude Code if values remain empty after multiple messages.
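
In Python, the default passed to `dict.get` applies only when a key is missing, not when its value is `null`. A rough equivalent of the jq fallback is sketched here with a hypothetical `get_field` helper and made-up input:

```python
# get_field is a hypothetical helper, not part of Claude Code
def get_field(data, path, default):
    """Follow a dotted path, returning default if any step is missing or null."""
    for key in path.split('.'):
        if not isinstance(data, dict):
            return default  # a parent object was missing or null
        data = data.get(key)
    return default if data is None else data

data = {'context_window': {'used_percentage': None}}
print(get_field(data, 'context_window.used_percentage', 0))  # 0
print(get_field(data, 'cost.total_cost_usd', 0))             # 0
```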

### Context percentage shows unexpected values

The status line reports the counts from the last API response, while `/context` adds an estimate for messages added since that response, so `/context` can read higher until the next response. Use `used_percentage` as the simplest accurate measure of context usage. For the formula behind `used_percentage`, see [Context window fields](#context-window-fields).

### OSC 8 links not clickable

Whether a link is clickable depends on your terminal, on whether Claude Code detects hyperlink support in it, on whether SSH or tmux strips the escape sequence, and on how your script prints it:

* Verify your terminal supports OSC 8 hyperlinks (iTerm2, Kitty, WezTerm)

* Terminal.app does not support clickable links

* If link text appears but isn't clickable, Claude Code may not have detected hyperlink support in your terminal. Set the `FORCE_HYPERLINK` environment variable to override detection before launching Claude Code:

  ```bash theme={null}
  FORCE_HYPERLINK=1 claude
  ```

  In PowerShell, set the variable in the current session first:

  ```powershell theme={null}
  $env:FORCE_HYPERLINK = "1"; claude
  ```

* SSH and tmux sessions may strip OSC sequences depending on configuration

* If escape sequences appear as literal text like `\e]8;;`, use `printf '%b'` instead of `echo -e` for more reliable escape handling

### Display glitches with escape sequences

Complex escape sequences (ANSI colors, OSC 8 links) can occasionally cause garbled output if they overlap with other UI updates. Multi-line status lines with escape codes are more prone to rendering issues than single-line plain text.

If you see corrupted text, try simplifying your script to plain text output.
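
To check whether escape sequences are the cause without rewriting your script, you could strip them just before printing. This sketch assumes your output uses only color codes and BEL-terminated OSC 8 links like the examples on this page; `plain_text` is a hypothetical helper:

```python
import re

# Matches color codes (ESC[...m) and OSC 8 link markers (ESC]8;;...BEL)
ESCAPES = re.compile(r'\033\[[0-9;]*m|\033\]8;;[^\a]*\a')

# plain_text is a hypothetical helper, not part of Claude Code
def plain_text(line):
    """Remove color codes and link markers, keeping the visible text."""
    return ESCAPES.sub('', line)

styled = "\033[32m+2\033[0m \033]8;;https://example.com\arepo\033]8;;\a"
print(plain_text(styled))  # +2 repo
```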

### Workspace trust required

Until you accept the workspace trust dialog, the status line stays blank. Because `statusLine` executes a shell command, Claude Code runs it under the same [workspace trust rule as hooks in settings files](/docs/en/permissions#what-runs-before-you-trust-a-folder). Accepting the dialog for the folder, or for a parent directory whose trust extends to it, is enough.

Until then, `claude --debug` logs `Status line command skipped: workspace trust not accepted`. Restart Claude Code and accept the trust dialog to enable it.

### Script errors or hangs

Claude Code displays your script's output only after the script exits with code 0:

* Scripts that exit with non-zero codes or produce no output cause the status line to go blank
* Slow scripts block the status line from updating until they complete. Keep scripts fast to avoid stale output.
* If a new update triggers while a slow script is running, the in-flight script is cancelled
* Test your script independently with mock input before configuring it
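
These failure modes can be checked with a small test harness. This sketch pipes mock JSON to a command and reports a non-zero exit code, empty output, or a slow run. The `check_script` helper and the 5-second limit are assumptions for illustration, not a timeout that Claude Code documents:

```python
import json, subprocess, sys

MOCK_INPUT = {
    'model': {'display_name': 'Opus'},
    'workspace': {'current_dir': '/home/user/project'},
    'context_window': {'used_percentage': 25},
    'session_id': 'test-session-abc',
}

# check_script is a hypothetical helper; the 5-second default is arbitrary
def check_script(command, timeout=5):
    """Run command with mock JSON on stdin and describe the result."""
    try:
        result = subprocess.run(command, input=json.dumps(MOCK_INPUT),
                                capture_output=True, text=True, timeout=timeout)
    except subprocess.TimeoutExpired:
        return f"timed out after {timeout}s"
    if result.returncode != 0:
        return f"exit code {result.returncode}"
    if not result.stdout.strip():
        return "no output"
    return "ok"

# Inline stand-in script; replace with something like ['./statusline.sh']
demo = [sys.executable, '-c',
        "import json, sys; print(json.load(sys.stdin)['model']['display_name'])"]
print(check_script(demo))  # ok
```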

### Notifications share the status line row

Outside [fullscreen rendering](/docs/en/fullscreen), Claude Code shows notifications on the same row as your status line. In fullscreen rendering, Claude Code gives notifications a row of their own.

* If you can run the [`/notifications`](/docs/en/commands#all-commands) command, new notifications appear below your status line
* System notifications like auto-updates display on the right side of the row. Transient notifications such as the context-low warning also cycle through this area.
* Enabling verbose mode adds a token counter to this area, showing the size of your context as the last API response reported it, not the [per-turn count beside the spinner](/docs/en/costs#read-the-token-count-beside-the-spinner)
* When a notification doesn't fit beside your status line, the notification moves to a row below