# Configure your terminal for Claude Code
Source: https://code.claude.com/docs/en/terminal-config

Fix Shift+Enter for newlines, get a terminal bell when Claude finishes, configure tmux, match the color theme, and enable Vim mode in the Claude Code CLI.

Claude Code works in any terminal without configuration. This page is for when something specific isn't behaving the way you expect. Find your symptom below.

* [Shift+Enter submits instead of inserting a newline](#enter-multiline-prompts)
* [Option-key shortcuts do nothing on macOS](#enable-option-key-shortcuts-on-macos)
* [No sound or alert when Claude finishes](#get-a-terminal-bell-or-notification)
* [You run Claude Code inside tmux](#configure-tmux)
* [Backspace deletes a whole word on Windows](#fix-backspace-deleting-a-whole-word-on-windows)
* [Display flickers or scrollback jumps](#switch-to-fullscreen-rendering)
* [You want Vim keys in the prompt](#edit-prompts-with-vim-keybindings)

This page is about getting your terminal to send the right signals to Claude Code. To change which keys Claude Code itself responds to, see [keybindings](/docs/en/keybindings) instead.

## Enter multiline prompts

Pressing Enter submits your message. To add a line break without submitting, press Ctrl+J, or type `\` and then press Enter. Both work in every terminal with no setup.

In most terminals you can also press Shift+Enter, but support varies by terminal emulator:

| Terminal | Shift+Enter for newline |
| :- | :- |
| Ghostty, Kitty, iTerm2, WezTerm, Warp, Windows Terminal 1.25 or later | Works without setup |
| Other terminals that support the kitty keyboard protocol, such as foot and Alacritty 0.16 or later | Works without setup. Requires Claude Code v2.1.269 or later |
| VS Code, Cursor, Devin Desktop, Alacritty before 0.16, Zed | Run `/terminal-setup` once |
| gnome-terminal, Windows Terminal before 1.25, JetBrains IDEs such as PyCharm and Android Studio | Not available; use Ctrl+J or `\` then Enter |

For VS Code, Cursor, Devin Desktop, Alacritty before 0.16, and Zed, `/terminal-setup` writes a Shift+Enter keybinding into the terminal's configuration file. On the first run you see a confirmation such as `Installed VSCode terminal Shift+Enter key binding`. Existing bindings are left in place; if you see a message such as `VSCode terminal Shift+Enter key binding already configured`, no change was made. Run `/terminal-setup` directly in the host terminal rather than inside tmux or screen, since it needs to write to the host terminal's configuration.

In VS Code, Cursor, and Devin Desktop, `/terminal-setup` also updates two editor settings: it sets `terminal.integrated.gpuAcceleration` to `"off"` to prevent garbled text in the integrated terminal, and it sets `terminal.integrated.mouseWheelScrollSensitivity` for smoother scrolling in [fullscreen mode](/docs/en/fullscreen). To undo the GPU acceleration change, set it back to `"auto"` and reload the editor window.
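
To see what these two settings currently hold, you can search the editor's user settings file. This is a minimal sketch: the helper name `show_terminal_setup_keys` is hypothetical, and the paths in the comments assume a default VS Code install.

```bash
# Hypothetical helper: print each line that sets either key, with its line number.
# Prints nothing and returns non-zero when neither key is in the file.
show_terminal_setup_keys() {
  grep -nE '"terminal\.integrated\.(gpuAcceleration|mouseWheelScrollSensitivity)"' "$1"
}

# Assumed default locations of the VS Code user settings file:
#   macOS: show_terminal_setup_keys "$HOME/Library/Application Support/Code/User/settings.json"
#   Linux: show_terminal_setup_keys "$HOME/.config/Code/User/settings.json"
```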

In Zed, `/terminal-setup` updates your `keymap.json` in place:

* If the keymap already has bindings and none of them is a Terminal `shift-enter`, Claude Code first backs it up to a copy in the same directory, such as `keymap.json.1a2b3c4d.bak`, then merges the Shift+Enter binding into your keymap, keeping your other keybindings and comments
* If Claude Code can't read or parse the keymap, can't back it up, or can't verify the merged result, it [leaves the file unchanged and prints the keybinding block to add yourself](/docs/en/errors#terminal-setup-left-your-zed-keymap-unchanged)
* If the keymap is a symlink, [add the keybinding yourself](/docs/en/errors#terminal-setup-left-your-zed-keymap-unchanged)
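
To review what the merge changed, you can compare each backup with the current keymap. This sketch assumes backups follow the `keymap.json.*.bak` pattern and that the keymap lives in `~/.config/zed`; the helper name `diff_keymap_backups` is hypothetical.

```bash
# Hypothetical helper: show a unified diff from each backup to the current keymap.
# Assumption: backups match keymap.json.*.bak in the same directory.
diff_keymap_backups() {
  find "$1" -maxdepth 1 -name 'keymap.json.*.bak' | while IFS= read -r backup; do
    echo "== $backup"
    # diff exits non-zero when the files differ, which is expected here.
    diff -u "$backup" "$1/keymap.json" || true
  done
}

# Assumed keymap directory:
#   diff_keymap_backups "$HOME/.config/zed"
```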

If you are running inside tmux, Shift+Enter also requires the [tmux configuration below](#configure-tmux).

To bind newline to a different key, or to swap behavior so Enter inserts a newline and Shift+Enter submits, map the `chat:newline` and `chat:submit` actions in your [keybindings file](/docs/en/keybindings).
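
As a sketch of the swap, the snippet below writes a keybindings file that maps Enter to `chat:newline` and Shift+Enter to `chat:submit`. The action names come from this page. The file layout, the `Chat` context name, the key names, and the `~/.claude/keybindings.json` path are assumptions to check against the keybindings page, and the helper name is hypothetical.

```bash
# Hypothetical helper: create a keybindings file, refusing to overwrite one.
# Assumption: the JSON layout, "Chat" context, and key names below.
write_swapped_bindings() {
  if [ -e "$1" ]; then
    echo "$1 already exists; add the two bindings by hand" >&2
    return 1
  fi
  mkdir -p "$(dirname "$1")"
  cat > "$1" <<'EOF'
{
  "bindings": [
    {
      "context": "Chat",
      "bindings": {
        "enter": "chat:newline",
        "shift+enter": "chat:submit"
      }
    }
  ]
}
EOF
}

# Assumed path:
#   write_swapped_bindings "$HOME/.claude/keybindings.json"
```

Confirm that Shift+Enter reaches Claude Code in your terminal before you swap, since it becomes the key that submits.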

## Enable Option key shortcuts on macOS

Some Claude Code shortcuts use the Option key, such as Option+Enter for a newline or Option+P to switch models. On macOS, most terminals do not send Option as a modifier by default, so these shortcuts do nothing until you enable it. The terminal setting for this is usually labeled "Use Option as Meta Key"; Meta is the historical Unix name for the key now labeled Option or Alt.

> [tab] Apple Terminal
>
> Open Settings → Profiles → Keyboard and check "Use Option as Meta Key".
>
> `/terminal-setup` and the first-run terminal setup prompt enable this setting only on macOS 26 and earlier. Both also turn off your profile's audible bell.
>
> In [screen reader mode](/docs/en/accessibility), `/terminal-setup` leaves the bell setting unchanged so the terminal bell stays audible. If an earlier run turned the bell off, turn it back on under Settings → Profiles → Advanced → "Audible bell".

> [tab] iTerm2
>
> Open Settings → Profiles → Keys → General and set Left Option key and Right Option key to "Esc+".
>
> Running `/terminal-setup` in iTerm2 enables "Applications in terminal may access clipboard" under Settings → General → Selection so the `/copy` command can write to your system clipboard. The command detects iTerm2 even when run from inside tmux. Restart iTerm2 for the change to take effect.

> [tab] VS Code
>
> Add `"terminal.integrated.macOptionIsMeta": true` to your VS Code settings.

For Ghostty, Kitty, and other terminals, look for an Option-as-Alt or Option-as-Meta setting in the terminal's configuration file.
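
For example, the sketch below adds such a setting without duplicating it on repeat runs. The option names `macos-option-as-alt` (Ghostty) and `macos_option_as_alt` (Kitty) and the config paths are assumptions to confirm in each terminal's documentation; `append_once` is a hypothetical helper.

```bash
# Hypothetical helper: append a line to a file unless that exact line is present.
append_once() {
  mkdir -p "$(dirname "$1")"
  # The leading newline keeps the entry separate if the file lacks a final newline.
  grep -qxF "$2" "$1" 2>/dev/null || printf '\n%s\n' "$2" >> "$1"
}

# Assumed option names and default config paths:
#   append_once "$HOME/.config/ghostty/config" 'macos-option-as-alt = true'
#   append_once "$HOME/.config/kitty/kitty.conf" 'macos_option_as_alt yes'
```

Restart the terminal afterward so it picks up the new setting.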

## Get a terminal bell or notification

When Claude finishes a task or pauses for a permission prompt and you appear to be away from the terminal, Claude Code fires a notification event. See [when each notification type fires](/docs/en/hooks#notification) for the exact timing. Surfacing this event as a terminal bell or desktop notification lets you switch to other work while a long task runs.

By default, Claude Code sends a desktop notification in some terminals, and a bell character or nothing in others:

* **Ghostty, Kitty, and iTerm2, when Claude Code detects them**: a desktop notification, which iTerm2 shows only after you turn on its alert settings.
* **Apple Terminal**: no sound. If "Audible bell" is off in your Terminal profile, Claude Code sends a bell character; otherwise it sends nothing. The bell character shows as a window flash if the profile's "Visual bell" option is on, or as a Dock bounce while Terminal is in the background if the profile's Dock bounce option is on.
* **Other terminals**: nothing.

To make Claude Code send the bell character regardless of terminal or profile, set [`preferredNotifChannel`](/docs/en/settings-reference#preferrednotifchannel) to `"terminal_bell"`. To hear it in Apple Terminal, also turn on **Audible bell** under **Settings > Profiles > Advanced**. The following settings entry sets the channel:

```json ~/.claude/settings.json theme={null}
{
  "preferredNotifChannel": "terminal_bell"
}
```

To receive the desktop notification in Ghostty, Kitty, or iTerm2 over SSH outside tmux, keep `preferredNotifChannel` at its default, `"auto"`. On Claude Code versions before v2.1.326, set it to `"iterm2"`, `"kitty"`, or `"ghostty"` on the machine running Claude Code. iTerm2 also requires you to enable notification forwarding:

1. In iTerm2, go to **Settings > Profiles > Terminal**.
2. Check the **Notification Center Alerts** box.
3. Click the **Filter Alerts** button and enable the **Send escape sequence-generated alerts** option.

If notifications still do not appear, confirm that your terminal application has notification permission in your OS settings, and if you are running inside tmux, [enable passthrough](#configure-tmux).
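
To check the terminal side without involving Claude Code, you can send the signals yourself. This sketch assumes your terminal treats the OSC 9 escape sequence as a desktop notification; it is not necessarily the sequence Claude Code sends, and both helper names are hypothetical.

```bash
# Hypothetical helper: write the bell character (byte 0x07).
ring_bell() {
  printf '\a'
}

# Hypothetical helper: write ESC ] 9 ; message BEL.
# Assumption: the terminal shows OSC 9 as a desktop notification.
osc9_notify() {
  printf '\033]9;%s\007' "$1"
}

# The delay gives you time to switch to another window first:
#   sleep 5; ring_bell
#   sleep 5; osc9_notify "Test notification"
```

If neither produces a sound or alert, the cause is likely in the terminal or OS settings rather than in Claude Code.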

### Play a sound with a Notification hook

In any terminal you can configure a [Notification hook](/docs/en/hooks-guide#get-notified-when-claude-needs-input) to play a sound or run a custom command when Claude needs your attention. Hooks run alongside the built-in notification rather than replacing it. In terminals that do not receive a desktop notification, such as Warp or the VS Code integrated terminal, use a hook or set `preferredNotifChannel` to `"terminal_bell"`.

The example below plays a system sound on macOS. The linked guide has desktop notification commands for macOS, Linux, and Windows.

```json ~/.claude/settings.json theme={null}
{
  "hooks": {
    "Notification": [
      {
        "hooks": [{ "type": "command", "command": "afplay /System/Library/Sounds/Glass.aiff" }]
      }
    ]
  }
}
```

## See session status in your terminal

If your terminal implements the OSC 7501 Program Status Protocol, it can show whether each interactive Claude Code session is working, waiting on you, or done, which helps when you run long tasks or several sessions at once. There is nothing to turn on in Claude Code. To find out whether your terminal implements the protocol and where it shows the status, check its documentation.

If your terminal implements the protocol but shows no status for a session, check each of these causes:

* **Claude Code version**: status reporting requires Claude Code v2.1.295 or later. Run `claude --version` in your shell to check.
* **tmux**: inside tmux, Claude Code checks tmux rather than your terminal for protocol support, and [`allow-passthrough`](#configure-tmux) doesn't change that. Start the session outside tmux.
* **Background session**: [attach to the session](/docs/en/agent-view#attach-to-a-session) to see its status in your terminal, or check its row in [agent view](/docs/en/agent-view). Status reporting while you're attached requires Claude Code v2.1.326 or later. If the session still runs an earlier version after you update, run [`claude respawn <id>`](/docs/en/agent-view#manage-sessions-from-the-shell) in your shell to restart it.
* **[`CLAUDE_CODE_DISABLE_TERMINAL_TITLE`](/docs/en/env-vars#variables)**: if you set this variable to `1`, Claude Code doesn't check for support or report status. Unset it.
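
The version, tmux, and environment variable causes can be checked from the shell. This is a minimal sketch with hypothetical helper names. It assumes `claude --version` prints the version number first, and it only sees variables set in the current shell.

```bash
# Hypothetical helper: succeed when dotted version $1 is at least $2.
# The pair is sorted numerically by field; $2 sorts first when $1 >= $2.
version_ge() {
  [ "$(printf '%s\n%s\n' "$2" "$1" | sort -t. -k1,1n -k2,2n -k3,3n | head -n 1)" = "$2" ]
}

# Hypothetical helper: print one line per cause found, or nothing if none apply.
check_status_causes() {
  version_ge "$1" 2.1.295 || echo "version: $1 is older than 2.1.295"
  # tmux sets TMUX in the shells it starts.
  [ -z "${TMUX:-}" ] || echo "tmux: start the session outside tmux"
  [ "${CLAUDE_CODE_DISABLE_TERMINAL_TITLE:-}" != 1 ] || echo "env: unset CLAUDE_CODE_DISABLE_TERMINAL_TITLE"
}

# Assumption: the version number is the first word of the output.
#   check_status_causes "$(claude --version | cut -d' ' -f1)"
```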

In a terminal that reports support for the protocol, the tab title doesn't start with a status glyph. Because the terminal shows the session's state itself, Claude Code omits the glyph it puts in front of the title in other terminals.

## Configure tmux

When Claude Code runs inside tmux, by default Shift+Enter submits instead of inserting a newline, and desktop notifications don't reach the outer terminal. Add these lines to `~/.tmux.conf`, then run `tmux source-file ~/.tmux.conf` to apply them to the running server:

```bash ~/.tmux.conf theme={null}
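set -g allow-passthrough on                  # let visible panes pass escape sequences to the outer terminal
set -g focus-events on                       # forward focus in/out events to programs in panes
set -s extended-keys on                      # report modified keys such as Shift+Enter
set -as terminal-features 'xterm*:extkeys'   # mark xterm* outer terminals as supporting extended keys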
```

Shift+Enter needs the `extended-keys` and `terminal-features` lines; after applying them, detach from tmux, attach again, and restart Claude Code. Notifications to Ghostty, Kitty, or iTerm2 need the `allow-passthrough` line and a restart of Claude Code. With this configuration, only visible panes send notifications; a pane in a window you aren't viewing sends none. On Claude Code versions before v2.1.326, or inside tmux older than 3.3, which has no `allow-passthrough`, set [`preferredNotifChannel`](/docs/en/settings-reference#preferrednotifchannel) to `"iterm2"`, `"kitty"`, or `"ghostty"`.
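
To find out whether your tmux is new enough for `allow-passthrough`, compare its version with 3.3. This sketch assumes `tmux -V` prints a string such as `tmux 3.3a`; the helper name is hypothetical.

```bash
# Hypothetical helper: succeed when a tmux version string is 3.3 or later.
# Assumption: the first "major.minor" pair in the string is the version.
tmux_has_passthrough() {
  version=$(printf '%s\n' "$1" | sed -E 's/^[^0-9]*([0-9]+)\.([0-9]+).*/\1 \2/')
  major=${version% *}
  minor=${version#* }
  [ "$major" -gt 3 ] || { [ "$major" -eq 3 ] && [ "$minor" -ge 3 ]; }
}

# Print the option's current value when the version supports it:
#   tmux_has_passthrough "$(tmux -V)" && tmux show-options -g allow-passthrough
```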

A [mod's `Image`](/docs/en/plugins/mods/gallery#image-and-client) needs the `allow-passthrough` and `focus-events` lines, along with the other [requirements for drawing inside tmux](/docs/en/plugins/mods/gallery#draw-an-image-inside-tmux). After you add the lines, also detach from tmux, attach again, and restart Claude Code.

## Fix Backspace deleting a whole word on Windows

On Windows, when a Backspace arrives as `^H`, Claude Code reads it as Ctrl+Backspace, which [deletes the previous word](/docs/en/interactive-mode#text-editing). The exception is when `TERM_PROGRAM` is `mintty` or `TERM` is `cygwin`. On macOS and Linux, Claude Code reads `^H` as plain Backspace.

If each press of Backspace deletes a whole word, your terminal sends `^H` for plain Backspace. Set [`CLAUDE_CODE_BS_AS_CTRL_BACKSPACE=0`](/docs/en/env-vars). Backspace and Ctrl+H then erase one character each. If Ctrl+Backspace erases only one character on macOS or Linux because your terminal sends `^H` for it, set the variable to `1` instead.
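
To see which byte your terminal sends, you can read a single keypress. This sketch assumes a Bash shell with `stty`, `dd`, and `od`, and that the shell receives the same byte Claude Code would, which may not hold for every Windows setup. Both helper names are hypothetical.

```bash
# Hypothetical helper: read one byte from stdin and name it.
name_backspace_byte() {
  byte=$(dd bs=1 count=1 2>/dev/null | od -An -tx1 | tr -d ' \n')
  case $byte in
    08) echo '^H' ;;
    7f) echo 'DEL' ;;
    *)  echo "other (0x$byte)" ;;
  esac
}

# Hypothetical helper: turn off line editing so the key is delivered as is,
# read one byte, then restore the saved terminal settings.
check_backspace() {
  saved=$(stty -g)
  stty -icanon -echo min 1
  name_backspace_byte
  stty "$saved"
}
```

Run `check_backspace` and press Backspace, then run it again and press Ctrl+Backspace to compare the two.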

## Match the color theme

Use the `/theme` command, or the theme picker in `/config`, to choose a Claude Code theme that matches your terminal. The auto option detects whether your terminal has a light or dark background, so the theme follows OS appearance changes whenever your terminal does. Claude Code does not control the terminal's own color scheme, which the terminal application sets.

To customize what appears at the bottom of the interface, configure a [custom status line](/docs/en/statusline) that shows the current model, working directory, git branch, or other context.

### Create a custom theme

In addition to the built-in presets, `/theme` lists any custom themes you have defined and any themes contributed by installed [plugins](/docs/en/plugins/components#themes-and-output-styles). Select **New custom theme…** at the end of the list to create one interactively: you name the theme, then pick individual color tokens to override. Press `Ctrl+E` while a custom theme is highlighted to edit it.

Each custom theme is a JSON file in `~/.claude/themes/`. The filename without the `.json` extension is the theme's slug, and selecting the theme stores `custom:<slug>` as your theme preference. The file has three optional fields:

| Field | Type | Description |
| :- | :- | :- |
| `name` | string | Display label shown in `/theme`. Defaults to the filename slug |
| `base` | string | Built-in preset the theme starts from: `dark`, `light`, `dark-daltonized`, `light-daltonized`, `dark-ansi`, or `light-ansi`. Defaults to `dark` |
| `overrides` | object | Map of color token names to color values. Tokens not listed here fall through to the base preset |

Color values accept `#rrggbb`, `#rgb`, `rgb(r,g,b)`, `ansi256(n)`, or `ansi:<name>` where `<name>` is one of the 16 standard ANSI color names such as `red` or `cyanBright`. Unknown tokens and invalid color values are ignored.
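
Because invalid values are ignored, a typo can be easy to miss. The sketch below checks a value against the five formats. It is a hypothetical helper, not Claude Code's parser: it assumes the 16 ANSI names are the eight base colors plus a `Bright` suffix, allows no spaces, and doesn't check numeric ranges.

```bash
# Hypothetical helper: succeed when $1 has the shape of an accepted color value.
# Assumption: ANSI names are the eight base colors, optionally with "Bright".
is_theme_color() {
  hex='#[0-9a-fA-F]{6}|#[0-9a-fA-F]{3}'
  rgb='rgb\([0-9]{1,3},[0-9]{1,3},[0-9]{1,3}\)'
  idx='ansi256\([0-9]{1,3}\)'
  named='ansi:(black|red|green|yellow|blue|magenta|cyan|white)(Bright)?'
  printf '%s\n' "$1" | grep -Eq "^($hex|$rgb|$idx|$named)\$"
}

# Example: a five-digit hex value matches neither hex form.
#   is_theme_color '#bd93f' || echo "check this value"
```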

The following example defines a theme that keeps the dark preset but recolors the prompt accent, error text, and success text:

```json ~/.claude/themes/dracula.json theme={null}
{
  "name": "Dracula",
  "base": "dark",
  "overrides": {
    "claude": "#bd93f9",
    "error": "#ff5555",
    "success": "#50fa7b"
  }
}
```

Claude Code watches `~/.claude/themes/` and reloads when a file is added or changed, so edits made in your editor apply to a running session without a restart. If your first theme file doesn't appear in `/theme`, restart Claude Code once.

The reference below covers the tokens you can set in `overrides`. The interactive editor in `/theme` shows the same tokens with a live preview, plus a few single-purpose accents such as onboarding screen colors that are omitted here.

> [accordion] Color token reference
>
> The following example combines tokens from several of the groups below: the brand accent, the plan mode border, the diff backgrounds, and the message background.
>
> ```json ~/.claude/themes/midnight.json theme={null}
> {
>   "name": "Midnight",
>   "base": "dark",
>   "overrides": {
>     "claude": "#a78bfa",
>     "planMode": "#38bdf8",
>     "diffAdded": "#14532d",
>     "diffRemoved": "#7f1d1d",
>     "userMessageBackground": "#1e1b4b"
>   }
> }
> ```
>
> #### Text and accent colors
>
> Control the primary brand accent and the foreground text shades used throughout the interface.
>
> | Token | Controls |
> | :- | :- |
> | `claude` | Primary brand accent, used for the spinner and assistant label |
> | `text` | Default foreground text |
> | `inverseText` | Text drawn on top of a colored background, such as status badges |
> | `inactive` | Secondary text such as hints, timestamps, and disabled items |
> | `subtle` | Faint borders, dividers, and symbols |
> | `suggestion` | Autocomplete suggestions and selection highlight in pickers |
> | `permission` | Permission prompt borders |
> | `remember` | Memory and `CLAUDE.md` indicators |
>
> #### Status colors
>
> Signal success, failure, and warning states across messages and indicators.
>
> | Token | Controls |
> | :- | :- |
> | `success` | Success messages and passing checks |
> | `error` | Error messages and failures |
> | `warning` | Warnings, caution messages, and the auto mode indicator |
> | `merged` | Merged pull request status |
>
> #### Input box and mode indicators
>
> Set the input box border color and the accent shown while a permission mode or indicator is active.
>
> | Token | Controls |
> | :- | :- |
> | `promptBorder` | Input box border |
> | `planMode` | Plan mode accent and plan messages |
> | `autoAccept` | Accept-edits mode accent |
> | `bashBorder` | Input box border when entering a `!` shell command |
> | `ide` | IDE connection indicator |
> | `fastMode` | Fast mode indicator |
> | `effortUltra` | The `ultracode` tag on the input box border while [ultracode](/docs/en/model-config#adjust-effort-level) is on |
>
> #### Diff rendering
>
> Color added and removed code in file edits and reviews.
>
> | Token | Controls |
> | :- | :- |
> | `diffAdded` | Background of added lines |
> | `diffRemoved` | Background of removed lines |
> | `diffAddedDimmed` | Background of added lines in the dimmed diff shown after you reject an edit |
> | `diffRemovedDimmed` | Background of removed lines in the dimmed diff shown after you reject an edit |
> | `diffAddedWord` | Word-level highlight within an added line |
> | `diffRemovedWord` | Word-level highlight within a removed line |
>
> #### Fullscreen mode
>
> Claude Code uses `userMessageBackgroundHover`, `selectionBg`, and `composerSidebarBackground` only in [fullscreen rendering mode](/docs/en/fullscreen). It paints `userMessageBackground`, `bashMessageBackgroundColor`, and `memoryBackgroundColor` in both the default and fullscreen renderers.
>
> | Token | Controls |
> | :- | :- |
> | `userMessageBackground` | Background behind your messages in the transcript |
> | `userMessageBackgroundHover` | Background behind a message while hovered or expanded |
> | `bashMessageBackgroundColor` | Background behind `!` shell command entries in the transcript |
> | `memoryBackgroundColor` | Background behind `#` memory entries in the transcript |
> | `selectionBg` | Background of text selected with the mouse |
> | `composerSidebarBackground` | Background of the panel beside the conversation, such as the [diff panel](/docs/en/fullscreen#watch-your-changes-in-the-diff-panel) or a [mod's pane](/docs/en/plugins/mods/interface) |
>
> #### Usage meter and speaker labels
>
> Adjust the bar shown in the `/usage` view and the labels that distinguish your messages from Claude's.
>
> | Token | Controls |
> | :- | :- |
> | `rate_limit_fill` | Filled portion of the usage meter |
> | `rate_limit_empty` | Unfilled portion of the usage meter |
> | `briefLabelYou` | Color of the `You` label on your messages |
> | `briefLabelClaude` | Color of the `Claude` label on assistant messages |
>
> #### Shimmer variants and subagent colors
>
> Several tokens have a paired shimmer variant that supplies the lighter color used in the spinner's animated gradient. Override the shimmer alongside its base token if the animation looks mismatched.
>
> * `claude` and `claudeShimmer`
> * `warning` and `warningShimmer`
> * `permission` and `permissionShimmer`
> * `promptBorder` and `promptBorderShimmer`
> * `inactive` and `inactiveShimmer`
> * `fastMode` and `fastModeShimmer`
>
> Each [subagent](/docs/en/sub-agents) and parallel task is shown in one of eight named colors so you can tell them apart in the transcript. The token names follow the pattern `<color>_FOR_SUBAGENTS_ONLY`, where `<color>` is `red`, `blue`, `green`, `yellow`, `purple`, `orange`, `pink`, or `cyan`. Override these to change what each named color looks like. For example, a subagent with `color: blue` in its definition is drawn using the `blue_FOR_SUBAGENTS_ONLY` value.
>
> When [`ultrathink`](/docs/en/model-config#use-ultrathink-for-one-off-deep-reasoning) can raise a turn's effort, Claude Code renders the word in the prompt input with a seven-color rainbow gradient. The token names follow the pattern `rainbow_<color>` and `rainbow_<color>_shimmer`, where `<color>` is `red`, `orange`, `yellow`, `green`, `blue`, `indigo`, or `violet`.
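
To show how the patterned token names expand, the sketch below writes a theme that overrides a base token with its shimmer, one subagent color, and one rainbow pair. The theme name, color values, and helper name are hypothetical; the token names follow the reference.

```bash
# Hypothetical helper: write an example theme into the directory given as $1.
# The name "Ocean" and all color values are illustrative choices.
write_ocean_theme() {
  mkdir -p "$1"
  cat > "$1/ocean.json" <<'EOF'
{
  "name": "Ocean",
  "base": "dark",
  "overrides": {
    "claude": "#0ea5e9",
    "claudeShimmer": "#7dd3fc",
    "blue_FOR_SUBAGENTS_ONLY": "#60a5fa",
    "rainbow_indigo": "#6366f1",
    "rainbow_indigo_shimmer": "#a5b4fc"
  }
}
EOF
}

# Replaces any existing ocean.json in that directory:
#   write_ocean_theme "$HOME/.claude/themes"
```

Selecting this theme in `/theme` would store `custom:ocean` as your preference, since the slug comes from the filename.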

## Switch to fullscreen rendering

This section doesn't apply in [screen reader mode](/docs/en/accessibility). In that mode, Claude Code always renders plain scrolling text except in attached [background sessions](/docs/en/agent-view), and running `/tui fullscreen` in any other session prints an explanation instead of switching.

If the display flickers or the scroll position jumps while Claude is working, switch to [fullscreen rendering mode](/docs/en/fullscreen). In this mode you scroll with the mouse or PageUp inside Claude Code rather than with your terminal's native scrollback; see the [fullscreen page](/docs/en/fullscreen#search-and-review-the-conversation) for how to search and copy.

If flicker is the only problem and your terminal supports synchronized output but isn't auto-detected, such as Emacs `eat`, set [`CLAUDE_CODE_FORCE_SYNC_OUTPUT=1`](/docs/en/env-vars) to stop the flicker without changing renderers.
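
To set the variable only in the terminal that needs it, you can key it off `TERM` in your shell startup file. This sketch assumes `eat` sets `TERM` to a value starting with `eat-`; run `echo "$TERM"` there to confirm. The helper name is hypothetical.

```bash
# Hypothetical helper: export the variable when the TERM value matches.
# Assumption: Emacs eat uses TERM values that start with "eat-".
force_sync_output_for() {
  case $1 in
    eat-*) export CLAUDE_CODE_FORCE_SYNC_OUTPUT=1 ;;
  esac
}

force_sync_output_for "${TERM:-}"
```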

Run `/tui fullscreen` to switch and save the preference. Your conversation relaunches intact and future sessions start in fullscreen unless a [fullscreen start fails](/docs/en/fullscreen#fullscreen-renderer-didnt-finish-starting). You can also set the `CLAUDE_CODE_NO_FLICKER` environment variable before starting Claude Code:

```bash Bash and Zsh theme={null}
CLAUDE_CODE_NO_FLICKER=1 claude
```

```powershell PowerShell theme={null}
$env:CLAUDE_CODE_NO_FLICKER = "1"; claude
```

```json ~/.claude/settings.json theme={null}
{
  "env": {
    "CLAUDE_CODE_NO_FLICKER": "1"
  }
}
```

## Cap response width in wide terminals

In a wide terminal, each line of prose in Claude's responses runs the full width of the window. To wrap the prose at a set number of columns instead, set [`maxProseWidth`](/docs/en/settings-reference#maxprosewidth) in your settings.
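
One way to add the key without disturbing your other settings is to merge it with `jq`. This sketch assumes `jq` is installed and that `maxProseWidth` takes a plain number of columns; the width `100` and the helper name are hypothetical.

```bash
# Hypothetical helper: set maxProseWidth in settings file $1 to the number $2.
# Assumption: the setting takes a numeric column count.
set_max_prose_width() {
  [ -s "$1" ] || echo '{}' > "$1"   # start from an empty object if missing or empty
  tmp=$(mktemp)
  # Replace the file only when jq succeeds, so invalid JSON is left untouched.
  jq --argjson cols "$2" '.maxProseWidth = $cols' "$1" > "$tmp" && mv "$tmp" "$1"
}

#   set_max_prose_width "$HOME/.claude/settings.json" 100
```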

## Paste large content

When you paste more than 800 characters or more than three lines into the prompt, Claude Code collapses the input to a placeholder such as `[Pasted text #1 +120 lines]` so the input box stays usable, and still sends the full content when you submit.

For very large inputs such as entire files or long logs, write the content to a file and ask Claude to read it instead of pasting. The conversation transcript stays readable and Claude can refer to the file by path in later turns. The VS Code integrated terminal can also drop characters from very large pastes before they reach Claude Code, so use a file there.
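
The collapse rule can be sketched as a check on a saved file. This is an approximation rather than Claude Code's own logic, and the helper name and `paste.txt` are hypothetical.

```bash
# Hypothetical helper: succeed when file $1 has over 800 characters or over 3 lines.
would_collapse() {
  chars=$(( $(wc -m < "$1") ))
  lines=$(awk 'END { print NR }' "$1")   # also counts a last line with no newline
  [ "$chars" -gt 800 ] || [ "$lines" -gt 3 ]
}

# On macOS, save the clipboard to a file, then point Claude at the path:
#   pbpaste > paste.txt
#   would_collapse paste.txt && echo "Consider asking Claude to read paste.txt"
```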

If the paste carries [invisible Unicode characters](/docs/en/interactive-mode#invisible-characters-in-prompts), Claude Code removes them when you press Enter.

### How Claude treats pasted text

When you submit, the content behind each `[Pasted text #N]` placeholder reaches Claude marked as text you pasted from somewhere else rather than typed. In some cases pastes reach Claude unmarked, such as in your [first session after an install](/docs/en/env-vars#first-session-after-an-install-or-upgrade).

### Delete and restore a collapsed paste

Claude Code removes a `[Pasted text #N]` placeholder whole when a deleted range reaches inside it and you deleted with a word or line shortcut such as `Ctrl+W` or `Ctrl+K`, or with a Vim delete through an `f`/`t` motion such as `df]`. To restore it, paste the deletion back with [`Ctrl+Y`](/docs/en/interactive-mode#text-editing) after a word or line shortcut, or with [`p` in NORMAL mode](/docs/en/interactive-mode#editing-normal-mode) after a Vim delete.

### Recall a prompt that had pasted text

Claude Code keeps the content behind each `[Pasted text #N]` placeholder under `~/.claude/paste-cache/`, so when you recall a prompt from [command history](/docs/en/interactive-mode#command-history) and resubmit it, the full pasted content is sent again, including in a later session.

Cache files older than [`cleanupPeriodDays`](/docs/en/settings-reference#cleanupperioddays) are deleted under the [retention sweep rules](/docs/en/claude-directory#cleaned-up-automatically), so a recalled prompt can reference pasted text that no longer exists. When you submit such a prompt, Claude Code doesn't send the literal `[Pasted text #N]` string, and shows a notification naming the missing paste:

* In a plain prompt with text remaining, Claude Code removes the placeholder and sends the remaining text.
* In a [shell mode](/docs/en/interactive-mode#shell-mode-with-prefix) command or a `/` command, where removing the placeholder would change what runs, or in any prompt that removal would leave empty, Claude Code cancels the submission and keeps the original text, including the placeholder, in the input. Delete the placeholder or edit the command, then resubmit.
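
To spot cached pastes that may be cleaned up soon, you can list the older files. In this read-only sketch, the helper name and the 25-day threshold are hypothetical, so pick a number a little below your `cleanupPeriodDays`.

```bash
# Hypothetical helper: list files under $1 last modified more than $2 whole days ago.
list_old_pastes() {
  find "$1" -type f -mtime +"$2"
}

#   list_old_pastes "$HOME/.claude/paste-cache" 25
```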

## Edit prompts with Vim keybindings

Claude Code includes a Vim-style editing mode for the prompt input. Enable it through `/config` → Editor mode, or by setting [`editorMode`](/docs/en/settings-reference#editormode) to `"vim"` in `~/.claude/settings.json`. Set Editor mode back to `normal` to turn it off.
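
To switch modes from the shell, you can update the key with `jq` while keeping your other settings. This sketch assumes `jq` is installed and that the settings file accepts `"normal"` as the value that turns Vim mode off; the helper name is hypothetical.

```bash
# Hypothetical helper: set editorMode in settings file $1 to "vim" or "normal".
# Assumption: "normal" is a valid value in the file, matching the /config option.
set_editor_mode() {
  case $2 in
    vim|normal) ;;
    *) echo "mode must be vim or normal" >&2; return 1 ;;
  esac
  [ -s "$1" ] || echo '{}' > "$1"   # start from an empty object if missing or empty
  tmp=$(mktemp)
  # Replace the file only when jq succeeds.
  jq --arg mode "$2" '.editorMode = $mode' "$1" > "$tmp" && mv "$tmp" "$1"
}

#   set_editor_mode "$HOME/.claude/settings.json" vim
```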

Vim mode supports a subset of NORMAL- and VISUAL-mode motions and operators, such as `hjkl` navigation, `v`/`V` selection, and `d`/`c`/`y` with text objects. See the [Vim editor mode reference](/docs/en/interactive-mode#vim-editor-mode) for the full key table.

Vim motions aren't remappable through the keybindings file. To map a two-key INSERT-mode sequence such as `jj` to Escape, set [`vimInsertModeRemaps`](/docs/en/interactive-mode#remap-insert-mode-key-sequences) in your user settings.

Pressing Enter still submits your prompt in INSERT mode, unlike standard Vim. Use `o` or `O` in NORMAL mode, or Ctrl+J, to insert a newline instead.

## Related resources

* [Interactive mode](/docs/en/interactive-mode): full keyboard shortcut reference and the Vim key table
* [Keybindings](/docs/en/keybindings): remap Claude Code shortcuts, including Enter and Shift+Enter
* [Fullscreen rendering](/docs/en/fullscreen): details on scrolling, search, and copy in fullscreen mode
* [Hooks guide](/docs/en/hooks-guide): more Notification hook examples for Linux and Windows
* [Troubleshooting](/docs/en/troubleshooting): fixes for issues outside terminal configuration