# Voice dictation
Source: https://code.claude.com/docs/en/voice-dictation

Speak your prompts in the Claude Code CLI with hold-to-record or tap-to-record voice dictation.

Speak your prompts instead of typing them in the Claude Code CLI. Your speech is transcribed live into the prompt input, so you can mix voice and typing in the same message. Enable dictation with `/voice`, then either hold a key while you speak or tap once to start and again to send.

In [hold mode](#hold-to-record), dictation also works in [agent view](/docs/en/agent-view#peek-and-reply). Hold your push-to-talk key while the dispatch input or a peek-panel reply is focused to dictate to a background session.

## Requirements

Voice dictation streams your recorded audio to Anthropic's servers for transcription. Audio is not processed locally. Dictation requires all of the following:

* **A claude.ai account**: the speech-to-text service is available only when you authenticate with one. It is not available when Claude Code is configured to use an Anthropic API key directly, Amazon Bedrock, Google Cloud's Agent Platform, or Microsoft Foundry.
* **A local microphone**: voice dictation does not work in [cloud sessions](/docs/en/claude-code-on-the-web) or SSH sessions.
* **WSLg, if you run Claude Code in WSL**: WSLg is included with WSL2 when installed from the Microsoft Store on Windows 10 or 11. If WSLg is not available, for example on WSL1, run Claude Code in native Windows instead.
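
You can check part of this list from your shell environment before starting Claude Code. This is a minimal sketch: `voice_blockers` is a hypothetical helper, the two credential variables come from [Troubleshooting](#troubleshooting), and it assumes your SSH server sets `SSH_CONNECTION`, as OpenSSH does. It does not detect an `apiKeyHelper` setting or a third-party provider.

```python
import os

# Variables that take precedence over a claude.ai sign-in.
OVERRIDING_VARS = ("ANTHROPIC_API_KEY", "ANTHROPIC_AUTH_TOKEN")


def voice_blockers(env):
    """Hypothetical helper: list likely reasons dictation is unavailable."""
    problems = [
        f"{name} is set and overrides a claude.ai sign-in"
        for name in OVERRIDING_VARS
        if env.get(name)
    ]
    # Assumption: the SSH server exports SSH_CONNECTION in remote sessions.
    if env.get("SSH_CONNECTION"):
        problems.append("running over SSH, so there is no local microphone")
    return problems


for problem in voice_blockers(os.environ):
    print(problem)
```

An empty result means only that these particular blockers are absent; `/voice` still runs its own checks.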

Transcription does not consume Claude messages or tokens and does not count toward the limits shown in `/usage`. See [data usage](/docs/en/data-usage) for how Anthropic handles your data.

Audio recording uses a built-in native module on macOS, Linux, and Windows. On Linux, if the native module cannot load, Claude Code falls back to `arecord` from ALSA utils or `rec` from SoX. If neither is available, `/voice` prints an install command for your package manager.
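
To see whether a Linux fallback recorder is installed, look for both programs on your `PATH`. In this sketch, `available_recorders` is a hypothetical helper. It lists every match rather than picking one, because it makes no assumption about which program Claude Code tries first.

```python
import shutil

# Fallback recorders and the packages that provide them.
FALLBACK_RECORDERS = {"arecord": "ALSA utils", "rec": "SoX"}


def available_recorders(which=shutil.which):
    """Hypothetical helper: return the fallback recorders found on PATH."""
    return [name for name in FALLBACK_RECORDERS if which(name)]


found = available_recorders()
if found:
    for name in found:
        print(f"found {name} ({FALLBACK_RECORDERS[name]})")
else:
    print("no fallback recorder on PATH")
```

Finding a recorder does not prove it can open a capture device, so a headless host can pass this check and still fail to record.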

The Claude Code [VS Code extension](/docs/en/vs-code) also supports voice dictation with the same claude.ai account requirement. It is not available in VS Code Remote sessions, including SSH, Dev Containers, and Codespaces, because the microphone is on your local machine and the extension runs on the remote host.

## Enable voice dictation

Run `/voice` to enable dictation. Claude Code then runs a microphone check. On macOS, the check triggers the system microphone permission prompt if your terminal has never been granted access.

```
/voice
Turned on voice mode (hold). Hold space to record. Dictation language: en (/config to change).
```

`/voice` accepts an optional mode argument:

| Command | Effect |
| :- | :- |
| `/voice` | Toggle on or off, keep the current mode |
| `/voice hold` | Enable in [hold mode](#hold-to-record) |
| `/voice tap` | Enable in [tap mode](#tap-to-record-and-send) |
| `/voice off` | Disable |
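
The table can be read as changes to two values, `enabled` and `mode`. The sketch below models that reading with a hypothetical `apply_voice_command` function, not Claude Code's own code.

```python
def apply_voice_command(state, arg=None):
    """Hypothetical model of how /voice updates the voice state."""
    if arg is None:
        # Bare /voice toggles and keeps the current mode.
        return {**state, "enabled": not state["enabled"]}
    if arg in ("hold", "tap"):
        # A mode argument enables dictation in that mode.
        return {**state, "enabled": True, "mode": arg}
    if arg == "off":
        # /voice off disables dictation.
        return {**state, "enabled": False}
    raise ValueError(f"unknown /voice argument: {arg}")


state = {"enabled": False, "mode": "hold"}
state = apply_voice_command(state, "tap")  # on, tap mode
state = apply_voice_command(state)  # off, mode still tap
print(state)  # {'enabled': False, 'mode': 'tap'}
```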

The voice dictation setting persists across sessions. You can also set it directly in your [user settings file](/docs/en/settings) instead of running `/voice`:

```json
{
  "voice": {
    "enabled": true,
    "mode": "tap"
  }
}
```

For the first three sessions with voice dictation enabled, the input footer shows a `hold space to speak` hint when the prompt is empty. The hint reflects your current `voice:pushToTalk` binding and updates if you [rebind the dictation key](#rebind-the-dictation-key). The hint text is the same in both modes, and it does not appear if you have a [custom status line](/docs/en/statusline) configured.

Transcription is tuned for coding vocabulary in both modes. Common development terms like `regex`, `OAuth`, `JSON`, and `localhost` are recognized correctly, and your current project name and git branch name are added as recognition hints automatically.

## Hold to record

Hold mode is push-to-talk: recording runs while you hold the key and stops when you release it. This is the default mode.

Hold `Space` to start recording. Claude Code detects a held key by watching for rapid key-repeat events from your terminal, so there is a brief warmup before recording begins. The footer shows `keep holding…` during warmup, then `listening…` once recording is active. While recording, the prompt cursor becomes a bar that rises and falls with your microphone level, unless you have [`prefersReducedMotion`](/docs/en/settings-reference#prefersreducedmotion) turned on.

The first couple of key-repeat characters type into the input during warmup and are removed automatically when recording activates. A single `Space` tap still types a space, since hold detection only triggers on rapid repeat.

> [!TIP]
>
> To skip the warmup, switch to [tap mode](#tap-to-record-and-send) with `/voice tap`, or [rebind to a modifier combination](#rebind-the-dictation-key) like `meta+k`. Modifier combos start recording on the first keypress.

Your speech appears in the prompt as you speak, dimmed until the transcript is finalized. Release `Space` to stop recording and finalize the text. The transcript is inserted at your cursor position and the cursor stays at the end of the inserted text, so you can mix typing and dictation in any order. Hold `Space` again to append another recording, or move the cursor first to insert speech elsewhere in the prompt:

```
> refactor the auth middleware to ▮
  # hold space, speak "use the new token validation helper"
> refactor the auth middleware to use the new token validation helper▮
```

By default, when you release the key, Claude Code inserts the transcript and waits for you to press `Enter`. Set `"autoSubmit": true` in the `voice` settings object to send the prompt automatically when you release the key, as long as the transcript is at least three words long.
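
`autoSubmit` sits next to `enabled` and `mode` inside the `voice` object. If you script the change, merge it in so your other settings survive. This sketch uses a hypothetical `update_voice_settings` helper and runs against a temporary file; it assumes the settings file is plain JSON.

```python
import json
import tempfile
from pathlib import Path


def update_voice_settings(path, **changes):
    """Hypothetical helper: merge keys into the "voice" object of a settings file."""
    path = Path(path)
    # Assumption: the file is plain JSON, or does not exist yet.
    settings = json.loads(path.read_text(encoding="utf-8")) if path.exists() else {}
    settings.setdefault("voice", {}).update(changes)
    path.parent.mkdir(parents=True, exist_ok=True)
    path.write_text(json.dumps(settings, indent=2) + "\n", encoding="utf-8")
    return settings


# Demonstrate on a throwaway file instead of your real settings.
with tempfile.TemporaryDirectory() as tmp:
    demo = Path(tmp) / "settings.json"
    demo.write_text(
        '{"language": "japanese", "voice": {"enabled": true, "mode": "hold"}}',
        encoding="utf-8",
    )
    result = update_voice_settings(demo, autoSubmit=True)

print(json.dumps(result["voice"]))
# {"enabled": true, "mode": "hold", "autoSubmit": true}
```

To apply it for real, pass the path of your [user settings file](/docs/en/settings) instead of the temporary one.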

Holding or tapping `Space` starts dictation only where the keypress would otherwise type into the prompt. In the [transcript viewer](/docs/en/interactive-mode#transcript-viewer), `Space` pages through the conversation, and in [vim mode](/docs/en/interactive-mode#vim-editor-mode) outside INSERT it is a command. To dictate outside INSERT, or in hold mode from the transcript viewer, [rebind to a modifier combination](#rebind-the-dictation-key) like `meta+k`.

## Tap to record and send

Tap mode toggles recording with a single keypress: tap once to start, speak, then tap again to send the prompt. There is no warmup, and you don't need to keep the key held.

Enable tap mode with `/voice tap`. With the prompt input empty, tap `Space` to start recording. The footer shows `● REC · tap to send` while recording. Tap `Space` again to stop.

After the second tap, Claude Code inserts the transcript and submits the prompt if the transcript is long enough:

* **Three words or more**: Claude Code submits the prompt automatically.
* **Fewer words**: the transcript is inserted but not submitted, so an accidental tap does not send a stray word.

The three-word threshold counts individual words in Japanese transcripts too, even though Japanese text has no spaces between words.

In [shell mode](/docs/en/interactive-mode#shell-mode-with-prefix), Claude Code inserts the transcript and waits for you to press `Enter`, even in tap mode or with the `autoSubmit` setting on. This behavior requires Claude Code v2.1.333 or later.
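
The submit rules for both modes reduce to one decision. This is a sketch with a hypothetical `should_submit` function. It takes the word count as an input, since it makes no assumption about how Claude Code splits a transcript into words.

```python
MIN_WORDS = 3


def should_submit(mode, word_count, auto_submit=False, shell_mode=False):
    """Hypothetical model: is the prompt sent when you stop recording?"""
    if shell_mode:
        return False  # shell mode always waits for Enter
    if word_count < MIN_WORDS:
        return False  # short transcripts are inserted but not sent
    # Tap mode sends on its own; hold mode needs autoSubmit.
    return mode == "tap" or auto_submit


print(should_submit("tap", 5))  # True
print(should_submit("hold", 5))  # False
print(should_submit("hold", 5, auto_submit=True))  # True
print(should_submit("tap", 5, shell_mode=True))  # False
```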

A single tap starts or resumes a recording, and a recording can also stop without a second tap:

* **Start**: the first tap starts recording when the prompt input is empty, so you can still type spaces normally while composing a message. To add to a recording that stopped by itself, [resume it](#resume-a-recording-that-stopped-by-itself).
* **Stop**: recording also stops when you send or edit the prompt. It stops by itself after 60 seconds with no recognized words or after 10 minutes total.
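
The two automatic limits run side by side: one measures time since the last recognized word, the other time since the recording started. This sketch uses a hypothetical `auto_stop_reason` function.

```python
IDLE_LIMIT_S = 60  # no recognized words for this long
TOTAL_LIMIT_S = 10 * 60  # maximum recording length


def auto_stop_reason(now, started_at, last_word_at=None):
    """Hypothetical model: return why a tap recording stops, or None. Times in seconds."""
    if now - started_at >= TOTAL_LIMIT_S:
        return "dictation stopped at its 10m limit"
    # The idle limit counts time with no new words.
    idle_since = started_at if last_word_at is None else last_word_at
    if now - idle_since >= IDLE_LIMIT_S:
        return "dictation stopped after 1m with no new words"
    return None


print(auto_stop_reason(now=90, started_at=0, last_word_at=45))  # None
print(auto_stop_reason(now=600, started_at=0, last_word_at=595))
# dictation stopped at its 10m limit
```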

### Resume a recording that stopped by itself

When a tap-mode recording stops by itself, your words stay in the prompt unsent and the footer says why. You can send the words, or add to them if you haven't edited them:

* **Send the words**: press `Enter`.
* **Add to the words**: put the cursor at the end of the words and tap `Space` to record again. When you tap again to stop, Claude Code sends all of the text if you added at least three words.
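
When nothing is recording, what a tap on `Space` does depends on the prompt's contents and the cursor. This sketch models the three outcomes with a hypothetical `tap_space_action` function.

```python
def tap_space_action(prompt, cursor, stopped_by_itself=False, edited=False):
    """Hypothetical model of a Space tap in tap mode while not recording.

    stopped_by_itself is True if the prompt holds words left by a recording
    that stopped by itself; edited is True if you edited those words.
    """
    if prompt == "":
        return "start recording"
    unedited = stopped_by_itself and not edited
    if unedited and cursor == len(prompt):
        return "resume recording"
    return "type a space"


kept = "add a retry to"
print(tap_space_action(kept, cursor=len(kept), stopped_by_itself=True))  # resume recording
print(tap_space_action(kept, cursor=0, stopped_by_itself=True))  # type a space
```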

To see what stopped the recording, find the part of the footer message that starts with `dictation stopped`:

| Message | What stopped the recording |
| :- | :- |
| `dictation stopped after 1m with no new words` | No words were recognized for 60 seconds. If you were speaking, try the fixes for [`No speech detected`](#troubleshooting) |
| `dictation stopped at its 10m limit` | The recording reached 10 minutes |
| `dictation stopped: lost the connection` | The connection to the transcription service closed, or couldn't be opened again after it failed |
| `dictation stopped: lost the microphone` | The program recording your microphone, such as SoX or `arecord`, exited or couldn't start |
| `dictation stopped: the prompt lost focus` | A panel such as the model picker opened, or you opened the [transcript viewer](/docs/en/interactive-mode#transcript-viewer) |
| `dictation stopped: the terminal detached` | The last remaining terminal detached from a [background session](/docs/en/agent-view) |
| `dictation stopped: the prompt changed` | The prompt's text changed, for example because you typed in it. To dictate again, send or clear the prompt first |

## Cancel a recording

With no panel, question, or permission prompt open, press `Esc` or `Ctrl+C` to cancel a dictation instead of finalizing it. Claude Code stops the microphone, discards the transcript, and restores the prompt to what it held before the recording started.

At the prompt, both keys also cancel while a finished recording's transcript is still processing. A prompt you edited or submitted during recording or processing stays as you left it.

The keypress that cancels does nothing else: `Esc` doesn't interrupt Claude's response, and `Ctrl+C` doesn't clear the prompt or count as the first of the [two presses that exit Claude Code](/docs/en/interactive-mode#general-controls).
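
One way to picture cancellation is a snapshot of the prompt taken when recording starts. This is a sketch under that assumption; the `Dictation` class and its fields are hypothetical.

```python
from dataclasses import dataclass


@dataclass
class Dictation:
    """Hypothetical model of prompt state during a recording."""

    before: str  # prompt text when recording started
    current: str  # prompt text now, including any live transcript
    user_changed: bool = False  # edited or submitted during recording or processing

    def cancel(self):
        """Return the prompt text left after Esc or Ctrl+C."""
        return self.current if self.user_changed else self.before


print(Dictation("fix the", "fix the login bug").cancel())  # fix the
print(Dictation("fix the", "fix the parser", user_changed=True).cancel())
# fix the parser
```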

## Change the dictation language

Voice dictation uses the same [`language` setting](/docs/en/settings-reference#language) that controls Claude's response language. If that setting is empty, dictation defaults to English. In the VS Code extension, if `language` is empty, dictation uses VS Code's `accessibility.voice.speechLanguage` setting before defaulting to English.

Supported dictation languages:

| Language | Code |
| :- | :- |
| Czech | `cs` |
| Danish | `da` |
| Dutch | `nl` |
| English | `en` |
| French | `fr` |
| German | `de` |
| Greek | `el` |
| Hindi | `hi` |
| Indonesian | `id` |
| Italian | `it` |
| Japanese | `ja` |
| Korean | `ko` |
| Norwegian | `no` |
| Polish | `pl` |
| Portuguese | `pt` |
| Russian | `ru` |
| Spanish | `es` |
| Swedish | `sv` |
| Turkish | `tr` |
| Ukrainian | `uk` |

Set the language in `/config` or directly in settings. You can use either the [BCP 47 language code](https://en.wikipedia.org/wiki/IETF_language_tag) or the language name:

```json
{
  "language": "japanese"
}
```

If your `language` setting is not in the supported list, `/voice` warns you when you enable dictation and falls back to English for transcription. This fallback does not affect Claude's text responses.
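
The lookup order can be sketched as follows. The functions are hypothetical.

```python
SUPPORTED = {
    "czech": "cs", "danish": "da", "dutch": "nl", "english": "en",
    "french": "fr", "german": "de", "greek": "el", "hindi": "hi",
    "indonesian": "id", "italian": "it", "japanese": "ja", "korean": "ko",
    "norwegian": "no", "polish": "pl", "portuguese": "pt", "russian": "ru",
    "spanish": "es", "swedish": "sv", "turkish": "tr", "ukrainian": "uk",
}


def to_code(value):
    """Map a language name or code to a supported code, or None."""
    if value in SUPPORTED:
        return SUPPORTED[value]
    return value if value in SUPPORTED.values() else None


def dictation_language(language="", vscode_speech_language=""):
    """Hypothetical model: return (language code, whether /voice warns)."""
    if language:
        code = to_code(language)
        return (code, False) if code else ("en", True)
    # Only the VS Code extension has this second source.
    return (vscode_speech_language or "en", False)


print(dictation_language("japanese"))  # ('ja', False)
print(dictation_language("finnish"))  # ('en', True)
```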

## Rebind the dictation key

The dictation key is bound to `voice:pushToTalk` in the `Chat` context and defaults to `Space`. The same binding controls both hold and tap modes. Rebind it in [`~/.claude/keybindings.json`](/docs/en/keybindings):

```json
{
  "bindings": [
    {
      "context": "Chat",
      "bindings": {
        "meta+k": "voice:pushToTalk",
        "space": null
      }
    }
  ]
}
```

The `voice:pushToTalk` action uses one key at a time. When you bind a custom key, it replaces the default `Space` binding rather than adding a second trigger, so the `"space": null` line in this example is for clarity and can be omitted without changing behavior.

In hold mode, avoid binding a bare letter key like `v`: hold detection relies on key-repeat, so the letter types into the prompt during warmup. Use `Space`, or use a modifier combination like `meta+k` to start recording on the first keypress with no warmup. Tap mode has no warmup, so most keys work.
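
You can check a keybindings file for this pitfall before relying on it. This minimal sketch assumes the file has the `bindings` shape shown in this section; `push_to_talk_keys` and `is_bare_letter` are hypothetical helpers.

```python
import json


def push_to_talk_keys(config):
    """Hypothetical helper: keys bound to voice:pushToTalk in the Chat context."""
    return [
        key
        for block in config.get("bindings", [])
        if block.get("context") == "Chat"
        for key, action in block.get("bindings", {}).items()
        if action == "voice:pushToTalk"
    ]


def is_bare_letter(key):
    """True for a single letter with no modifier, such as "v"."""
    return len(key) == 1 and key.isalpha()


config = json.loads(
    '{"bindings": [{"context": "Chat", "bindings": {"v": "voice:pushToTalk"}}]}'
)
for key in push_to_talk_keys(config):
    if is_bare_letter(key):
        print(f"{key} will type into the prompt during hold-mode warmup")
```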

Some keys are not delivered to terminal applications and can't be bound at all. For example, `Caps Lock` shows an error if you try to bind it. See [customize keyboard shortcuts](/docs/en/keybindings) for the full keybinding syntax and the list of reserved shortcuts.

## Troubleshooting

Common issues when voice dictation does not activate or record:

* **`/voice needs a Claude subscription` or `/voice isn't available with <provider>`**: `/voice` is available only while a claude.ai account is your active sign-in. If you aren't signed in with one, run `/login`. If `ANTHROPIC_API_KEY`, `ANTHROPIC_AUTH_TOKEN`, an `apiKeyHelper` setting, or a [third-party provider](#requirements) is in use, it takes precedence over a claude.ai sign-in, so remove it and restart Claude Code.
* **`Voice mode needs a Claude.ai account`**: Claude Code couldn't find a usable claude.ai sign-in when you ran `/voice` or started recording. Run `/login` to sign in again.
* **`Voice mode is disabled by your organization's policy`**: an administrator policy turns off voice dictation for your organization. Ask your administrator whether it can be made available.
* **`Microphone access is denied`**: grant microphone permission to your terminal in system settings. On macOS, go to System Settings → Privacy & Security → Microphone and enable your terminal app, then run `/voice` again. On Windows, go to Settings → Privacy & security → Microphone and turn on microphone access for desktop apps, then run `/voice` again. If your terminal isn't listed in the macOS settings, see [Terminal not listed in macOS Microphone settings](#terminal-not-listed-in-macos-microphone-settings).
* **`Voice mode needs SoX to record` on Linux**: install SoX with the command shown in the error message, for example `sudo apt-get install sox`.
* **`Voice mode needs a microphone, and SoX couldn't open one`**: SoX is installed, but the host has no audio capture device, for example a headless server or a container. Run Claude Code on a machine with a microphone.
* **`Voice mode could not find a working audio recorder in WSL`**: WSLg routes audio through PulseAudio rather than an ALSA device, so SoX needs its PulseAudio backend installed explicitly. Run `sudo apt install sox libsox-fmt-pulse`. Installing `sox` alone pulls in the ALSA backend, which cannot record on WSL because there is no `/dev/snd` device.
* **`Voice input is failing repeatedly and has been paused`**: voice dictation hit three failures within 10 seconds. Claude Code pauses dictation until 10 seconds have passed since the first of those failures. This usually means the microphone or audio stack on this host can't capture audio, for example a headless server, a remote shell with no audio passthrough, or a denied microphone permission. Confirm a working input device, fix the underlying cause from the entries above, then trigger voice again. Before v2.1.202, only start-up failures counted toward the pause.
* **Nothing happens when holding `Space` in hold mode**: watch the prompt input while you hold. If spaces keep accumulating, voice dictation is likely off; run `/voice hold` to enable it. If only one or two spaces appear and then nothing, voice dictation is on but hold detection is not triggering. Hold detection requires your terminal to send key-repeat events, so it can't detect a held key if key-repeat is disabled at the OS level. Switch to tap mode with `/voice tap` to avoid the key-repeat requirement.
* **Tapping `Space` types a space instead of recording in tap mode**: when the prompt has text and you aren't [resuming a recording](#resume-a-recording-that-stopped-by-itself), `Space` types a space. To record, send or clear the prompt first. If the prompt is already empty, run `/voice tap` to turn on tap mode.
* **`No audio detected from microphone`**: recording started but captured silence. Confirm the correct input device is set as the system default and that its input level is not muted or near zero. On Windows, open Settings → System → Sound → Input and select your microphone. On macOS, open System Settings → Sound → Input.
* **`Voice connection failed`**: your recording never reached the transcription service because the connection failed. Check your network and try again. A recording that captures no audio reports `No audio detected from microphone` instead of this message. Before v2.1.200, a silent microphone could report a connection failure, which suggested a network problem when the actual issue was the input device.
* **`Dictation error: Couldn’t connect to the speech service` or `Dictation error: WebSocket error:` behind a proxy**: check for a certificate error such as `unable to get local issuer certificate`. For where to look and the fix, see [Dictation or the Cloud tab fails behind a TLS-inspecting proxy](/docs/en/vs-code-troubleshooting#dictation-or-the-web-tab-fails-behind-a-tls-inspecting-proxy).
* **`Voice stream error: WebSocket upgrade rejected with HTTP <status>`**: a server refused your connection with the HTTP status shown, so this isn't a network outage. A status in the 400 range usually means a stale sign-in, or a proxy or bot-protection service answering in place of the transcription service. Run `/login` to refresh your sign-in, and check for a VPN or proxy on your network path if the status persists. If you're still recording when the rejection arrives, Claude Code retries a status outside the 400 range once before showing this message; it doesn't retry a status in the 400 range. In v2.1.229 through v2.1.231, native builds didn't show this message: Claude Code kept recording, the hold-mode footer still showed `listening…`, and it reported `Voice connection failed` after you stopped recording.
* **`No speech detected`**: audio reached the transcription service but no words were recognized. Speak closer to the microphone, reduce background noise, and confirm your [dictation language](#change-the-dictation-language) matches the language you are speaking.
* **`text kept · enter to send` or `dictation stopped` in the terminal's footer**: words still in the prompt haven't been sent. Press `Enter` to send them. To add more words in tap mode, see [how to resume a recording](#resume-a-recording-that-stopped-by-itself). Before v2.1.332, tap-mode recordings stopped after 15 seconds with no recognized words or after two minutes, and Claude Code then sent a transcript of three or more words.
* **`Dictation stopped: no speech recognized for 60 seconds`, `Dictation stopped at its 10-minute limit`, or `Dictation stopped: this panel was hidden`**: the VS Code extension stopped your recording. Words already recognized stay in the prompt box and aren't sent. To add more, click the microphone button again. The limits are shorter while the panel is hidden:

  * **Visible panel**: with a working connection and microphone, the recording ends after 60 seconds with no recognized words, or 10 minutes after it starts. If you were speaking during those 60 seconds, try the fixes for `No speech detected`.
  * **Hidden panel**: after you hide the panel, the recording ends after 15 seconds with no recognized words, or two minutes after you hid it. Keep the panel visible while you dictate.

  Before v2.1.332, the first two messages were `Dictation stopped: no speech recognized for 15 seconds` and `Dictation stopped at its 2-minute limit`.
* **`Dictation error: The microphone stopped sending audio`**: words already recognized stay in the VS Code extension's prompt box and aren't sent. To try again, click the microphone button.
* **Transcription is garbled or in the wrong language**: dictation defaults to English. If you are dictating in another language, set it in `/config` first. See [Change the dictation language](#change-the-dictation-language).
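
Two entries in this list depend on small rules that are easier to read as code: the pause after repeated failures and the retry after a rejected WebSocket upgrade. This is a sketch of those rules as described, with hypothetical function names.

```python
PAUSE_WINDOW_S = 10
PAUSE_FAILURES = 3


def is_paused(failure_times, now):
    """Hypothetical model: paused while three failures fall in the last 10 seconds."""
    # The pause ends once the first of the three failures is 10 seconds old.
    recent = [t for t in failure_times if now - t < PAUSE_WINDOW_S]
    return len(recent) >= PAUSE_FAILURES


def should_retry(status, still_recording, retries_done):
    """Hypothetical model of the retry after a rejected WebSocket upgrade."""
    if 400 <= status < 500:
        return False  # statuses in the 400 range are never retried
    return still_recording and retries_done == 0  # otherwise retry once


print(is_paused([0, 2, 5], now=6))  # True
print(is_paused([0, 2, 5], now=10))  # False
print(should_retry(503, still_recording=True, retries_done=0))  # True
print(should_retry(403, still_recording=True, retries_done=0))  # False
```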

### Terminal not listed in macOS Microphone settings

If your terminal app does not appear under System Settings → Privacy & Security → Microphone, there is no toggle you can enable. Reset the permission state for your terminal so the next `/voice` run triggers a fresh macOS permission prompt.

**1. Reset the microphone permission for your terminal**

Run `tccutil reset Microphone <bundle-id>`, replacing `<bundle-id>` with your terminal's identifier: `com.apple.Terminal` for the built-in Terminal, or `com.googlecode.iterm2` for iTerm2. For other terminals, look up the identifier with `osascript -e 'id of app "AppName"'`.

> [!WARNING]
>
> You can run `tccutil reset Microphone` without a bundle ID, but it revokes microphone access from every app on your Mac, including apps like Zoom or Slack. Each app will need to re-request access on next use, so don't run it during an active call.

**2. Quit and relaunch your terminal**

macOS won't re-prompt a process that is already running. Quit the terminal app with Cmd+Q rather than just closing its windows, then open it again.

**3. Trigger a fresh prompt**

Start Claude Code and run `/voice`. macOS prompts for microphone access; allow it.
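
If you script step 1, guard against an empty bundle ID so a failed lookup can't turn into a reset for every app. This sketch wraps the two commands from step 1 in hypothetical `bundle_id` and `reset_command` helpers and only prints the reset command.

```python
import shlex
import subprocess


def bundle_id(app_name):
    """Hypothetical helper: look up an app's bundle ID. macOS only."""
    result = subprocess.run(
        ["osascript", "-e", f'id of app "{app_name}"'],
        capture_output=True,
        text=True,
        check=True,
    )
    return result.stdout.strip()


def reset_command(bundle):
    """Hypothetical helper: build the tccutil command for a single app."""
    bundle = bundle.strip()
    if not bundle:
        # Without a bundle ID, tccutil would reset every app on the Mac.
        raise ValueError("refusing to reset without a bundle ID")
    return ["tccutil", "reset", "Microphone", bundle]


print(shlex.join(reset_command("com.apple.Terminal")))
# tccutil reset Microphone com.apple.Terminal
```

On a Mac, pass the result of `bundle_id` to `reset_command` and run it with `subprocess.run(..., check=True)`, then continue with steps 2 and 3.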

## See also

* [Customize keyboard shortcuts](/docs/en/keybindings): rebind `voice:pushToTalk` and other CLI keyboard actions
* [All settings](/docs/en/settings-reference#voice): the `voice`, `language`, and other settings keys
* [Interactive mode](/docs/en/interactive-mode): keyboard shortcuts, input modes, and session controls
* [Commands](/docs/en/commands): reference for `/voice`, `/config`, and all other commands